Add examples to a prompt

Put a few examples in your prompt to show Claude the format and tone you want.

7 min · Claude Platform

Suppose a coworker will answer emails in your name while you're on vacation. You could describe how you write, but it's easier to share a few replies you've sent. Your coworker can read those replies and match your style. Examples in a prompt help Claude in the same way.

A small coffee company has an app that uses Claude to draft replies to customers' reviews. Each reply should sound like Sam, who works for the company and roasts the coffee. Sam checks each reply before it's posted. Sam's own replies are short, like this one to a customer who liked the Kenya coffee but waited nine days for it:

Nine days is too long. Sorry. Glad the Kenya held up.
Sam

At first, the company's prompt only describes Sam's style: "Write two or three short sentences of plain text, signed Sam. Keep it friendly and down to earth." Another customer loved a coffee called Guji, even though the bag split open and spilled beans in the box. Here's Claude's reply to that customer:

Thanks for giving the Guji a go, and I'm really glad you enjoyed it. Sorry the bag split on the way to you, that's not how it should arrive. I'm taking a hard look at how we seal and pack our bags so it doesn't happen again.

Sam

That reply is friendly, but Sam would say less. The company could keep rewriting the description, but a style is hard to put into words. So the company keeps the description and adds four of Sam's replies to the prompt, each with the review that Sam answered. Now Claude's reply to the same customer sounds like Sam:

A split bag is on us, and I'm sorry. Glad the Guji still tasted good once you gathered it up.
Sam

To get the format and tone you want, show Claude a few examples of good replies.

What examples look like in a prompt

Each example has two parts: a message that Claude might need to answer, and the reply you'd want back. In the coffee company's prompt, each example is a customer's review and Sam's reply.

A good place for examples is between your instructions and the new message that Claude should answer. Here's the part of the coffee company's prompt that comes after the description of Sam's style. The three dots stand for two more examples:

    Each example shows a review and the reply Sam posted. Match Sam's
    voice and length.

    <examples>
    <example>
    Product: Kenya AA, ground
    Rating: 4 out of 5
    Review: Great coffee, but it took nine days to get here.

    Nine days is too long. Sorry. Glad the Kenya held up.
    Sam
    </example>
    <example>
    Product: House Espresso, ground
    Rating: 3 out of 5
    Review: Meh.

    Fair enough. Tell me how you brew it and I'll point you at a better bag.
    Sam
    </example>
    ...
    </examples>

    Write the reply to this review:

    {review}

Here's what each part of the prompt does:

  • What to match: "Match Sam's voice and length" tells Claude which qualities of Sam's replies to copy.
  • Tags: These labels in angle brackets help Claude tell the examples apart from your instructions. A pair of <example> tags goes around each example, and a pair of <examples> tags goes around the whole set.
  • Examples: In each one, the customer's review comes first. Sam's reply comes after a blank line.
  • The new review: The app replaces {review} with the review that Claude should answer.
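Here's a minimal sketch of how an app could put those parts together. It isn't the coffee company's actual code: the names `build_prompt`, `STYLE`, `WHAT_TO_MATCH`, and `EXAMPLES` are hypothetical, and the wording of the new review is made up. It includes only the two examples shown in the prompt above.

```python
# Instructions, copied from the coffee company's prompt.
STYLE = (
    "Write two or three short sentences of plain text, signed Sam. "
    "Keep it friendly and down to earth."
)
WHAT_TO_MATCH = (
    "Each example shows a review and the reply Sam posted. "
    "Match Sam's voice and length."
)

# Each example is a (review, reply) pair.
EXAMPLES = [
    (
        "Product: Kenya AA, ground\nRating: 4 out of 5\n"
        "Review: Great coffee, but it took nine days to get here.",
        "Nine days is too long. Sorry. Glad the Kenya held up.\nSam",
    ),
    (
        "Product: House Espresso, ground\nRating: 3 out of 5\nReview: Meh.",
        "Fair enough. Tell me how you brew it and I'll point you at a better bag.\nSam",
    ),
]


def build_prompt(examples: list[tuple[str, str]], review: str) -> str:
    """Hypothetical helper: instructions, then examples, then the new review."""
    # One <example> pair per example, with a blank line before the reply.
    blocks = "\n".join(
        f"<example>\n{message}\n\n{reply}\n</example>"
        for message, reply in examples
    )
    return "\n\n".join([
        STYLE,
        WHAT_TO_MATCH,
        f"<examples>\n{blocks}\n</examples>",
        "Write the reply to this review:",
        review,  # takes the place of {review}
    ])


# Assumption: this review text is made up for illustration.
new_review = "Review: Loved the Guji, but the bag split open in the box."
prompt = build_prompt(EXAMPLES, new_review)
print(prompt)
```

Keeping the examples in a list means you can add, remove, or swap one without touching the rest of the prompt.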

Choose your examples

Claude can copy anything your examples have in common. Sam's replies are all short, so Claude's replies come out short too. But if all of Sam's replies ended with a brewing tip, Claude might offer a tip to a customer who didn't ask for one.

So keep the format and tone the same in every example, and vary everything else. Here's how to choose good examples:

  • Use three to five examples. That's how many Anthropic's prompting guide recommends. With only one example, Claude might copy that example too closely.
  • Include different kinds of messages. Choose messages like the ones Claude will answer, such as a complaint, a compliment, and a question. If every example answers a complaint, Claude might apologize to a happy customer.
  • Include an unusual message. An example can show Claude what to do with a hard case, such as a review that says only "Meh."
  • Take out anything you don't want copied. Read all the replies together, and look for anything that repeats by accident, such as a brewing tip in every reply.
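You can automate a rough version of some of these checks. This sketch assumes that you label each example with the kind of message it answers. It counts the examples, checks that the kinds vary, and looks for two-word phrases that appear in every reply. The function names, the labels, and the sample replies are all hypothetical.

```python
import re


def shared_phrases(replies: list[str], size: int = 2) -> set[str]:
    """Return the runs of `size` words that appear in every reply."""
    def phrases(text: str) -> set[str]:
        words = re.findall(r"[a-z']+", text.lower())
        return {" ".join(words[i:i + size]) for i in range(len(words) - size + 1)}

    if not replies:
        return set()
    return set.intersection(*(phrases(reply) for reply in replies))


def review_examples(examples: list[tuple[str, str]]) -> list[str]:
    """Hypothetical helper: takes (kind, reply) pairs and returns warnings."""
    warnings = []
    if not 3 <= len(examples) <= 5:
        warnings.append("Use three to five examples.")
    if len({kind for kind, _ in examples}) < 2:
        warnings.append("Include different kinds of messages.")
    for phrase in sorted(shared_phrases([reply for _, reply in examples])):
        warnings.append(f"Every reply repeats: {phrase}")
    return warnings


# Assumption: made-up replies that share a habit by accident.
draft_set = [
    ("complaint", "Sorry about the wait. Brewing tip: grind finer.\nSam"),
    ("complaint", "That bag was on us. Brewing tip: use cooler water.\nSam"),
    ("complaint", "Fair enough. Brewing tip: weigh your beans.\nSam"),
]
for warning in review_examples(draft_set):
    print(warning)
# Include different kinds of messages.
# Every reply repeats: brewing tip
```

Matching two-word phrases lets the one-word signature "Sam" through, since you want that copied. The check only finds exact wording, so you still need to read the replies to catch a habit that's phrased differently each time.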

Quick check

A property manager uses Claude to draft replies to tenants' emails. The prompt has four examples of replies that the manager wrote on a phone, so each one ends with "Sent from my phone." Now some of Claude's replies end that way too. What's the best fix?

Where to go next

Now you can add examples to a prompt of your own. Choose a prompt where the format or tone of Claude's reply matters.

  1. Write three to five examples. In each one, pair a message that Claude might need to answer with the reply you want.
  2. Wrap the examples in tags, and add them to your prompt. Include a line that tells Claude what to match.
  3. Send the prompt a few times, each time with a message that isn't in your examples.
  4. Check the format and tone of each reply. Also check that Claude didn't make anything up or copy details, such as a product name, from your examples.
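Steps 3 and 4 can be sketched in code, using the coffee company's style as the target. Here, `ask_claude` is a hypothetical stand-in for whatever function in your app builds the prompt and sends it, and it returns canned text so the sketch runs on its own. The names `check_reply` and `EXAMPLE_DETAILS`, both messages, and the second reply are made up.

```python
import re

# Assumption: details that belong to the examples and shouldn't leak out.
EXAMPLE_DETAILS = ["Kenya", "House Espresso"]


def check_reply(message: str, reply: str) -> list[str]:
    """Hypothetical check: list the format problems in one reply."""
    problems = []
    lines = [line.strip() for line in reply.strip().splitlines()]
    signed = lines[-1:] == ["Sam"]
    if not signed:
        problems.append("isn't signed Sam")

    # Rough sentence count: text that ends in ., !, or ?
    body = " ".join(lines[:-1] if signed else lines)
    count = len(re.findall(r"[^.!?]+[.!?]", body))
    if not 2 <= count <= 3:
        problems.append(f"sentence count is {count}, expected 2 or 3")

    # A detail in the reply but not in the message likely came from an example.
    for detail in EXAMPLE_DETAILS:
        if detail in reply and detail not in message:
            problems.append(f"copies '{detail}' from the examples")
    return problems


# Assumption: canned replies take the place of real responses.
CANNED = {
    "Loved the Guji, but the bag split.": (
        "A split bag is on us, and I'm sorry. Glad the Guji still "
        "tasted good once you gathered it up.\nSam"
    ),
    "Is the decaf back in stock?": "Glad the Kenya held up.\nSam",
}


def ask_claude(message: str) -> str:
    """Hypothetical stand-in for building the prompt and sending it."""
    return CANNED[message]


results = {message: check_reply(message, ask_claude(message)) for message in CANNED}
for message, problems in results.items():
    print(message, problems or "looks fine")
```

Code like this can check format and copied details. Tone and made-up facts still need a person to read the reply.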

Checking a few replies is a good start. To test your prompt on many more messages, use an eval, which is a test that measures Claude's replies against goals you set. The Introduction to evals course shows you how.
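As a small taste of the idea, not the course's method, this sketch scores a set of replies against two goals and reports the share of replies that meet each one. The goals, the 25-word limit, and the name `pass_rates` are assumptions. The replies are Claude's two Guji replies from earlier.

```python
from typing import Callable

# Assumption: two simple goals, each written as a pass/fail check.
GOALS: dict[str, Callable[[str], bool]] = {
    "signed Sam": lambda reply: reply.rstrip().endswith("\nSam"),
    "25 words or fewer": lambda reply: len(reply.split()) <= 25,
}


def pass_rates(replies: list[str]) -> dict[str, float]:
    """Hypothetical scorer: the share of replies that meet each goal."""
    return {
        name: sum(check(reply) for reply in replies) / len(replies)
        for name, check in GOALS.items()
    }


replies = [
    # Reply from the prompt without examples.
    "Thanks for giving the Guji a go, and I'm really glad you enjoyed it. "
    "Sorry the bag split on the way to you, that's not how it should arrive. "
    "I'm taking a hard look at how we seal and pack our bags so it doesn't "
    "happen again.\n\nSam",
    # Reply from the prompt with examples.
    "A split bag is on us, and I'm sorry. Glad the Guji still tasted good "
    "once you gathered it up.\nSam",
]
print(pass_rates(replies))
# {'signed Sam': 1.0, '25 words or fewer': 0.5}
```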