Describe an interactive page your work needs, like a tracker, a quiz, or a planner, and Claude builds a working first version that opens beside your conversation. The page Claude builds this way, from scratch for your request, is a custom artifact. Each artifact also has its own link, so you can share it with your team and work in it together.
From there, ask Claude to:
- Change it, in the conversation or in a comment you leave on the page.
- Save what people enter, so your team works together in one artifact.
- Use your connected tools, like Google Calendar or Asana, to bring live information into the artifact.
- Add Claude to the artifact itself, so people can use Claude inside it.
What are custom artifacts and when would you use them?
Claude has named kinds of artifacts for common work, like documents, presentations, and designs. When your work fits none of them, ask for a custom artifact, such as an interactive tool or an intake form. You can specify which kind you want in your request, or describe the work and Claude picks what fits the task.
| Kind of artifact | Best for |
|---|---|
| Claude Docs | A document that you, your teammates, and Claude all write in at the same time |
| Claude Slides | A deck built from your conversation, to edit slide by slide and present from inside Claude |
| Claude Design | A design or clickable prototype in your brand's colors and type |
| Claude Sheets (beta, paid plans) | A spreadsheet with formulas that you, your teammates, and Claude edit together, like a budget or a forecast |
| Claude Whiteboards (beta, paid plans) | A shared board for mapping out ideas with your team and Claude, like planning a launch or running a retro |
| Claude Data (paid plans) | A dashboard of charts and numbers from your data, for quick, exploratory questions |
| Claude Motion (beta, Team and Enterprise) | An animated explainer, chart, or product walkthrough |
| Custom artifact | An interactive page built for your request, like a tracker or an intake form, that can save what people enter |
"Collaborate with your team in Claude artifacts" shows several of these kinds open in Claude.
Create your first custom artifact
Start in any conversation with what you want to do, then build on what Claude gives you.
- Describe what you want to do. Say what it's for and, if a problem is behind it, what gets in the way, like "I want one place to see which launch tasks are behind, because right now they're spread across three spreadsheets."
- Let Claude interview you. Claude often asks a few questions first, such as who will use it and what it needs to show. If it doesn't, ask it to.
- Ask Claude to build it. When the idea is clear, ask for it directly, for example "Build this as an artifact."
The artifact opens beside your conversation. It's also saved on the Artifacts page in the sidebar, so you can open it again later on the web, the desktop app, or the mobile app.
Customize your artifact further for you and your team
Once Claude has built your artifact, you can improve it or add features just by asking. Saving entries and using connected tools require a paid plan.
Change what Claude built
- A change to the whole artifact: Ask in the conversation, for example "Group the priorities by owner instead of by day."
- A change to one part: Click Comment, click the spot, write your request, and keep Send to Claude checked.
- Before a big change: Choose Duplicate from the artifact's title menu, so you can compare the two or go back.
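You don't need to write any code for these changes, but a minimal sketch can show why a request like "Group the priorities by owner instead of by day" changes the view without touching the entries. The `Priority` fields, the `groupBy` helper, and the sample rows are all hypothetical; the code Claude writes for your artifact may look quite different.

```typescript
// Hypothetical shape of one tracker row.
interface Priority {
  title: string;
  owner: string;
  day: string;
}

// Hypothetical helper: collects rows into buckets named by whatever keyOf returns.
function groupBy(
  rows: Priority[],
  keyOf: (row: Priority) => string,
): Map<string, Priority[]> {
  const groups = new Map<string, Priority[]>();
  for (const row of rows) {
    const key = keyOf(row);
    const bucket = groups.get(key);
    if (bucket) {
      bucket.push(row);
    } else {
      groups.set(key, [row]);
    }
  }
  return groups;
}

// Made-up sample entries.
const priorities: Priority[] = [
  { title: "Draft launch email", owner: "Ana", day: "Mon" },
  { title: "Fix signup form", owner: "Ben", day: "Mon" },
  { title: "Book demo room", owner: "Ana", day: "Tue" },
];

// Same rows, two views: only the grouping key differs.
const byDay = groupBy(priorities, (row) => row.day);
const byOwner = groupBy(priorities, (row) => row.owner);
```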
Save what people enter
Saved entries are still there the next time anyone opens the artifact, even after Claude changes it.
- To save entries within your artifact, tell Claude what the artifact should keep.
- Each artifact has a storage limit, which the Help Center lists.
Use your connected tools in the artifact
An artifact can read from tools you've connected, like Asana, Google Calendar, or Slack, and make changes in them.
- To connect a tool to your Claude account, like your calendar, email, or drive, see "Connecting your tools to Claude."
- Each person connects their own tools, even on a shared artifact. For live data, the artifact uses the connections of the person viewing it, not yours. Anyone who can open the artifact can see any data Claude copied into it from your tools, so check it before you share.
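The difference between live data and copied data can be sketched as a small model. All names and sample events here are hypothetical, and `readCalendar` only stands in for a person's own connection; it is not how Claude calls a connected tool.

```typescript
// Hypothetical viewer. readCalendar is missing if they haven't connected a calendar.
interface Viewer {
  name: string;
  readCalendar?: () => string[];
}

// Hypothetical artifact contents: data that was copied in and saved with the page.
interface ArtifactContents {
  copiedEvents: string[];
}

interface EventView {
  live: string[] | null; // null means this viewer has no connection to read from
  copied: string[];
}

function eventsShownTo(viewer: Viewer, artifact: ArtifactContents): EventView {
  return {
    // Live data comes from the viewer's own connection.
    live: viewer.readCalendar ? viewer.readCalendar() : null,
    // Copied data is the same for everyone who can open the artifact.
    copied: artifact.copiedEvents,
  };
}

// Made-up sample data.
const sharedArtifact: ArtifactContents = { copiedEvents: ["Budget review"] };
const ana: Viewer = { name: "Ana", readCalendar: () => ["Launch sync"] };
const ben: Viewer = { name: "Ben" };

const anaView = eventsShownTo(ana, sharedArtifact);
const benView = eventsShownTo(ben, sharedArtifact);
```

In this model, Ben never sees Ana's live calendar, but both of them see "Budget review" because it was copied into the artifact.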
Add Claude to your artifact
Ask in the conversation to add Claude to your artifact, and people can use Claude inside it, with nothing to set up. Each person's use counts toward their own plan, like any other message.
Download and upload files in the artifact
An artifact can give people a file to save, like a spreadsheet or PDF of the entries. For example, try asking Claude, "Add a button that downloads this week's priorities as a spreadsheet."
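Behind a button like that, the entries have to become the text of a file. Here is a minimal sketch, assuming the spreadsheet is a CSV file; Claude may pick another format. The `csvField` and `toCsv` helpers and the sample rows are hypothetical.

```typescript
// Hypothetical helper: wraps a value in quotes when it contains a comma,
// quote, or line break, and doubles any quotes inside it.
function csvField(value: string): string {
  return /[",\r\n]/.test(value) ? `"${value.replace(/"/g, '""')}"` : value;
}

// Hypothetical helper: joins a header and rows into CSV text with CRLF line endings.
function toCsv(header: string[], rows: string[][]): string {
  return [header, ...rows]
    .map((row) => row.map(csvField).join(","))
    .join("\r\n");
}

// Made-up sample entries.
const csvText = toCsv(
  ["title", "owner"],
  [
    ["Fix signup form", "Ben"],
    ["Review copy, then ship", "Ana"],
  ],
);
```

The quoting matters because people type commas into free-text fields. Without it, "Review copy, then ship" would spill into a second column.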
People in your organization who can edit the artifact can also upload files to it, such as images, PDFs, or spreadsheets saved as CSV.
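To use an uploaded CSV, a page has to split its text into rows and columns. This is a minimal sketch, assuming comma-separated values with double-quote escaping. The `parseCsv` helper and the sample text are hypothetical and aren't taken from any artifact Claude built.

```typescript
// Hypothetical helper: splits CSV text into rows of fields, honoring quoted values.
function parseCsv(text: string): string[][] {
  const rows: string[][] = [];
  let row: string[] = [];
  let field = "";
  let inQuotes = false;

  for (let i = 0; i < text.length; i++) {
    const ch = text[i];
    if (inQuotes) {
      if (ch === '"' && text[i + 1] === '"') {
        field += '"'; // a doubled quote is one literal quote
        i++;
      } else if (ch === '"') {
        inQuotes = false; // closing quote
      } else {
        field += ch; // commas and line breaks are literal inside quotes
      }
    } else if (ch === '"') {
      inQuotes = true;
    } else if (ch === ",") {
      row.push(field);
      field = "";
    } else if (ch === "\n") {
      row.push(field);
      rows.push(row);
      row = [];
      field = "";
    } else if (ch !== "\r") {
      field += ch; // carriage returns outside quotes are dropped
    }
  }

  // Keep the last row when the file has no trailing line break.
  if (field !== "" || row.length > 0) {
    row.push(field);
    rows.push(row);
  }
  return rows;
}

// Made-up sample upload.
const uploadedRows = parseCsv('title,owner\r\n"Review copy, then ship",Ana\r\n');
```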
Ask Claude about your team's entries
Once an artifact saves entries, you can ask Claude about them in the conversation, or ask Claude to change the saved entries.
- For example, before a meeting, ask "Summarize what the team added this week."
- To fill a new tracker, attach a spreadsheet and ask "Load these forty rows into the tracker."
- At the start of a month, ask "Clear last month's entries."
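A request like "Clear last month's entries" can be read more than one way. This minimal sketch assumes it means only the previous calendar month and that each entry stores the date it was added. The field names, helpers, and dates are hypothetical, and Claude may interpret your request differently.

```typescript
// Hypothetical entry shape; addedOn is a YYYY-MM-DD date.
interface DatedEntry {
  text: string;
  addedOn: string;
}

// Returns the month before the given date as YYYY-MM, wrapping January to December.
function previousMonth(today: string): string {
  const year = Number(today.slice(0, 4));
  const month = Number(today.slice(5, 7));
  return month === 1
    ? `${year - 1}-12`
    : `${year}-${String(month - 1).padStart(2, "0")}`;
}

// Assumption: "last month" means the previous calendar month and nothing older.
function clearLastMonth(entries: DatedEntry[], today: string): DatedEntry[] {
  const target = previousMonth(today);
  return entries.filter((entry) => entry.addedOn.slice(0, 7) !== target);
}

// Made-up sample entries.
const remaining = clearLastMonth(
  [
    { text: "November task", addedOn: "2025-11-20" },
    { text: "December task", addedOn: "2025-12-15" },
    { text: "January task", addedOn: "2026-01-01" },
  ],
  "2026-01-02",
);
```

Under this reading the November entry stays. If you want everything before this month removed, say so in your request.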
Share your artifact with your team
Share your artifact with your team, and you can all view and edit the same one.
- Click Share and add your teammates by email, or share it with everyone in your organization and send them the link.
- On Team and Enterprise plans, sharing with everyone in your organization lets anyone there open the artifact, even people you didn't send the link to. Check what's in the artifact first, including saved entries. If only a few people should see it, share it with just those people.
- On Team and Enterprise plans, an artifact shared with everyone in your organization may also show on Explore (in beta), a page on the web and in the desktop app where coworkers browse shared artifacts. To keep yours off that page, turn off Show on Explore in Share. Coworkers then need the link to find it.
- People in your organization who can open the artifact can usually duplicate it too. Their copy includes the saved entries they could see when they made it, and they keep that copy if you stop sharing.
- To let teammates in your organization add and change the shared entries alongside you, give them more access in Share. People you add start with comment access.
- To see each other's changes as they happen, without reloading, ask Claude to make the artifact update live.
- People you share with see the artifact and its comments, but not your conversation with Claude.
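Who can open an artifact and whether it shows on Explore are separate questions. This minimal sketch models those two rules for Team and Enterprise plans as described above. The types, functions, and email addresses are hypothetical, and the real access checks likely involve more than this.

```typescript
// Hypothetical summary of an artifact's Share settings.
interface ShareSettings {
  owner: string;
  invited: string[];
  orgWide: boolean;
  showOnExplore: boolean;
}

interface Person {
  email: string;
  inOrg: boolean;
}

// The owner, invited people, and (when shared org-wide) anyone in the organization can open it.
function canOpen(person: Person, share: ShareSettings): boolean {
  return (
    person.email === share.owner ||
    share.invited.includes(person.email) ||
    (share.orgWide && person.inOrg)
  );
}

// Explore eligibility depends on org-wide sharing and the Show on Explore setting.
function mayShowOnExplore(share: ShareSettings): boolean {
  return share.orgWide && share.showOnExplore;
}

// Made-up example: shared org-wide with Show on Explore turned off.
const unlisted: ShareSettings = {
  owner: "ana@example.com",
  invited: [],
  orgWide: true,
  showOnExplore: false,
};
const coworker: Person = { email: "ben@example.com", inOrg: true };
```

In this model, `unlisted` stays off Explore, yet `coworker` can still open it. Turning off Show on Explore makes an artifact harder to find; sharing with specific people is what limits who can open it.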
To learn more, see "Share artifacts" in the Help Center.
Inspiration for your first custom artifact
The examples below combine saved entries, files, and Claude in different ways. If Explore is available in your region and organization, browse it for more ideas and make your own version of an artifact you like.
- Reviewers and checkers: Build a submission portal where Claude checks each draft against your voice and writing standards.
- Content tools: Build a page where Claude transforms your update for different channels.
- Analysis and decision support: Give Claude your context, like your files, and see your options laid out side by side.
Use your artifact outside Claude
When the work has to leave Claude, export your artifact as a file, or build it as software you run yourself.
- As an HTML file: Choose Export in the artifact's title menu and pick HTML. In the exported copy, the parts that save entries, use Claude, or use connected tools stop working.
- As software you run yourself: Ask Claude for its code and build the full version in Claude Code.
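Before you export, it can help to list which controls depend on the three things that stop working outside Claude. This minimal sketch tags each control with what it needs and marks it disabled when that capability is missing. The capability names, `Control` type, and labels are hypothetical, and an exported file doesn't necessarily behave this way on its own.

```typescript
// Hypothetical names for the parts that stop working in an exported copy.
type Capability = "saveEntries" | "useClaude" | "useConnectedTools";

// Hypothetical control on the page; needs is omitted when it works on its own.
interface Control {
  label: string;
  needs?: Capability;
}

// Returns the labels of controls whose capability isn't available.
function disabledControls(controls: Control[], available: Capability[]): string[] {
  return controls
    .filter((c) => c.needs !== undefined && !available.includes(c.needs))
    .map((c) => c.label);
}

// Made-up controls for a tracker.
const trackerControls: Control[] = [
  { label: "Sort by owner" },
  { label: "Add task", needs: "saveEntries" },
  { label: "Summarize week", needs: "useClaude" },
  { label: "Pull from calendar", needs: "useConnectedTools" },
];

// An exported HTML copy has none of the three capabilities.
const brokenInExport = disabledControls(trackerControls, []);
```

The controls that end up in `brokenInExport` are the ones you would need to rebuild if you run the software yourself.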
More resources
- Read "Collaborate with your team in Claude artifacts" for the other kinds of artifacts.
- To make the same kind of artifact again for each project, see "How to create a skill through conversation."
- Read "Connecting your tools to Claude" to set up the tools your artifacts use.
- Visit the Help Center for more on artifacts and sharing.
- Artifacts you made in a chat before September 16, 2026, still work, and their published links still open. The Help Center explains how to share or unpublish one.