Building a PowerPoint with Claude

Claude for PowerPoint lets you build and edit presentations without leaving the app. You describe what you need, and Claude generates slides that match your brand guidelines. This video walks through the basics: creating a new deck from a prompt, editing slide content, and keeping everything on-brand from the start.

4 min · Claude in PowerPoint