Building AI-fluent organizations

Three levers drive organizational transformation with AI: the mindsets people hold, the AI-related skills they can use on complex tasks, and the access they have. For leaders building a culture of AI fluency, these levers work as one system.

When Anthropic asked people what they hoped for from AI, professional excellence topped the list. People get cautious when an AI rollout focuses on what they don't know yet. They experiment and explore when it builds on what they already do well and applies those strengths to new tools. Whether a rollout builds on those strengths comes down to three levers: the mindsets people hold, the skills they build, and the access they have. If you lead that work in your organization, use this framework to set your strategy; the last section gives you three ways to start the conversation with one team.

How AI fluency is changing

Early work on AI fluency catalogued behaviors you can observe in an AI conversation, like clarifying the goal or identifying the audience. Those behaviors are still decent coaching pointers for someone getting started, but they're no longer an effective way to measure AI fluency at scale. Over the last few months, models have improved so much that AI can now handle some of those behaviors without the user, so the absence of a behavior says less about the person's fluency than it once did. Organizations seeking transformation should instead consider three levers for building AI fluency: mindsets, skills, and access.

The AI fluency ecosystem

Mindsets are what people believe about AI: what it can and can't do, and its place in their work.

Skills are a person's ability to complete complex tasks with AI. They show up as task success: how often the task comes out right. As a person learns to manage context, package repeatable tasks as reusable skills for the AI, and automate the right things, their task success goes up.

Access is what people can use, from the models themselves to the features that are switched on in the organization.
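
Of the three levers, skills are the most natural to put a number on. One simple way to write task success, assuming each attempt can be judged a plain pass or fail, is as a share of attempts. The symbols n and s_i are introduced here only for illustration.

```latex
% Assumption: each attempt is judged pass (1) or fail (0).
\text{task success} = \frac{1}{n} \sum_{i=1}^{n} s_i,
\qquad s_i =
\begin{cases}
1 & \text{if attempt } i \text{ comes out right} \\
0 & \text{otherwise}
\end{cases}
```

For example, a hypothetical team that gets 6 good results from 10 attempts has a task success of 6/10 = 60%. The number only means something if the team agrees in advance on what “comes out right” looks like.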

The AI fluency ecosystem isn't a rubric, and it has no finish line or “good rating.” Mindsets, skills, and access are interconnected parts of one system.

Mindsets shape people's appetite for experimentation

Mindsets shape whether people experiment. Understanding your organization's mindsets tells you where to focus your efforts. Seven mindsets to look for:

[Interactive list: the seven mindsets]

Given how fast AI is changing, consider this a working list. People often hold several of these at once and move back and forth between them over time. If you focus on only one, start with the third: today's AI is the worst you'll ever use. When people truly believe that, they keep coming back to retest old assumptions and try new things. Where that belief hasn't taken hold, people's ideas of what AI can do stay frozen in time and innovation stalls.

Skills help people accomplish hard tasks with AI

As people use more tools and strategies, their task success rises. The chart follows one demanding task over fifty attempts. Success climbs first as the team refines the prompt language and adds a skill so output formatting runs reliably. It climbs again as the team adds a rubric so the AI checks its own work, along with adversarial checks for extra validation.

[Chart: task success on one demanding task over fifty attempts]

There is no fixed list of skills. The goal is fixed: the task succeeds.
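
A team could track its own version of this climb with very little tooling. Here is a minimal sketch, assuming the team logs each attempt as a pass or fail and reads the trend as a trailing average. The function name, the window size, and the attempt log are all hypothetical; they are not the chart's data or method.

```python
def rolling_success(outcomes, window=10):
    """Return the success rate over the last `window` attempts at each step.

    Hypothetical helper: `outcomes` is a list of booleans, one per attempt.
    """
    rates = []
    for end in range(1, len(outcomes) + 1):
        # Early steps use however many attempts exist so far.
        recent = outcomes[max(0, end - window):end]
        rates.append(sum(recent) / len(recent))
    return rates


# Hypothetical log for illustration only: True means the task came out right.
log = [False, False, True, False, True, True, False, True, True, True]
rates = rolling_success(log, window=5)

# Compare the first five attempts with the last five.
print(rates[4], rates[-1])  # prints 0.4 0.8
```

A trailing window keeps early failures from hiding recent gains, which makes it easier to see whether a change such as a new rubric made a difference.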

Access is a compounding stack

Access is the lever an organization controls most directly. Models come first: which ones people can reach, and how capable they are. Harnesses are the scaffolding around a model, such as agents and tool permissions. Surfaces are where AI shows up, from a chat window to the tools people already work in. Features are what's switched on, such as memory, projects, or connections to your data. Each layer builds on the rest, and mindsets and skills can't compensate for missing access.
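
One way to make the stack concrete is to list what a task needs at each layer and compare it with what a team actually has. This is a rough sketch, assuming each layer can be described as a set of named items. The function and every item name are hypothetical placeholders, not real product settings.

```python
# The four layers of the access stack, starting with models.
LAYERS = ("models", "harnesses", "surfaces", "features")


def access_gaps(required, available):
    """Return the items a task needs but a team lacks, grouped by layer.

    Hypothetical helper: both arguments map a layer name to a set of items.
    """
    gaps = {}
    for layer in LAYERS:
        missing = required.get(layer, set()) - available.get(layer, set())
        if missing:
            gaps[layer] = sorted(missing)
    return gaps


# Hypothetical item names, for illustration only.
required = {
    "models": {"large-model"},
    "harnesses": {"agent", "file-read"},
    "surfaces": {"spreadsheet"},
    "features": {"memory", "data-connector"},
}
available = {
    "models": {"large-model"},
    "harnesses": {"agent", "file-read"},
    "surfaces": {"chat", "spreadsheet"},
    "features": {"memory"},
}

gaps = access_gaps(required, available)
print(gaps)  # prints {'features': ['data-connector']}
```

In this example the team has the model, the harness, and the surface, yet one missing feature still leaves the task short of what it needs.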

Reflect on your organization

Take a few private minutes with one team in mind. Then use what you notice to pick one of the conversation starters below.

Where to go next

Here are three ways to start the conversation about AI fluency:

  • Mindsets: show the mindsets at a team meeting and discuss which ones are most important to your work
  • Skills: ask people for the hardest task they can complete with AI, and how
  • Access: check what information your AI tools can reach