Can you trust what AI tells you?

Ask an AI a question and the answer comes back confident, well-organized, maybe even cited. Can you trust it?

5 min

This video asks you to reframe that question, moving from a simple “yes” or “no” to “how much, given what's at stake?” For example, you wouldn't question your doctor if they recommended eating more carrots, but you'd probably want a second opinion before surgery. Trust in AI works the same way: it's a dial you turn, not a switch you flip. You'll see two ways answers go wrong, hallucination (stating made-up information as fact) and sycophancy (telling you what you want to hear), and learn how to set your own level of scrutiny.
