Choosing a Claude model for work

What each Claude model is for, which one to start with, and how to tell when a different model or effort level would help.

7 min · Claude

Claude comes in four models: Fable, Opus, Sonnet, and Haiku. They differ in capability, speed, and how much of your usage limit they use.

Choosing a model sets how much capability you have to work with: the knowledge, reasoning, and judgment Claude brings to your task. You can give a model context and steer it, but its underlying knowledge and capabilities are fixed.

A more capable model is better at handling ambiguity, and at long tasks where one wrong step affects everything after it. On that kind of work it is more likely to get to the right answer, and often in fewer turns. A less capable model answers faster, and it does its best work on specific, more bounded tasks.

For most knowledge work, we recommend starting with Opus. From there, you can adjust two settings, the model and its effort level, to suit the kind of work you do.

Which models you have and how high your limit is both depend on your Claude account plan. Free includes Haiku and Sonnet. Paid plans add Opus and more headroom. How you get Fable depends on your plan: on some it runs on usage credits. At work, your admin can also set which models appear in your menu.

1. Meet the four models

The four models are listed in the order you see them in the model menu.

[Interactive overview of the four models]

2. When to adjust the model or effort

Where to start

Claude Opus is the default model on Pro, Max, Ultra, and Team plans. For most coding and knowledge work, we recommend starting with Opus, then moving up or down based on the scope and complexity of your work, and how much cost and speed matter to you.

Some plans and organizations start you on Sonnet. If that's your default, start there. When a result falls short, raise effort first, then switch to a more capable model if it still isn't good enough.

What you can adjust

After using the default for a while, you may notice it isn't quite right for some of your work. Claude's results may fall short: missed instructions, unfinished work, or quality below what you need. Or you may be getting more than you need: longer waits, longer answers, or extra work you didn't request. Either way, you can adjust two settings, both in the model menu next to the send button.

  • Model: the model you choose determines the level of capability you are working with. You can switch up to a more capable model (like Opus or Fable), or down to a less capable one (like Sonnet).
  • Effort: effort is a signal of how hard you want that model to work. Raise it, and Claude thinks longer, makes more tool calls, and checks more of its work before answering. Lower it, and Claude takes a quicker, more direct pass and comes back sooner. Learn more about effort.

How to adjust

Start at the default, and see what comes back. If a result isn't right, first check that your prompt and files gave Claude what it needed. From there, change one setting at a time, starting with effort, so you can tell what made the difference. Which change to make depends on what you notice:

[Interactive guide: what you notice and which setting to change]
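
If it helps to see the order of adjustments written out, here is a minimal sketch of "one setting at a time, effort first." It assumes your prompt and files are already in good shape. The effort labels are the five levels of the API's effort parameter, the function name is for illustration, and your menu may look different.

```python
# Ranking, from least to most capable.
MODELS = ["Haiku", "Sonnet", "Opus", "Fable"]
# The API's effort levels; the names in your menu may differ.
EFFORTS = ["low", "medium", "high", "xhigh", "max"]


def next_setting(model, effort, outcome):
    """Hypothetical helper: suggest at most one change to (model, effort).

    outcome is "fell_short", "too_much", or "just_right".
    """
    if outcome == "just_right":
        return model, effort

    # Move up when the result fell short, down when it was more than needed.
    step = 1 if outcome == "fell_short" else -1

    # Try effort first, keeping the model the same.
    e = EFFORTS.index(effort) + step
    if 0 <= e < len(EFFORTS):
        return model, EFFORTS[e]

    # Effort can't move further, so change the model and keep effort the same.
    m = MODELS.index(model) + step
    if 0 <= m < len(MODELS):
        return MODELS[m], effort

    # Neither setting can move further in this direction.
    return model, effort


print(next_setting("Opus", "medium", "fell_short"))  # ('Opus', 'high')
print(next_setting("Opus", "max", "fell_short"))     # ('Fable', 'max')
print(next_setting("Opus", "low", "too_much"))       # ('Sonnet', 'low')
```

Each suggestion differs from the last run in only one setting, so any change in the result can be traced to that setting.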

How these settings affect your usage

Your usage is counted in tokens, which are small units of text Claude processes. Everything Claude does (reading your prompt, processing files, thinking, writing responses) is measured that way and draws from your usage limit. Both settings affect how fast you use it.

  • Model: the model determines what each token costs. In general, the more capable the model, the more it costs per token.
  • Effort: effort affects how many tokens a task uses. Higher effort produces more thorough responses, but they take longer and use your limit faster.
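
A rough way to picture this is that the two settings multiply: usage is the cost per token times the number of tokens. The sketch below assumes a single rate for every token and uses made-up numbers throughout. They are not real prices or token counts, and the effort labels are three of the API's five effort levels.

```python
# Hypothetical relative cost per token (not real rates).
COST_PER_TOKEN = {"Sonnet": 1, "Opus": 2}
# Hypothetical tokens spent thinking and writing at each effort level.
GENERATED_TOKENS = {"low": 1_000, "medium": 2_000, "high": 5_000}


def usage(model, effort, tokens_read):
    """Hypothetical helper: usage units for one turn."""
    total_tokens = tokens_read + GENERATED_TOKENS[effort]
    return COST_PER_TOKEN[model] * total_tokens


print(usage("Opus", "high", 4_000))    # 18000
print(usage("Opus", "low", 4_000))     # 10000 (same model, fewer tokens)
print(usage("Sonnet", "high", 4_000))  # 9000 (same tokens, lower rate)
```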

What matters more than cost per token is cost per task. A more capable model often finishes a difficult task in fewer turns, so it can cost less per task on long or hard work even though it costs more per token. This is one reason we recommend starting on Opus.
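
A small worked example can show where that trade-off flips. This is a simplified sketch that assumes every turn uses the same number of tokens. The rates, token counts, and turn counts are all made up for illustration.

```python
def cost_per_task(cost_per_token, tokens_per_turn, turns):
    """Hypothetical helper; assumes every turn uses the same number of tokens."""
    return cost_per_token * tokens_per_turn * turns


TOKENS_PER_TURN = 3_000  # made-up figure

# Hard task: assume the pricier model (rate 2) needs 2 turns, the cheaper (rate 1) needs 5.
hard_capable = cost_per_task(2, TOKENS_PER_TURN, turns=2)
hard_lighter = cost_per_task(1, TOKENS_PER_TURN, turns=5)
print(hard_capable, hard_lighter)  # 12000 15000

# Bounded task: assume both models finish in a single turn.
easy_capable = cost_per_task(2, TOKENS_PER_TURN, turns=1)
easy_lighter = cost_per_task(1, TOKENS_PER_TURN, turns=1)
print(easy_capable, easy_lighter)  # 6000 3000
```

Under these assumptions, a model that costs twice as much per token comes out cheaper whenever it needs fewer than half as many turns.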

If you want to use less of your limit, lower effort first. Switching to a less capable model changes both cost and capability. Lowering effort reduces cost while keeping the same model, with the same knowledge and judgment, taking a quicker pass.

3. What this looks like in practice

We recommend choosing the model that fits how you usually work. For most coding and knowledge work, that means starting with Opus. If Opus easily handles everything you give it, Sonnet may also be a great fit. If your hardest projects still fall short after you raise effort on Opus, try the same task on Fable and compare the results.

The work itself can give you an early sense of which model fits. This illustration asks two questions: how long the work would take you without AI, and how clear the correct output is. Longer projects and less clear outputs are where a more capable model tends to help most. Other factors matter too, like the stakes of the work, how easily you could verify it yourself, and how quickly you need a response.

[Interactive illustration: How would you describe the work? Sliders describe the kind of work you usually do and show where it may fall.]

Treat this illustration as a starting point. The best way to tell whether a model suits your work is to try it, then look closely at what comes back. Check whether Claude followed your instructions, finished the work, and reached the quality you need. For more ways to practice discernment, read How people check Claude's work.
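
One possible way to turn the two questions (how long, and how clear) into a first guess is sketched below. It is not the logic behind the illustration. The eight-hour cap, the equal weighting, and the cutoffs are all assumptions, and it ignores stakes, verifiability, and speed.

```python
def first_guess(hours_without_ai, clarity):
    """Hypothetical heuristic. clarity runs from 0 (unclear) to 1 (one clear answer)."""
    # Assumption: a full workday (8 hours) or more counts as the longest kind of task.
    length = min(hours_without_ai / 8, 1.0)
    ambiguity = 1 - clarity

    # Assumption: length and ambiguity count equally.
    score = (length + ambiguity) / 2

    # Made-up cutoffs: higher scores point to more capable models.
    if score < 0.15:
        return "Haiku"
    if score < 0.35:
        return "Sonnet"
    if score < 0.8:
        return "Opus"
    return "Fable"


print(first_guess(0.25, 0.9))  # Haiku
print(first_guess(2, 0.7))     # Sonnet
print(first_guess(4, 0.5))     # Opus
print(first_guess(40, 0.1))    # Fable
```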

Try it out on your own work

Pick two tasks you've done recently: one bounded task and one long, multi-step job. Run both on Opus and on Sonnet, and compare what it took to finish each one.

  1. Decide what a good result looks like before you run anything.
  2. Give both models the same prompt and files, in a new chat, at the default effort.
  3. Keep going until you have a result you would use, and count how many times you had to steer with a follow-up turn or retry.
  4. Compare the results one task at a time. Long tasks with more steps and judgment calls may show clearer gains.

If both models got there in about the same number of turns, either one suits this kind of work, so keep the one you normally use. If one needed fewer turns, or found something important that the other missed, use that model for this kind of work.
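
If you keep notes on your runs, that decision could look roughly like this sketch. The names and sample turn counts are hypothetical. It assumes "about the same" means within one turn, and that finding something important outweighs a lower turn count.

```python
from dataclasses import dataclass


@dataclass
class Run:
    """Hypothetical record of one model's attempt at one task."""
    model: str
    turns: int                     # turns and retries until the result was usable
    found_something: bool = False  # whether it caught something that matters


def pick_model(a, b, usual, tolerance=1):
    # Assumption: a finding only one model made outweighs turn count.
    if a.found_something != b.found_something:
        return a.model if a.found_something else b.model
    # Assumption: a gap of `tolerance` turns or less counts as a tie.
    if abs(a.turns - b.turns) <= tolerance:
        return usual
    return a.model if a.turns < b.turns else b.model


# Made-up results for a bounded task and a long task.
print(pick_model(Run("Opus", 1), Run("Sonnet", 2), usual="Sonnet"))  # Sonnet
print(pick_model(Run("Opus", 3), Run("Sonnet", 7), usual="Sonnet"))  # Opus
```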

If you don't have a task in mind, start with a report you've read yourself and run this prompt:

Summarize the attached report in five bullet points, then flag the one claim in it you'd most want a second source for.

Choosing models over time

Claude is always evolving, and so are the types of problems you can hand it. Each new model brings its own strengths, so the tasks worth giving Claude grow and shift with every release. When a new model comes out, try out more ambitious tasks that may have hit a ceiling in the past.

Whenever there is a new model, including a newer version of the one you already use, revisit the tasks you have been doing. See if you can get the same results with the more capable model at a lower effort, which might make those tasks cheaper. Spend a few minutes running your go-to tasks across models.
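
One way to frame that check, as a minimal sketch: among the settings that met your bar for a task, keep the one that used the least of your limit. The model labels, effort labels, and usage figures below are made up.

```python
# Hypothetical trials of one go-to task: (model, effort, usage, met_your_bar).
trials = [
    ("current model", "high", 18_000, True),
    ("new model", "high", 20_000, True),
    ("new model", "medium", 12_000, True),
    ("new model", "low", 7_000, False),
]


def cheapest_passing(trials):
    """Hypothetical helper: (model, effort) of the lowest-usage passing trial, or None."""
    passing = [t for t in trials if t[3]]
    if not passing:
        return None
    model, effort, _, _ = min(passing, key=lambda t: t[2])
    return model, effort


print(cheapest_passing(trials))  # ('new model', 'medium')
```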
