Choosing between Claude Cowork and Chat

Same Claude, two ways of working. Chat is a conversation you steer turn by turn. Cowork is a delegation: you describe the goal, Claude works across your files and tools, and you come back to a finished result.

5 min · Claude Cowork

Claude Cowork gives you an agentic way of working with Claude. Unlike Chat (available on the web, desktop, and mobile), Claude Cowork can run on your computer and complete work across your files, browser, and tools. This tutorial covers when to use it instead of Chat.

Reach for Chat when you have a one-off question or want a thought partner as you work through a problem. Also consider using Chat when the task is light on context, without a spread of files or sources. You're in the conversation the whole time, and the output is text you'll read or take elsewhere. Chat starts instantly, is available across the Claude apps (web, mobile, and desktop), and remembers you across conversations through Memory.

Reach for Cowork when there's a clear deliverable and the work touches your files or tools: a document to produce, a spreadsheet to build from a folder of inputs, research to pull together from several places, or an action to take in your browser. It fits when you'd rather hand off the whole job and review what comes back.

             Chat                            Cowork
----------   -----------------------------   -----------------------------------------
Your goal    Still working it out            Clear deliverable in mind
The work     A few turns of back-and-forth   Multi-step, multi-source, or long-running
Your role    Present for every turn          Describe it once, check back
The output   Text you'll read or copy        A finished file or an action taken
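
One way to apply this comparison is as a checklist with one yes-or-no question per row. The sketch below is a rough rule of thumb, not an official decision rule: the `Task` fields, the `suggest_mode` function, and the three-of-four threshold are all hypothetical choices made for illustration.

```python
from dataclasses import dataclass


@dataclass
class Task:
    # Hypothetical fields: each is True when the Cowork column describes your task.
    clear_deliverable: bool         # Your goal
    multi_step: bool                # The work
    hand_off: bool                  # Your role
    output_is_file_or_action: bool  # The output


def suggest_mode(task: Task) -> str:
    """Hypothetical helper: suggest Cowork when most rows point that way."""
    signals = [
        task.clear_deliverable,
        task.multi_step,
        task.hand_off,
        task.output_is_file_or_action,
    ]
    # Assumption: three of four matching rows is enough to favor Cowork.
    return "Cowork" if sum(signals) >= 3 else "Chat"


# Building a spreadsheet from a folder of inputs matches every Cowork row.
print(suggest_mode(Task(True, True, True, True)))      # Cowork
# Talking through a half-formed idea matches none of them.
print(suggest_mode(Task(False, False, False, False)))  # Chat
```

A two-two split falls back to Chat in this sketch, on the reasoning that Chat starts instantly and costs little to try first.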

How a Claude Cowork task runs

Cowork runs on the same agentic engine as Claude Code: the loop that lets Claude plan, work across tools, and check its own output. In a Cowork task, that loop is applied to your files and apps instead of a codebase.

In Cowork, you delegate the work but stay in control. Claude's actions show up in the sidebar, you can interrupt and redirect at any point, and Claude asks for your approval before anything consequential, such as sending an email, posting a message, or changing a file outside your working folder.
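
To make that control flow concrete, here is a minimal sketch of an act-and-check loop with an interrupt and an approval gate, assuming the plan already exists as a list of actions. It is not Cowork's implementation: `Action`, `needs_approval`, `run_task`, the action names, the callbacks, and the retry policy are hypothetical. It needs Python 3.9 or later.

```python
from dataclasses import dataclass
from pathlib import Path
from typing import Callable, Optional


@dataclass
class Action:
    kind: str                    # Hypothetical names, e.g. "write_file", "send_email"
    path: Optional[Path] = None  # Target file; required when kind is "write_file"


def needs_approval(action: Action, workdir: Path) -> bool:
    """Hypothetical gate: flag outbound messages and writes outside the working folder."""
    if action.kind in {"send_email", "post_message"}:
        return True
    if action.kind == "write_file":
        # resolve() collapses ".." so a path cannot slip out of the folder unnoticed.
        return not action.path.resolve().is_relative_to(workdir.resolve())
    return False


def run_task(
    plan: list[Action],
    workdir: Path,
    execute: Callable[[Action], str],
    check: Callable[[str], bool],
    approve: Callable[[Action], bool],
    interrupted: Callable[[], bool],
    max_attempts: int = 2,  # Assumption: retry a failed step once
) -> list[str]:
    """Run each planned action and return a log, standing in for the sidebar."""
    log = []
    for action in plan:
        if interrupted():
            log.append("interrupted")
            break
        gated = needs_approval(action, workdir)
        if gated and not approve(action):
            log.append(f"declined {action.kind}")
            continue
        # Assumption: one approval covers one attempt, so gated actions never retry.
        for _ in range(1 if gated else max_attempts):
            if check(execute(action)):
                log.append(f"done {action.kind}")
                break
        else:
            log.append(f"failed {action.kind}")
    return log


workdir = Path("/work")  # Hypothetical working folder
plan = [Action("write_file", workdir / "summary.md"), Action("send_email")]
log = run_task(
    plan,
    workdir,
    execute=lambda action: "ok",        # Stub: performs no real work
    check=lambda result: result == "ok",
    approve=lambda action: False,       # The user declines every request
    interrupted=lambda: False,
)
print(log)  # ['done write_file', 'declined send_email']
```

The write inside the working folder goes through without a prompt, while the email waits on the user and is skipped when declined.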

What only Cowork can do

  • Access your local folders — Cowork reads and writes files where they are on your computer, with no upload or download step. Give it a folder and the output is saved next to the inputs.
  • Navigate your logged-in browser — with Claude in Chrome connected, Cowork opens pages as you: vendor portals, internal dashboards, forms behind a login.
  • Reach your desktop apps — with computer use enabled, Cowork can open and operate native applications on your machine: edit a PowerPoint, fill a form in a desktop tool, click through software that has no API.
  • Delegate parallel work — when a task has independent parts (research five companies, check every contract in a folder), Cowork runs them at the same time instead of one after another.
  • Run tasks on a schedule — Cowork tasks can run on a schedule you set, so recurring work happens without you starting it.
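
The parallel work in the list above follows a common fan-out pattern: start every independent part at once, then gather the results. This minimal sketch shows the pattern with a Python thread pool, which is a stand-in technique and not a description of how Cowork does it. The `research` and `research_all` functions, the company names, and the delay are hypothetical.

```python
import time
from concurrent.futures import ThreadPoolExecutor


def research(company: str) -> str:
    """Hypothetical stand-in for one independent part of the task."""
    time.sleep(0.1)  # Assumption: simulates waiting on a page or file
    return f"notes on {company}"


def research_all(companies: list[str]) -> dict[str, str]:
    """Run one research call per company at the same time."""
    # One worker per company; max_workers must be at least 1.
    with ThreadPoolExecutor(max_workers=max(1, len(companies))) as pool:
        # map() yields results in input order, so zip pairs them correctly.
        return dict(zip(companies, pool.map(research, companies)))


notes = research_all(["A", "B", "C", "D", "E"])  # Hypothetical company names
print(notes["C"])  # notes on C
```

Because the waits overlap, the total time is close to that of the slowest part rather than the sum of all five. This only helps when no part needs another part's result.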

Get started

Select Cowork in the mode picker on the home page. If you haven't tried Claude Cowork before, start by installing a plugin for your role or picking an ambitious task that spans many steps, files, or sources.