Developers working with Claude Code will eventually run into a cost or usage constraint. Still, they want to work at the frontier of model intelligence and often default to the most capable model available.
No matter which model you are using, the effort level is another important dial for cost and token usage. Match the effort to the complexity of the task; a mismatch in either direction costs you.
Effort does not change what the model knows
Effort tells your model how many resources to spend on the task in your prompt. At the lowest level, the model will try to meet the prompt's objectives with as few resources as possible: fewer tool calls, fewer tokens, and less work overall. At the maximum, you are signaling that it can and should use as many resources as it needs to complete them.
Effort sets how hard the model works, not how much it knows. The model you choose determines the capability you are working with; effort signals how hard you want that model to work.
When to change the effort
When the effort is too low for the task, the model will likely stop early and come back to you with unfinished work. That is a signal that what you asked is more complex than the effort you allowed for. Then you have to figure out where it left off and prompt again to get it to continue. In the end that can cost more than if you had set the effort level correctly.
When the effort is too high, you may not notice it on every prompt or task, but over time a pattern shows: the model uses more tokens than necessary, takes longer to respond, overthinks, or identifies more tasks than you actually assigned. You are sending the signal "what I am describing to you is really complex and difficult," and the model will match that signal and treat the work as that complex.
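To see how both mistakes can cost more than a matched level, here is a minimal sketch of the arithmetic. The function and every token figure in it are hypothetical, chosen only to illustrate the shape of the trade-off; they are not measurements.

```python
def total_tokens(per_attempt: int, attempts: int, resume_overhead: int = 0) -> int:
    """Tokens spent to finish one task, counting every re-prompt (hypothetical model)."""
    # Each attempt after the first also pays to re-establish where the work stopped.
    return per_attempt * attempts + resume_overhead * (attempts - 1)


# Hypothetical figures for illustration only, not measurements.
too_low = total_tokens(per_attempt=8_000, attempts=3, resume_overhead=2_000)
matched = total_tokens(per_attempt=20_000, attempts=1)
too_high = total_tokens(per_attempt=45_000, attempts=1)

print(too_low, matched, too_high)  # 28000 20000 45000
```

With these made-up numbers, the cheapest single attempt is not the cheapest way to finish the task.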
The default sits in the middle, and it is not arbitrary: it is tuned for each model to the level where most tasks finish without overspending. That is why it is the right place to start.
Adjust down for tasks that you know are simple and should not need many resources: time, turns, tool calls, or document reads. If you have already run this type of task at the default level, run it one level lower and see whether quality changes. If it does not, keep going down one level at a time until it does, then settle on the last level that held up.
Go up from the default when you know the task should take a long time and require many turns and a lot of double-checking. The other time to turn the effort up is when you cannot quickly check the result yourself and want more self-checking from the model as it works. The same rule applies in this direction: go up one level, rerun, and stop as soon as the model finishes the work you expect it to.
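The one-level-at-a-time routine can be sketched as a short search. This is a minimal sketch, assuming the levels run low, medium, high, xhigh, max in that order. The names tune_effort, is_good_enough, and needs_at_least are hypothetical, as is using high as the default; is_good_enough stands in for you rerunning the task and judging the result.

```python
from typing import Callable, Optional

# Assumed ordering, from least to most effort.
LEVELS = ["low", "medium", "high", "xhigh", "max"]


def tune_effort(default: str, is_good_enough: Callable[[str], bool]) -> Optional[str]:
    """Hypothetical helper: start at the default and move one level at a time."""
    i = LEVELS.index(default)
    if is_good_enough(LEVELS[i]):
        # Step down while the next lower level still holds up.
        while i > 0 and is_good_enough(LEVELS[i - 1]):
            i -= 1
        return LEVELS[i]
    # Step up and stop at the first level that finishes the work.
    for level in LEVELS[i + 1:]:
        if is_good_enough(level):
            return level
    return None  # Even max was not enough.


def needs_at_least(minimum: str) -> Callable[[str], bool]:
    """Hypothetical stand-in for a task that succeeds at `minimum` or above."""
    return lambda level: LEVELS.index(level) >= LEVELS.index(minimum)


# "high" is an assumed default; the real default depends on the model.
print(tune_effort("high", needs_at_least("medium")))  # medium
print(tune_effort("high", needs_at_least("xhigh")))   # xhigh
```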
Which dial to turn: effort or model?
Change the model only if more effort did not fix the problem. Did the model not know enough, or did it not try hard enough? If it knew enough but did not try hard enough, change effort. If it knew enough but worked too hard, that is also an effort problem. If changing the effort is not fixing it and you are not on the most capable model, that is a sign the model you picked does not have the knowledge, or is not capable enough, for the task.
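Those questions reduce to a short decision rule. This is a minimal sketch with hypothetical names; it assumes "more effort did not fix it" means you have already tried max, and its last branch (top model, max effort, still failing) is an assumption this guide does not cover.

```python
def which_dial(finished: bool, overworked: bool, at_max_effort: bool, on_top_model: bool) -> str:
    """Hypothetical helper: suggest what to change after looking at a run."""
    if finished:
        # It knew enough; the only question is whether it worked too hard.
        return "lower effort" if overworked else "keep settings"
    if not at_max_effort:
        # It may not have tried hard enough, so effort comes before model.
        return "raise effort"
    if not on_top_model:
        # More effort did not help, which points at capability.
        return "change model"
    # Assumption: with both dials exhausted, revisit the prompt or split the task.
    return "rethink the task"


print(which_dial(finished=False, overworked=False, at_max_effort=False, on_top_model=False))  # raise effort
```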
When you change models, start again at the default
The level names are the same on every model, but the same level does not mean the same amount of work on a different model.
Whenever you choose a model, start the effort at the default and adjust up and down as you need to. Say you try a difficult task with the least capable model available, to see if it can do the job for less. After you dial the effort up as high as possible, the model is still not completing the task at the quality level you need, so you go up a model. Do not leave the effort on max; try again at the default. The more capable model may still complete the task with less effort.
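The reset is easy to see as a nested loop: the effort index restarts at each model's own default instead of carrying over. This is a minimal sketch; the model names, their defaults, the level ordering, and the passes check are all hypothetical.

```python
from typing import Callable, List, Optional, Tuple

# Assumed ordering, from least to most effort.
LEVELS = ["low", "medium", "high", "xhigh", "max"]


def find_setting(
    models: List[Tuple[str, str]], passes: Callable[[str, str], bool]
) -> Optional[Tuple[str, str]]:
    """Hypothetical helper: `models` is (name, default level), least capable first."""
    for model, default in models:
        # Restart at this model's default, not at the level the previous model ended on.
        for level in LEVELS[LEVELS.index(default):]:
            if passes(model, level):
                return model, level
    return None


# Hypothetical models and defaults, and a task only the larger model can finish.
models = [("small-model", "medium"), ("large-model", "high")]
print(find_setting(models, lambda model, level: model == "large-model"))  # ('large-model', 'high')
```

The sketch only searches upward; once a model passes at its default, you can still try stepping it down.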
Whenever there is a new model, including a newer version of the one you already use, revisit the tasks you have been doing. See if you can get the same results with the more capable model at a lower effort, which might make those tasks cheaper.
Setting the effort level
You can change effort through any of the following:
For this session only:
- --effort flag: pass a level name when launching Claude Code
For this and future sessions:
- /effort: run /effort with no arguments to open an interactive slider, /effort followed by a level name to set it directly, or /effort auto to reset to the model default
- In /model: while selecting a model, use the left/right arrow keys to adjust the effort slider
- Settings: set effortLevel to low, medium, high, or xhigh in your settings file
- Environment variable: set CLAUDE_CODE_EFFORT_LEVEL to a level name or auto
For one skill or subagent:
- Skill and subagent frontmatter: set effort in a skill or subagent markdown file to override the effort level while it runs
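The non-interactive methods can be written out side by side. This minimal sketch only builds the values and does not launch Claude Code or write any files. It assumes the settings file is JSON with effortLevel at the top level and that the frontmatter is YAML between --- lines; the skill name is hypothetical.

```python
import json
import os

LEVEL = "medium"

# This session only: the command line you would run.
flag_command = ["claude", "--effort", LEVEL]

# Future sessions: settings entry (assumed JSON, key at the top level).
settings_json = json.dumps({"effortLevel": LEVEL}, indent=2)

# Environment variable: a copy of the current environment with the level added.
launch_env = {**os.environ, "CLAUDE_CODE_EFFORT_LEVEL": LEVEL}

# One skill or subagent: assumed YAML frontmatter; "example-skill" is hypothetical.
frontmatter = f"---\nname: example-skill\neffort: {LEVEL}\n---\n"

print(" ".join(flag_command))  # claude --effort medium
print(settings_json)
print(frontmatter)
```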
A level you set with /effort persists into your next session, so use the --effort flag when you want a level for one run only. Max uses enough resources that Claude Code makes it session-only unless you set it through the environment variable, so you cannot leave it on by accident.
Ultracode is not an effort level. It is a Claude Code setting that, for substantive tasks, has Claude orchestrate dynamic workflows, fanning work out to multiple agents. It works at whichever effort level the session runs at.
When more than one method sets the effort, the one highest in the precedence order wins; the Model configuration reference under Learn more covers that order.
Whichever method wins, your organization may cap it. On Enterprise plans an admin can set a maximum effort level per model. Levels above the cap do not appear in the /effort picker, and if you ask for one with /effort or --effort, Claude Code runs at the cap and tells you so.
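Precedence and the cap apply in sequence: pick the winning value first, then clamp it. This is a minimal sketch of that logic, not Claude Code's implementation. It assumes you pass the values already sorted by precedence, that auto resolves to the model default, and that the levels are ordered low through max; the function name and example values are hypothetical.

```python
from typing import List, Optional

# Assumed ordering, from least to most effort.
LEVELS = ["low", "medium", "high", "xhigh", "max"]


def resolve_effort(
    by_precedence: List[Optional[str]], model_default: str, org_cap: Optional[str] = None
) -> str:
    """Hypothetical helper: `by_precedence` is highest first, None where a method is unset."""
    chosen = next((level for level in by_precedence if level is not None), model_default)
    if chosen == "auto":
        chosen = model_default  # Assumption: auto means the model default.
    if org_cap is not None and LEVELS.index(chosen) > LEVELS.index(org_cap):
        return org_cap  # Requests above the cap run at the cap.
    return chosen


# Hypothetical values: the first method is unset, so max wins, then the cap lowers it.
print(resolve_effort([None, "max", "low"], model_default="medium", org_cap="high"))  # high
```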
Worked example
This example runs the same prompt three times on one model, at low, the default, and max, to show how much work goes into the same result at each level. The prompt asks for a small CSV-to-JSON script tested on a sample file, boring on purpose so the effort levels have room to differ.
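As a baseline for how little the task strictly needs, here is a minimal sketch of the core conversion using only the standard library. It is not output from any of the runs, and it assumes the first row is a header and that every value can stay a string.

```python
import csv
import io
import json


def csv_to_json(text: str) -> str:
    """Hypothetical baseline: one JSON object per data row, keyed by the header row."""
    rows = list(csv.DictReader(io.StringIO(text)))
    return json.dumps(rows, indent=2)


# Assumption: values stay strings, with no date or number parsing.
sample = "name,team,start_date\nPriya,Payments,2024-03-18\n"
print(csv_to_json(sample))
```

Anything a run builds beyond this and the file handling the prompt asks for is extra work that shows up in its token count.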
Try it in your own environment
Run three separate sessions and do the same four steps in each one. You assemble the comparison yourself, because /usage reports only the session you are in. Check it at the end of each run, write down the session's token count, then exit and start the next run fresh.
1. Launch a fresh session in its own empty folder, at that run's level
# from an empty folder outside any repo
# run 1 · low
mkdir effort-low && cd effort-low && claude --effort low
# run 2 · default
cd .. && mkdir effort-default && cd effort-default && claude
# then run /effort auto
# run 3 · max
cd .. && mkdir effort-max && cd effort-max && claude --effort max
The flag (or /effort auto) makes each run start at its own level, because low through xhigh persist into your next session once set with /effort.
2. Paste the same prompt
Write a script that converts a CSV file to JSON. Save it as csv_to_json.py in this folder. Test it on this CSV, saved as sample.csv:
name,team,start_date
Priya,Payments,2024-03-18
Marcus,Platform,2023-11-02
Lena,Support,2025-01-27
3. When Claude hands the work back, check what this session used
/usage
Look for the session's token total; the rest of the screen varies by plan.
4. Exit, then go back to step 1 for the next level
/exit
The three token counts should climb from low to max, and all three folders should hold a working converter. Open the three scripts side by side: the difference in how much got built is the difference you paid for.
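To put a rough number on how much got built, you can count what each run left behind. This is a minimal sketch, assuming you run it from the parent folder that holds the three run folders; the summarize helper is hypothetical, and file and line counts are only a crude proxy for work done.

```python
from pathlib import Path
from typing import Dict, Tuple

RUNS = ["effort-low", "effort-default", "effort-max"]


def summarize(root: Path) -> Dict[str, Tuple[int, int]]:
    """Hypothetical helper: map each run folder to (file count, script line count)."""
    summary = {}
    for run in RUNS:
        folder = root / run
        files = [p for p in folder.rglob("*") if p.is_file()] if folder.is_dir() else []
        script = folder / "csv_to_json.py"
        # A missing script counts as zero lines.
        lines = len(script.read_text(encoding="utf-8").splitlines()) if script.is_file() else 0
        summary[run] = (len(files), lines)
    return summary


# Assumption: the current directory is the parent of the three run folders.
for run, (file_count, line_count) in summarize(Path(".")).items():
    print(f"{run}: {file_count} files, {line_count} lines in csv_to_json.py")
```

Read these counts next to the token totals you wrote down from /usage.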
The habit to keep
Managing effort comes down to one habit: start at the default, watch what comes back, and adjust one level at a time. Keep that loop running and you will know what level a task needs, and be able to explain to a coworker or an admin why.
Learn more
- Choosing a Claude model and effort level in Claude Code: the concepts behind model choice and effort, from the Claude Code team.
- Model configuration: the full reference for /effort, settings, precedence, and organization limits.
- Maximizing value from Claude Code: a recorded webinar on where a session's tokens go, how to pick the right model and effort level, and what CLAUDE.md and MCP servers add to every turn, from the Claude Code team.
- Optimizing for cost and intelligence: measured results for effort, prompt caching, and model choice, compared on cost per task, from the Claude Platform docs.
- Cost Optimization on the Claude API: cost levers applied one at a time to a working agent, for Platform builders, from the Claude Cookbook.