Introduction
What Is Claude Cowork?
Claude Cowork brings Claude’s agentic capabilities to Claude.ai and the Claude Desktop app, enabling multi-step knowledge work beyond coding. Rather than responding to prompts one at a time, Claude can take on a complex task and execute it on a user’s behalf. Users delegate work and return to polished deliverables such as formatted documents, organized files, and synthesized research.
Claude Cowork sits alongside Chat in Claude.ai, the API, and Claude Code in the Claude product lineup. What distinguishes it for enterprise is the combination of local file access, connectors to the tools your teams already use (e.g. Slack, Google Workspace, M365), a plugin ecosystem with repeatable workflows that organizations can curate and govern, and scheduled tasks that run on a cadence.
It is available on all Claude paid plans in the Claude Desktop app for macOS, Windows, and Linux (in beta); on Enterprise plans, web and mobile need an Owner to turn it on, and working with local files and desktop applications requires the desktop app.
On Enterprise plans, the unified Claude experience brings Chat and Cowork together. See the Help Center’s setup article for the unified Claude experience to check availability and how admins manage it. The unified experience is not yet available to organizations with zero data retention, the HIPAA-ready configuration, or customer-managed encryption keys.
Requirements
- Claude Desktop app: Required for work on local files, desktop applications, or the browser. Available for macOS, Windows, and Linux (Debian and Ubuntu, in beta). Claude Cowork is also available on the web and in the Claude mobile app, subject to your organization’s settings.
- Claude subscription: Claude Cowork is available on paid Claude plans (Pro, Max, Ultra, Team, and Enterprise). Computer use is in beta on Team and Enterprise plans and stays off until your organization turns it on. On those plans, it works in chats in the unified Claude experience and in Claude Code, not in tasks started with the “Cowork” option. Some compliance settings rule it out. See plans and pricing.
- Active internet connection: Required throughout the session.
- Connectors: Claude Cowork is most powerful when you connect it to your favorite apps, services, and data sources via connectors.
Phase 1: Technical Setup
You’re building the delegation infrastructure: identity controls gate who can delegate work to Claude, connectors give Claude the tools to do that work, and observability lets you see what’s happening. Complete these steps to deploy Claude Cowork to your organization.
Planning & Prerequisites
Complete these before touching any admin console. Security review can run in parallel with the other steps.
Assemble your rollout team
Identify who you need before you start. Later steps stall if these people aren’t looped in early.
- Primary Owner (one per org; confirm who holds it)
- DNS admin and IdP admin (already in place if you’re on Claude Enterprise)
- Connector owners — one per data source (M365, Slack, Google Workspace)
- MDM admin, if deploying centrally
- Internal champions — identify 2–3 per department as part of your pilot group. These are the people who will drive peer adoption in Phase 2.
Plan desktop app installation
- Claude Cowork is available in the Claude Desktop app. On Enterprise plans it is also available on the web and mobile once an Owner turns on Cowork in the cloud (off by default). That setting covers users on a built-in role; users on a custom role also need the Cowork in the cloud capability. The unified Claude experience also brings it to the web, desktop, and mobile, and doesn’t need Cowork in the cloud. For the Claude Desktop app, decide whether you’ll push it via MDM or have users self-install, and plan comms so users know to install it before launch day. See the Claude Desktop collection and Installing Claude Desktop for installation resources.
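The web and mobile access rules above can be sketched as a small decision function, which may help when planning who needs the desktop app on day one. This is a planning model, not an Anthropic API: the `Member` class, the role labels, the `cowork_in_cloud` capability string, and the function name are all hypothetical.

```python
from dataclasses import dataclass, field


@dataclass
class Member:
    # Hypothetical planning model; field names and values are assumptions.
    role_type: str  # "built_in" or "custom"
    capabilities: set[str] = field(default_factory=set)


def has_web_mobile_cowork(member: Member, cloud_cowork_on: bool,
                          member_has_unified: bool) -> bool:
    """Return True if this Enterprise member should reach Cowork on web or mobile."""
    if member_has_unified:
        # The unified experience does not depend on Cowork in the cloud.
        return True
    if not cloud_cowork_on:
        # The Owner-controlled setting is off by default.
        return False
    if member.role_type == "built_in":
        return True
    # Custom roles need the capability in addition to the org setting.
    return "cowork_in_cloud" in member.capabilities
```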
Choose your org architecture
- Decide between a single org with role-based access controls (RBAC) and groups, parent-child, or multiple parents based on how many identity providers you have and how much data isolation you need. This decision shapes every step below and is challenging to change later.
Confirm endpoint and network prerequisites
- When members use Cowork as a separate option on Enterprise plans, it runs locally by default on each user’s machine, with code execution sandboxed in a kernel-isolated environment. As a result, its infrastructure requirements differ from those of claude.ai. On the web and mobile, Claude Cowork sessions run in Anthropic’s cloud. In the unified Claude experience, work that needs to run code or use files runs in Anthropic’s cloud. For an overview of where Claude Cowork runs, see Use Claude Cowork on Team and Enterprise plans.
Verify your fleet and network can support it — endpoint and network issues are the most common cause of deployment problems. Ensure that required domains are allowlisted, minimum OS versions are met, and any proxy or firewall rules permit Claude Cowork traffic.
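A minimal preflight sketch for these endpoint checks, assuming you supply the required hosts and minimum OS version from Anthropic’s current documentation. The function names are hypothetical, and the probe is a plain TCP connection on port 443.

```python
import socket
from typing import Callable


def parse_version(text: str) -> tuple[int, ...]:
    # Pad to four parts so "14" and "14.0" compare as equal.
    parts = [int(part) for part in text.split(".")]
    return tuple(parts + [0] * (4 - len(parts)))


def can_connect(host: str, port: int = 443, timeout: float = 5.0) -> bool:
    """Return True if a direct TCP connection to host:port succeeds."""
    try:
        with socket.create_connection((host, port), timeout=timeout):
            return True
    except OSError:
        return False


def preflight(os_version: str, min_version: str, hosts: list[str],
              probe: Callable[[str], bool] = can_connect) -> list[str]:
    """Return a list of problems; an empty list means the endpoint passed."""
    # Assumption: min_version and hosts come from Anthropic's documentation.
    problems = []
    if parse_version(os_version) < parse_version(min_version):
        problems.append(f"OS {os_version} is older than {min_version}")
    for host in hosts:
        if not probe(host):
            problems.append(f"cannot reach {host}")
    return problems
```

A direct TCP probe bypasses any explicit HTTP proxy, so on proxied networks pass in a `probe` that goes through the proxy instead.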
Plan billing and seats
- Confirm that your seat allocation covers everyone you intend to provision via SCIM. Even on consumption-based billing, seat count gates provisioning: if SCIM tries to provision more users than you have seats, provisioning fails without reporting an error.
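Because the failure is silent, it is worth counting seats before the sync runs. A minimal sketch, assuming you can export group membership from your IdP as email lists; the function and parameter names are hypothetical.

```python
def seat_shortfall(scim_groups: dict[str, list[str]], seats: int) -> int:
    """Return how many seats you are short (0 if the allocation is enough)."""
    # Deduplicate: a user in several groups needs only one seat.
    needed = {email.strip().lower()
              for members in scim_groups.values() for email in members}
    return max(0, len(needed) - seats)
```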
Start your security review
- Assemble your review packet from the Anthropic Trust Center and the Use Claude Cowork safely article. This can run in parallel with the rest of Phase 1. Audit logs record the events listed in Access audit logs, and Claude Cowork activity isn’t among them; use the Compliance API for Cowork session transcripts.
Identity & Access
Configure SSO before RBAC, but do not enforce SSO or migrate users to custom roles until both are fully configured.
Set up identity and SSO
Identity is the foundation everything else depends on. RBAC, connectors, and deployment all reference the groups you create here.
- For existing Claude Enterprise orgs, confirm your SSO and SCIM configuration and set up IdP groups for role-based access controls. For new orgs, complete the full identity setup.
- Create IdP groups before configuring RBAC — RBAC references groups, not individual users. Nested IdP groups are not supported; only direct members sync.
- SSO controls who can log in; RBAC (next step) controls which Claude product surfaces they can access — including Claude Cowork.
- Only enforce SSO after both groups/mappings and RBAC roles are fully configured and tested. Enforcing early locks out everyone who isn’t yet provisioned, and those users can’t get back in on their own. An Owner who can still sign in can usually turn off Require SSO for Claude. Otherwise, contact Support.
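The nested-group and lockout rules above can be checked together before you enforce SSO. A minimal sketch, assuming an IdP export where each group lists its entries as `("user", name)` or `("group", name)` pairs; that export shape and the function names are hypothetical.

```python
# Hypothetical export shape: group name -> list of (kind, name) entries.
Groups = dict[str, list[tuple[str, str]]]


def synced_users(groups: Groups, mapped: list[str]) -> set[str]:
    """Users who sync: direct members of mapped groups only."""
    # Entries of kind "group" are nested groups, which do not sync.
    return {name for group in mapped
            for kind, name in groups.get(group, []) if kind == "user"}


def lockout_risk(expected: set[str], groups: Groups, mapped: list[str]) -> list[str]:
    """Users you expect to have access who would not be provisioned."""
    return sorted(expected - synced_users(groups, mapped))
```

An empty result suggests group coverage is complete; anyone listed probably needs to be added as a direct member of a mapped group first.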
Configure role-based access controls
- Create custom roles with the Claude Cowork capability and assign them to groups. Users on a built-in role get Claude Cowork whenever it’s on org-wide. If it’s off, leave it off until users are migrated to custom roles. Turning Claude Cowork off doesn’t turn off the unified Claude experience, which has its own switch, Chat and Cowork unified. With Cowork off, Claude can still run code and work with files from a chat if three settings are on: Chat and Cowork unified, Chat, and Cloud code execution and file creation. See the Help Center’s Enterprise setup guide. See RBAC setup for configuration steps.
- Roles are additive: a user in multiple groups gets the union of permissions. Spend limits work differently: when a user is in more than one group with a limit, one org-wide setting (Member limit from groups, under Spending defaults in Organization settings > Usage) decides whether the higher or the lower group limit applies.
- Migrate users to custom roles only once roles are configured and every user you migrate is in a group that has one. Users migrated without a role lose access to every feature custom roles control until they get one or you switch them back to their previous role.
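The three rules in this step (additive permissions, one winning spend limit, and no migration without a role) can be sketched as follows. This models the behavior described above for planning purposes; the data shapes, the `"higher"`/`"lower"` policy strings, and the function names are assumptions, not product identifiers.

```python
from typing import Optional


def effective_capabilities(user_groups: list[str], group_roles: dict[str, list[str]],
                           role_caps: dict[str, set[str]]) -> set[str]:
    """Roles are additive: return the union across all of the user's groups."""
    caps: set[str] = set()
    for group in user_groups:
        for role in group_roles.get(group, []):
            caps |= role_caps.get(role, set())
    return caps


def effective_limit(user_groups: list[str], group_limits: dict[str, float],
                    policy: str) -> Optional[float]:
    """Spend limits are not additive: one group limit wins."""
    # Assumed labels standing in for the Member limit from groups setting.
    if policy not in ("higher", "lower"):
        raise ValueError("policy must be 'higher' or 'lower'")
    limits = [group_limits[g] for g in user_groups if g in group_limits]
    if not limits:
        return None  # no group-based limit applies to this user
    return max(limits) if policy == "higher" else min(limits)


def unsafe_to_migrate(users: dict[str, list[str]],
                      group_roles: dict[str, list[str]]) -> list[str]:
    """Users with no group that carries a role; migrating them removes access."""
    return sorted(user for user, groups in users.items()
                  if not any(group_roles.get(g) for g in groups))
```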
Connectors & Hardening
Configure after RBAC is in place so access controls are set before connectors go live.
Set up connectors
- Connectors let Claude Cowork reach into the tools your teams already use (Slack, Google Workspace, M365, and more) so Claude can read, search, and act on real work data.
- Connectors use a three-gate model: an admin enables the connector org-wide, the user’s role includes it, and each user links their own account, unless you set up managed authorization through your identity provider. Custom roles control connectors per group. Roles that were already in place were set to “Always allow” on every connector, so nothing changes until you narrow a role; check each role’s Connectors tab. A role you create now starts at “Needs approval” (members confirm each call). Users on a built-in role see every connector enabled org-wide, subject to your organization’s tool policies for each connector. Configure connectors in the admin console under your organization’s connector settings.
- Prioritize enabling the connectors that map to where your users already do their work. Users who can connect to their everyday tools from day one generate fewer support requests and onboard faster.
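The three-gate model can be sketched as a triage function that reports the first gate a user fails, which may help a helpdesk answer “why can’t I see this connector?” The function, its parameters, and its return strings are hypothetical. It assumes the user’s custom roles have already been resolved to one setting per connector, with `None` meaning the role does not include it.

```python
from typing import Optional


def connector_status(enabled_org_wide: bool, role_type: str,
                     role_setting: Optional[str], account_linked: bool,
                     managed_auth: bool = False) -> str:
    """Walk the gates in order and report the outcome (labels are assumptions)."""
    # Gate 1: an admin enables the connector org-wide.
    if not enabled_org_wide:
        return "blocked: not enabled org-wide"
    # Gate 2: a custom role must include it; built-in roles see all enabled connectors.
    if role_type == "custom" and role_setting is None:
        return "blocked: not in role"
    # Gate 3: the user links an account, unless managed authorization is set up.
    if not (account_linked or managed_auth):
        return "blocked: account not linked"
    if role_type == "built_in":
        return "available: org tool policy applies"
    if role_setting == "Needs approval":
        return "available: confirm each call"
    return "available"
```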
Set up plugins
- Plugins are how you curate the Claude Cowork experience for your organization. A seeded marketplace gives users high-value workflows from day one instead of starting from scratch.
- Seed your private plugin marketplace if applicable. Configure distribution policies and pre-approve plugins before launch. See Manage Claude Cowork plugins for your organization.
Configure security controls
- Harden your deployment by configuring network egress allowlists, mount controls, and desktop extension allowlists. Network egress allowlists are configured in the admin console under your organization’s Capabilities settings, desktop extension allowlists under its Connectors settings, and mount controls through your MDM tool.
Deployment & Launch
Deploy Claude Cowork after identity, access, and connectors are all confirmed working.
Deploy the desktop app
- Push the installer via your MDM tool or allow users to self-install. Use the MSIX installer on Windows (not .exe). See Deploy for macOS, Deploy for Windows, and Enterprise configuration for managed settings.
- After deployment, verify: the VM image downloads, the app launches, and the user authenticates via SSO.
Wire observability
- Set up your OpenTelemetry (OTEL) endpoint to export Claude Cowork session data to your SIEM or observability platform. OTEL provides real-time, event-level telemetry for Claude Cowork sessions. Test in a sandbox first if you’re running a parent-child org architecture. See Claude Cowork monitoring & observability.
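Before pointing Claude Cowork at the endpoint, you can check that the endpoint itself forwards data to your SIEM. A minimal smoke-test sketch, assuming your collector accepts OTLP over HTTP with JSON encoding at the standard `/v1/logs` path and needs no auth header. The service name and function names are hypothetical, and the record does not imitate Claude Cowork’s own event schema.

```python
import json
import time
import urllib.request


def build_smoke_request(base_url: str, marker: str) -> urllib.request.Request:
    """Build an OTLP/HTTP JSON request carrying one searchable log record."""
    payload = {"resourceLogs": [{
        "resource": {"attributes": [
            # Hypothetical service name so the test record is easy to filter out.
            {"key": "service.name", "value": {"stringValue": "rollout-smoke-test"}},
        ]},
        "scopeLogs": [{"logRecords": [{
            # OTLP JSON encodes 64-bit integers as decimal strings.
            "timeUnixNano": str(time.time_ns()),
            "body": {"stringValue": marker},
        }]}],
    }]}
    return urllib.request.Request(
        base_url.rstrip("/") + "/v1/logs",
        data=json.dumps(payload).encode("utf-8"),
        headers={"Content-Type": "application/json"},
        method="POST",
    )


def send(request: urllib.request.Request, timeout: float = 10.0) -> int:
    """Send the request and return the HTTP status (raises on 4xx or 5xx)."""
    with urllib.request.urlopen(request, timeout=timeout) as response:
        return response.status
```

After calling `send`, search your SIEM for the marker string. A successful HTTP status only shows the collector accepted the record, not that it arrived downstream.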
Pre-launch checklist
Before opening Claude Cowork to your pilot group, confirm:
- One user has completed a real task end-to-end
- OTEL dashboards are live and receiving data
- Plugin marketplace is seeded with at least the Anthropic plugins relevant to your pilot teams (if applicable)
- Support channel is live and escalation paths are documented
Phase 2: Change Management & Launch
Claude Cowork introduces a fundamentally different way of working with Claude. In a chat, users collaborate — prompting back and forth to work toward an answer together. In Claude Cowork, users delegate — they describe a task, provide context and tools, define what good looks like, and come back to finished work.
An ideal Claude Cowork task produces a deliverable: a document, a financial model, a research memo, a formatted report. A successful task means the user got the output they expected, in the form they needed. This is the shift your enablement program needs to drive: from chatting to creating.
Companion guide: Each phase below gives you the framework: what to think about and why it matters. For the operational detail of how to scale Claude Cowork workflows across your team, see Scaling workflows with Claude Cowork at your organization.
Claude Cowork Analytics
Before defining success metrics, know where your data lives. Claude Cowork usage data is available through two channels: the admin dashboard in claude.ai and the Analytics API. Together, they show how your organization is adopting and using Claude Cowork, from high-level active user trends down to which skills and connectors see the most use.
Where members have the unified Claude experience, both channels report their chat and Cowork usage under Chat and Cowork unified instead of Chat or Cowork. When you add up Claude Cowork spend, tokens, or messages, include that unified category, or your Cowork numbers will seem to drop as members move over. To count people, use the overall active users figure rather than adding products together. The dashboard’s Top connectors and Top skills cards don’t include unified usage.
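The two counting rules differ: volume metrics are summed across categories, while people are counted once. A minimal sketch, assuming usage has been exported as rows with `user`, `product`, and metric fields; those field names, the function names, and the sample rows are hypothetical.

```python
# Include the unified category so totals don't drop as members move over.
COWORK_PRODUCTS = {"Cowork", "Chat and Cowork unified"}


def cowork_total(rows: list[dict], metric: str) -> float:
    """Sum a volume metric (spend, tokens, messages) across both categories."""
    return sum(row[metric] for row in rows if row["product"] in COWORK_PRODUCTS)


def distinct_active_users(rows: list[dict]) -> int:
    """Count each person once, however many products they used."""
    return len({row["user"] for row in rows})


# Illustrative rows only; the field names are assumptions.
sample = [
    {"user": "ana", "product": "Cowork", "messages": 10},
    {"user": "ana", "product": "Chat", "messages": 5},
    {"user": "ben", "product": "Chat and Cowork unified", "messages": 7},
]
print(cowork_total(sample, "messages"))  # 17
print(distinct_active_users(sample))     # 2 (adding per-product counts would give 3)
```

Because the unified category also contains chat usage, a total computed this way is best read as an upper bound on Cowork volume.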
Admin Dashboard
The admin dashboard (claude.ai org analytics) shows Claude Cowork alongside Chat and Claude Code, from active users to Cowork sessions, and its data refreshes daily (yesterday’s data is available today).
See View usage analytics for Team and Enterprise plans for more details.
Analytics API
The Analytics API (Enterprise plan only) provides programmatic access to Claude Cowork usage data, aggregated per day. Claude Cowork adds the following metrics:
- Per-user daily activity: Distinct sessions started, tool actions completed, dispatch turns (autonomous background work — Claude Cowork-exclusive), messages sent, skill invocations (total and distinct), and connector invocations (total and distinct).
- Org-wide summaries: Claude Cowork DAU, WAU, and MAU counts alongside existing Chat and Claude Code figures, so you can compare adoption across products.
- Skill and connector rankings: Each entry now shows how many Claude Cowork sessions invoked it, so you can see which tools your Claude Cowork users actually reach for.
For the full endpoint specification, query parameters, and response schemas, see the Claude Enterprise Analytics API reference.
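Since the data is aggregated per user per day, weekly or per-department views are a rollup you can build yourself. A minimal sketch, assuming you have already fetched the daily rows and mapped them to the hypothetical fields `user`, `day`, and `sessions` (check the API reference for the real schema), and that you keep your own user-to-cohort mapping.

```python
from collections import defaultdict
from datetime import date, timedelta


def weekly_rollup(rows: list[dict], cohort_of: dict[str, str],
                  week_start: date) -> dict[str, dict[str, float]]:
    """Return active users and sessions per active user, by cohort, for one week."""
    week_end = week_start + timedelta(days=7)  # exclusive upper bound
    users: dict[str, set[str]] = defaultdict(set)
    sessions: dict[str, int] = defaultdict(int)
    for row in rows:  # field names are assumptions, not the API schema
        # Assumption: "active" means at least one session started that day.
        if not (week_start <= row["day"] < week_end) or row["sessions"] == 0:
            continue
        cohort = cohort_of.get(row["user"], "unassigned")
        users[cohort].add(row["user"])
        sessions[cohort] += row["sessions"]
    return {
        cohort: {"active_users": len(members),
                 "sessions_per_active": sessions[cohort] / len(members)}
        for cohort, members in users.items()
    }
```

Totals add up across days, but daily distinct skill or connector counts do not: the same skill used on two days would be counted twice.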
Define Success Metrics
The metrics that prove your rollout is working answer three questions — and the answers should improve week over week.
- Are people using it? You’re looking for the gap between “has access” and “has delegated a task.”
- How deeply? You’re looking at whether users are actually completing work or just chatting.
- Is it paying off? You’re looking beyond “time saved” to whether Cowork is being used for work that matters.
| 1. Are people using it? | 2. How deeply? | 3. Is it paying off? |
|---|---|---|
| Activation rate (logged in / licensed) | Sessions per active user | Hours re-allocated per week (self-reported) |
| Weekly actives by cohort | Advanced-feature uptake (connectors, skills, plugins) | Named wins per cohort |
| Return rate (week-2 retention) | Champion-to-user touchpoints | Workflows now running on Claude |
| Days from training to first real task | Help-session participation | Cost-to-value comparison |
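Three of the first-column metrics can be computed directly from activity data. A minimal sketch, assuming “week 2” means days 7 through 13 after a user’s first activity and that the median is the summary you want for time to first task; those definitions and all names below are assumptions to adjust to your own reporting.

```python
from datetime import date
from statistics import median
from typing import Optional


def activation_rate(logged_in: set[str], licensed: set[str]) -> float:
    """Share of licensed users who have logged in."""
    return len(logged_in & licensed) / len(licensed) if licensed else 0.0


def return_rate(activity: dict[str, set[date]], as_of: date) -> float:
    """Share of users active again in week 2 (assumed: days 7-13 after first use)."""
    eligible = returned = 0
    for days in activity.values():
        if not days:
            continue
        first = min(days)
        if (as_of - first).days < 14:
            continue  # week 2 isn't over yet, so don't count this user
        eligible += 1
        if any(7 <= (day - first).days < 14 for day in days):
            returned += 1
    return returned / eligible if eligible else 0.0


def median_days_to_first_task(trained: dict[str, date],
                              first_task: dict[str, date]) -> Optional[float]:
    """Median gap from training to first real task, for users who have both dates."""
    gaps = [(first_task[u] - trained[u]).days for u in trained if u in first_task]
    return median(gaps) if gaps else None
```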
Value is the hardest column to fill because the easiest metric to reach for — time saved — misses the biggest source of impact: work that wasn’t happening before. Anchor value measurement on three questions:
- What new work is getting done that wasn’t feasible before?
- What business outcome is tied to the new work?
- Where time is being reclaimed, what’s it going toward?
Run periodic user surveys anchored to specific workflows.
If any column is underperforming, look left first. Low value almost always traces back to an engagement or adoption problem upstream.
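The “look left first” rule amounts to scanning the columns in order and stopping at the first one below target. A minimal sketch, assuming you reduce each column to a single score and set your own targets; the column labels and function name are hypothetical.

```python
from typing import Optional

# Left-to-right order of the metric columns (labels are assumptions).
COLUMNS = ["usage", "depth", "value"]


def column_to_fix_first(scores: dict[str, float],
                        targets: dict[str, float]) -> Optional[str]:
    """Return the leftmost column below its target, or None if all are on track."""
    for column in COLUMNS:
        if scores[column] < targets[column]:
            return column
    return None
```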
Identify & Enable Champions
Champions are enthusiastic adopters who can help drive peer adoption across their teams. Identify internal champions in each department as part of your pilot group and equip them early so they can support their teams from day one. Look for people already experimenting with AI tools or who volunteered for the pilot.
- Select 2–3 champions per department or team.
- Give champions early access so they build fluency before launch.
- Equip champions with key talking points on the differences between Claude Cowork and Chat, who to contact for help, and how to report issues.
- Create a dedicated communication channel for champions to share wins, tips, and common questions.
- Recognize and reward champion contributions.
Launch Communications
Stage your communications so users know what’s coming, why it matters, and where to go for help. Claude Cowork works with your files, tools, and browser and hands back finished work — it’s a different experience from asking Claude questions, and your messaging should set that expectation.
Every message should reinforce the delegation model: Claude Cowork produces deliverables, not just answers. Users describe a task, provide context and tools, define what good looks like, and come back to finished work.
Pre-launch (2 weeks before)
- Send a message from leadership explaining what Claude Cowork is, why the org is adopting it, and what users can expect. Emphasize that Claude Cowork is for delegating real work — not just chat.
- Share the training schedule and point users to self-service resources. Let them know who their department champion is.
Launch day
- Send the onboarding guide with install instructions (or confirm the app is already pushed via MDM).
- Announce the support channel and office hours schedule.
- Have champions available in their departments to help with first-time setup and answer questions.
Post-launch (week 1)
- Share early usage tips and quick wins. Highlight specific tasks users have successfully delegated — emphasize the deliverable they received, not just that they used Cowork.
- Surface early success stories from champions or pilot users.
- Send a reminder about training resources and the support channel.
Ongoing
- Share regular tips and feature spotlights (e.g., new plugins, scheduled task patterns, Chrome workflows).
- Announce when new connectors are approved and live. Many connectors are not usable until each user links their own account. Share directions to authenticate if the connector requires individual OAuth setup.
- Publish monthly usage updates to leadership using the metrics defined above.
- Run quarterly reviews to assess adoption progress and recalibrate targets.
Phase 3: Enablement & Training
Without enablement, users may treat Claude Cowork as indistinguishable from Chat. Your enablement program needs to build the muscle for delegation — describing a task, providing context and tools, and coming back to finished work.
Structured Training Programs
- All-Staff 101 sessions: 30–60 minute workshops where every attendee completes a real delegation-style task before the session ends. The task should produce a deliverable — not just a chat response. Cover the interface and file access in the context of completing that task, not as standalone steps.
- Department-level enablement: Customized sessions with exec sponsors, focused on workflows relevant to each team. Each session should center on a real task from the team’s actual work — not a demo walkthrough. Equip teams with ready-to-customize workflow templates and the skills and plugins relevant to their function.
- Office hours: Weekly or biweekly drop-in sessions where users bring real work and get hands-on help from champions.
- LMS integration: Package training into trackable courses to monitor completion rates across departments and identify teams that need additional support.
Self-Service Resources
For end users
- Introduction to Claude Cowork: Self-paced end-user course covering getting started, agents, and plugins.
- Get started with Claude Cowork: Set up Claude Cowork, select folders, and complete your first task.
- Use Claude Cowork safely: Safety model, guardrails, and responsible use guidance for Claude Cowork.
- Use plugins in Claude Cowork: Plugin ecosystem, marketplace, and how to install and use plugins.
For admins
- Use Claude Cowork on Team and Enterprise plans: Enterprise-specific setup, licensing, and admin controls for Claude Cowork.
- Manage plugins for your organization: Marketplace setup, distribution policies, and plugin governance for admins.
- Deploying Claude Enterprise with confidence: Self-paced course on the five decisions that shape a Claude Enterprise rollout.
General AI literacy
- Claude Academy: Interactive courses on AI fundamentals and prompt engineering.
- Collaborating with AI: Broader AI literacy for users new to working with AI.
- Prompt Engineering Guide: Techniques for getting better results from Claude.
- Help Center: Comprehensive documentation and FAQs.
Claude Cowork Features to Cover
These are the key capabilities users should understand.
- File access: Select which folders Claude Cowork can read from and write to. Finished work is delivered directly back to those folders.
- Connectors: Connect your apps and services so Claude can retrieve data and take actions within them.
- Skills: Instruction sets that Claude loads dynamically to improve performance on specialized tasks.
- Plugins and marketplace: Bundles that package skills, connectors, and subagents together. Available through your organization’s private marketplace.
- Scheduled tasks: Tasks that run on demand or automatically on a cadence of your choosing.
- Projects: Group related tasks into workspaces with their own files, context, and memory.
- Claude in Chrome: Use Claude’s capabilities directly in your browser.
Internal Support Channels
- Create a dedicated communications channel for Claude Cowork questions, tips, and troubleshooting. Champions should be active here daily during the first month.
- Run weekly office hours with champions where users can bring real tasks and get live help.
- Integrate with your IT helpdesk so Claude Cowork issues route to the right team, separate from general claude.ai support if possible. Ensure admins go live with clear escalation paths so users know exactly where to report a problem, request access, or ask for more usage.
- Stand up monthly user groups for knowledge sharing — teams that have built useful skills or plugins present to the broader org.
Phase 4: Scaling Adoption
Your pilot validated the approach. Scaling means replicating it — expanding to new teams, demonstrating business impact, and putting governance in place that grows with usage.
Expanding Across Teams
- Prioritize teams whose work regularly produces deliverables — reports, analyses, decks, formatted documents — and who already work in tools with available connectors in claude.ai.
- For each new team: identify 2–3 high-value delegation workflows, appoint a local champion, and deliver tailored onboarding using the department-level enablement sessions from Phase 3.
- Expanding means adding RBAC groups progressively and enabling additional connectors based on each team’s needs.
Measuring Impact
In Phase 2, you defined metrics across three columns: whether people are using it, how deeply, and whether it is paying off. At this stage, shift emphasis to the third column. Focus on outcomes that matter to leadership:
- Pair quantitative data with qualitative examples such as short case studies from team leads illustrating real impact.
- Establish a regular reporting cadence (e.g., quarterly business reviews) to keep stakeholders informed.
Governance
As usage grows, your governance needs grow with it. Start with the org-level controls you configured in Phase 1, then refine as you observe what teams build. Today, some governance happens in-product and some requires manual processes outside of Claude Cowork. Plan for both.
What you can govern in-product today
- Connector access: Org-wide on/off, then per group through custom roles. When you enable a new connector, everyone on a built-in role gets it at once, and so does everyone whose custom role allows it — plan your rollout communications accordingly.
- Spend controls: Group-based spend limits, with an org-wide setting for which limit applies across a user’s groups. An org-level cap overrides individual seat limits.
- Plugin marketplace: Curate which plugins appear in your organization’s marketplace. Configure distribution policies, pre-approve plugins, and use group-level overrides to control availability per team. Works with SCIM groups.
- Skill and plugin publishing: Org-level setting with three values (to find it, search Organization settings for “Publishing”). “Off”: users can’t submit skills or plugins to your organization’s library, though owners can still add them directly. “Requires review”: an owner, or anyone whose role has Libraries set to “Can manage”, approves each submission under Requests before it’s published. “Open”: submissions can publish without review. On Enterprise plans, if no one has chosen a setting, a default applies, and it isn’t the same for every organization, so check what yours is set to.
- Skill and plugin sharing: Skill sharing and Share with groups (off by default) are org-level switches on the same page as Publishing, and custom roles, where you use them, decide who can share.
- RBAC: Control who can access Claude Cowork, Claude Code, and other product surfaces via custom roles assigned to groups. Custom roles apply only to users whose role is set to Custom.
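The skill and plugin publishing setting described above can be sketched as a small lookup. The three setting values and “Can manage” come from the product; the function names and returned labels are hypothetical. An unset value raises an error here on purpose, since the default differs between organizations and should be checked rather than assumed.

```python
from typing import Optional


def submission_outcome(setting: Optional[str]) -> str:
    """What happens when a user submits a skill or plugin (labels are assumptions)."""
    outcomes = {
        "Off": "not allowed",           # owners can still add items directly
        "Requires review": "pending",   # waits under Requests for approval
        "Open": "can publish",          # no review step
    }
    if setting not in outcomes:
        raise ValueError("check the Publishing value in Organization settings")
    return outcomes[setting]


def can_approve(is_owner: bool, libraries_permission: Optional[str]) -> bool:
    """Owners, or roles with Libraries set to "Can manage", approve submissions."""
    return is_owner or libraries_permission == "Can manage"
```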
Ongoing governance practices
- Maintain an allowlist of approved connectors, routing new requests through your standard change management process.
- Run quarterly curation reviews to archive stale skills and promote high-value workflows to official plugins. Champions can drive this process.
- Review data policies and audit cadences at each stage of rollout as the user base expands.
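Part of these reviews can be prepared with a script. A minimal sketch that takes as input your list of enabled connectors and, for each skill, a last-used date and session count. The 90-day staleness window, the 50-session promotion threshold, and all names are hypothetical starting points.

```python
from datetime import date


def connector_drift(enabled: set[str], approved: set[str]) -> dict[str, list[str]]:
    """Compare what is enabled against the approved allowlist."""
    return {"unapproved": sorted(enabled - approved),
            "approved_not_enabled": sorted(approved - enabled)}


def curation_candidates(skills: dict[str, tuple[date, int]], today: date,
                        stale_days: int = 90,       # assumed window
                        promote_sessions: int = 50  # assumed threshold
                        ) -> dict[str, list[str]]:
    """skills maps name -> (last_used, sessions this quarter)."""
    archive, promote = [], []
    for name, (last_used, sessions) in sorted(skills.items()):
        if (today - last_used).days > stale_days:
            archive.append(name)
        elif sessions >= promote_sessions:
            promote.append(name)
    return {"archive": archive, "promote": promote}
```

Treat the output as a shortlist for champions to review, since a rarely used skill (a year-end report, for example) can still be valuable.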
Capability Governance
Go live with the full platform
Claude Cowork’s value comes from capabilities working together — file access, connectors, skills, and code execution combine to produce finished work. As you scale, evaluate these additional capabilities as governance decisions, not just feature toggles:
- Memory: Enables Claude Cowork to retain context across sessions. Evaluate what level of persistent context fits your data policies.
- Network egress: Controls what Claude Cowork can reach when running code. Your network and data policies should drive this.
- Web search: Lets Claude search the web in Chat and Claude Cowork. Network egress doesn’t govern it: Owners switch it on or off in Organization settings > Capabilities, and users on a custom role also need a role that grants it.
- Office agents (Claude across apps): Lets Claude work across applications. Consider whether your teams’ workflows cross application boundaries.
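Network egress and web search are easy to conflate, so it may help to see them as two independent checks. A minimal sketch of the web search check, which takes no egress allowlist as input; the function and parameter names are hypothetical.

```python
def can_web_search(org_setting_on: bool, role_type: str,
                   role_grants_web_search: bool) -> bool:
    """Web search ignores the egress allowlist entirely."""
    if not org_setting_on:
        return False
    # Custom roles also need a role that grants web search.
    return role_type == "built_in" or role_grants_web_search
```

An empty egress allowlist therefore does not stop web search; if your policy forbids both, restrict each one separately.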
Building a Lasting Program
Scaling Claude Cowork isn’t a one-time launch; it’s an ongoing program. The organizations that see compounding value are the ones that treat adoption as a discipline: continuously surfacing new use cases, curating the best workflows into reusable skills, and feeding what teams learn back into the enablement program.
For the full operational playbook (program ownership models, champion councils, quarterly review cadences, and long-term sustaining frameworks), see Scaling workflows with Claude Cowork at your organization.