Deployment, Configuration, and Adoption Playbook
This guide walks you through the four phases of a successful Claude Enterprise deployment: Technical Setup, Change Management & Launch, Enablement & Training, and Scaling Adoption. It also covers Claude.ai and Claude Code access controls, configuration options, and seat management.
Phase 1: Technical Setup
Complete these technical configuration steps before launching Claude to your organization.
Authentication & Access
Claude Enterprise supports SAML 2.0 and OIDC (OpenID Connect) for single sign-on (SSO). See Setting Up SSO for detailed configuration steps.
Configure SSO in this order:
- Verify your domain: Single sign-on can't be configured until the domain is verified.
- Test SSO: Configure with a small pilot group before broad rollout.
- Enforce SSO: Require SSO for all access once configuration is validated.
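Because SSO is blocked until the domain is verified, it can help to confirm the verification record is visible before retrying in the admin console. The following is a minimal sketch, assuming verification uses a DNS TXT record (an assumption; follow Setting Up SSO for the actual method). The function name, token, and sample records are hypothetical.

```shell
# has_txt_token TOKEN: read DNS TXT records on stdin; succeed if one contains TOKEN.
# Assumption: the domain is verified through a DNS TXT record.
has_txt_token() {
  grep -Fq -- "$1"   # -F: match the token literally, not as a regex
}

# Hypothetical token and sample TXT lookup output.
token='example-verification-token-123'
sample='"v=spf1 -all"
"example-verification-token-123"'

if printf '%s\n' "$sample" | has_txt_token "$token"; then
  echo "record published"
else
  echo "record missing"
fi
```

Against a live domain, you could pipe in a real lookup instead of the sample: `dig +short TXT example.com | has_txt_token "$token"`.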
User Provisioning Options
Choose your provisioning method based on your organization's needs. See User Provisioning Overview for setup instructions.
- SCIM (recommended): System for Cross-domain Identity Management enables automatic sync from your identity provider (IdP). See SCIM Setup Guide.
- Just-in-Time (JIT): Users are created upon first SSO login. Simple to set up but offers less control over access.
- Manual: Admin-managed invitations via the Admin Console. Best for small, controlled pilots.
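To show why SCIM gives more control than JIT, here is a sketch of two generic SCIM 2.0 request bodies an IdP typically sends: one to create a user and one to deactivate a user. These follow the SCIM standard in general; which attributes Claude Enterprise expects is not shown here, and the function names and email address are hypothetical. In practice your IdP builds these messages for you.

```shell
# Generic SCIM 2.0 bodies for illustration; helper names are hypothetical.

# Body for POST /Users: create an active user. Assumes the input needs no JSON escaping.
scim_create_user() {
  printf '{"schemas":["urn:ietf:params:scim:schemas:core:2.0:User"],"userName":"%s","active":true}\n' "$1"
}

# Body for PATCH /Users/{id}: mark an existing user inactive.
scim_deactivate_user() {
  printf '%s\n' '{"schemas":["urn:ietf:params:scim:api:messages:2.0:PatchOp"],"Operations":[{"op":"replace","path":"active","value":false}]}'
}

scim_create_user 'ana@example.com'
scim_deactivate_user
```

The second message is the key difference: the IdP can push a deactivation at any time, whereas JIT acts only when a user logs in.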
Decide whether to claim your domain. Claiming is optional and separate from verifying. Turning it on moves the personal accounts on your verified domain into your organization; without it, those accounts stay outside your organization. Restricted organization creation still stops new ones from being created, so turn that setting on either way. Claiming requires restricted organization creation, enforced SSO, and SCIM or JIT provisioning, and it cannot be reversed. See Claim and migrate accounts on your domain.
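Since claiming cannot be undone, it is worth checking the three prerequisites explicitly first. This minimal sketch encodes them as a checklist; the function name and its yes/no inputs are hypothetical, and you supply the values by hand from your admin settings.

```shell
# ready_to_claim RESTRICTED SSO PROVISIONING (hypothetical helper)
#   RESTRICTED:   yes if restricted organization creation is on
#   SSO:          yes if SSO is enforced
#   PROVISIONING: scim, jit, or manual
ready_to_claim() {
  missing=''
  [ "$1" = yes ] || missing="$missing restricted-org-creation"
  [ "$2" = yes ] || missing="$missing enforced-sso"
  case "$3" in
    scim|jit) ;;                              # either method satisfies the requirement
    *) missing="$missing scim-or-jit" ;;      # manual invitations do not
  esac
  if [ -z "$missing" ]; then echo 'ready'; else echo "missing:$missing"; fi
}

ready_to_claim yes yes scim    # ready
ready_to_claim yes no manual   # missing: enforced-sso scim-or-jit
```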
Security & Compliance
Review security details at the Anthropic Trust Center and in the Enterprise Plan Overview. Claude Enterprise includes these security and compliance features:
- Data retention: Conversations are retained per your policy and can be exported via the Compliance API. The Compliance API, alongside Audit Logs, also provides activity logging for security monitoring.
- No model training: By default, your organization's data is not used to train Claude models.
- Role-based access: Primary Owner, Owner, Admin, and User roles set each member's baseline permissions. On Enterprise plans, custom roles assigned to groups control feature access group by group. See Member Roles Guide.
Pre-Launch Checklist
- Identity management considerations reviewed before setup (see Important Considerations)
- Domain verified, then SSO configured and tested (see Setting Up SSO)
- User provisioning configured (see Provisioning Guide)
- Security review completed with IT and information security teams
- Data retention policies documented
- Compliance API and audit log access configured (see Compliance API and Audit Logs)
- Connectors set up (see Information on Connectors)
- Admin roles assigned (see Member Roles)
- Claude Code seat configuration completed (see next section)
Claude Code Access & Seat Configuration
Understanding Claude Enterprise Seat Types for Claude Code
Claude Enterprise offers different seat types depending on your pricing model. The following table summarizes the options and their Claude Code access implications:
| Pricing Model | Seat Type | Claude Code Access |
|---|---|---|
| Seat-Based (Legacy) | Standard | No |
| Seat-Based (Legacy) | Premium | Yes |
| Usage-Based | Chat | No |
| Usage-Based | Chat + Code | Yes |
| Usage-Based | Claude Enterprise | Yes |
Admin Steps to Enable Claude Code
Follow these steps to enable Claude Code access for your users:
- Go to Organization settings > Members in your Claude Enterprise admin console.
- For legacy seat-based plans: Assign Premium seats to users who need Claude Code access. Only Owners and Primary Owners can purchase more seats; Admins and above can change a member's seat type.
- For usage-based plans: Make sure each user who needs Claude Code has a seat type that includes it; the article Use Claude Code with your Team or Enterprise plan lists which seats do. Then set spend limits for the organization, for groups, or for individual members; if none are set, spend isn't capped. See how spend limits work.
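For a large roster, you can find mismatches before editing seats one by one. The sketch below lists users who need Claude Code but hold a seat type without it, using the seat table's Premium, Chat + Code, and Claude Enterprise entries as the seats that include access. The CSV layout, function name, and sample rows are hypothetical, not an admin console export format.

```shell
# seats_to_change: read a roster CSV on stdin, print users whose seat lacks Claude Code.
# Assumed (hypothetical) columns: email,seat_type,needs_code
seats_to_change() {
  awk -F, '
    NR == 1 { next }                       # skip the header row
    $3 != "yes" { next }                   # user does not need Claude Code
    $2 == "Premium" || $2 == "Chat + Code" || $2 == "Claude Enterprise" { next }
    { print $1 }                           # needs access, seat does not include it
  '
}

# Hypothetical sample roster.
roster='email,seat_type,needs_code
ana@example.com,Premium,yes
ben@example.com,Chat,yes
cam@example.com,Standard,no'

printf '%s\n' "$roster" | seats_to_change   # ben@example.com
```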
User Authentication for Claude Code
Share the following steps with end users to connect Claude Code to their enterprise account:
- Install Claude Code: Run the command below that corresponds to your operating system.
  - macOS / Linux / WSL:
    curl -fsSL https://claude.ai/install.sh | bash
  - Windows (PowerShell):
    irm https://claude.ai/install.ps1 | iex
- Start Claude Code: Type "claude" in your terminal.
- Select login method: Choose "Claude account with subscription".
- Authenticate via Enterprise SSO with your corporate credentials.
- Your seat subscription will be linked to Claude Code automatically upon successful authentication.
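If the "claude" command doesn't start after installation, a quick first check is whether the shell can find it at all. This minimal sketch for macOS, Linux, or WSL uses the standard `command -v` builtin; the helper name is hypothetical.

```shell
# check_cli NAME (hypothetical helper): report whether NAME resolves to a command.
check_cli() {
  if command -v "$1" >/dev/null 2>&1; then
    echo 'installed'
  else
    echo 'not on PATH'
  fi
}

check_cli claude
```

A "not on PATH" result often means the terminal was opened before the install finished updating the environment, so opening a new terminal is a reasonable next step.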
Admin Monitoring for Claude Code
Monitor and manage Claude Code usage across your organization:
- Navigate to Analytics > Claude Code to view usage analytics
- Monitor usage across all surfaces (Claude.ai + Claude Code)
Phase 2: Change Management & Launch
A successful Claude deployment requires thoughtful change management to drive adoption and demonstrate value.
Define Success Metrics
Establish clear metrics to measure the success of your Claude deployment:
| Metric Category | Metric | Target | Measurement Method |
|---|---|---|---|
| Activity | Weekly Active Users | 70% of licensed seats | Admin Dashboard |
| Activity | Messages per User per Week | 25+ messages | Usage Analytics |
| Activity | Feature Adoption (Projects, Artifacts) | 40% of active users | Feature Analytics |
| Impact | Time Saved per User per Week | 3+ hours | User Survey |
| Impact | User Satisfaction Score | 4.0+ / 5.0 | Quarterly Survey |
| Impact | Tasks Augmented by Claude | 5+ per week | User Self-Report |
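The three activity targets can be scored from one week of per-user data. The sketch below assumes a hypothetical CSV layout (not an actual analytics export), treats anyone with at least one message as active, and averages messages over active users; all three are assumptions you should align with your own definitions. The sample rows are illustrative only.

```shell
# score_activity SEATS (hypothetical helper): read one week of usage CSV on stdin.
# Assumed columns: email,messages,used_projects_or_artifacts
score_activity() {
  awk -F, -v seats="$1" '
    # Assumption: a user with one or more messages counts as active.
    NR > 1 && $2 > 0 { active++; msgs += $2; if ($3 == "yes") feature++ }
    END {
      if (seats <= 0 || active == 0) { print "no data"; exit }
      wau  = 100 * active / seats      # target: 70% of licensed seats
      avg  = msgs / active             # target: 25+ messages
      feat = 100 * feature / active    # target: 40% of active users
      printf "wau_pct=%.1f %s\n", wau, (wau >= 70 ? "met" : "below")
      printf "msgs_per_user=%.1f %s\n", avg, (avg >= 25 ? "met" : "below")
      printf "feature_pct=%.1f %s\n", feat, (feat >= 40 ? "met" : "below")
    }
  '
}

# Hypothetical sample: 4 licensed seats, 3 active users.
usage='email,messages,used_projects_or_artifacts
ana@example.com,30,yes
ben@example.com,40,no
cam@example.com,20,no
dee@example.com,0,no'

printf '%s\n' "$usage" | score_activity 4
# wau_pct=75.0 met
# msgs_per_user=30.0 met
# feature_pct=33.3 below
```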
Identify & Enable Champions
Champions are enthusiastic early adopters who can help drive adoption across their teams:
- Select 2–3 champions per department or team
- Provide champions with early access and advanced training
- Equip champions with talking points and demo guidance
- Create a champions Slack channel or Teams group for peer support
- Recognize and reward champion contributions to adoption
Launch Communications
Plan a multi-channel communication strategy for your launch:
- Pre-Launch (2 weeks before): Communications highlighting benefits and use cases
- Launch Day: Executive announcement, getting started guide, training schedule
- Post-Launch (Week 1): Tips and tricks, success stories from pilot users
- Ongoing: Weekly tips, monthly newsletters, quarterly business reviews
Phase 3: Enablement & Training
Provide comprehensive training resources to help users get the most from Claude.
Structured Training Programs
Deploying Claude is a technical milestone, but adoption depends on whether people know how to use it effectively. A structured training program ensures users move past initial curiosity into productive, habitual use — and reduces the support burden on your IT and champion teams.
- All-Staff 101 Sessions: Workshops (30–60 min) covering the basics — navigating the interface, writing effective prompts, and using core features like Projects and Artifacts. Run at launch and repeat for new hire cohorts.
- Department-Level Enablement: Targeted sessions built around each team's actual workflows, with an executive sponsor to signal leadership support. Partner with team leads to identify high-value use cases and provide ready-to-use prompt templates. Schedule a follow-up 2–4 weeks later to address questions from real usage.
- Office Hours: Weekly or biweekly drop-in sessions where users bring real work and get hands-on help from champions. Especially valuable in the first 30–60 days.
- LMS Integration: If your organization uses an LMS, package Claude training into trackable courses to monitor enablement coverage and tie completion to access or feature rollout milestones.
Self-Service Learning Resources
Direct users to these Anthropic-provided learning resources:
- Claude Academy: Interactive courses covering Claude fundamentals, prompt engineering, and advanced features
- Use Case Library: Curated examples of Claude applications across different business functions
- Help Center: Comprehensive documentation and FAQs on Claude Enterprise
- Docs Site: Comprehensive support for Claude Code and API use
Feature-Specific Guides
Ensure users understand key enterprise features:
- Projects: Organize conversations by topic, client, or workflow. Projects maintain context across conversations and can be shared with team members.
- Artifacts: Create and iterate on documents, code, analyses, and visualizations within conversations. Artifacts can be exported and shared.
- Skills: Folders of instructions, scripts, and resources that Claude loads dynamically to improve performance on specialized tasks.
- Enterprise Search: Connect internal knowledge bases and documents to Claude for organization-specific answers. Supports various file formats and integrations.
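To make the idea of a Skill as a folder concrete, here is a minimal scaffolding sketch. It assumes the folder holds a SKILL.md file with name and description front matter, plus optional subfolders; check the Skills documentation for current requirements. The helper name, subfolder names, and example Skill are hypothetical.

```shell
# make_skill ROOT NAME DESCRIPTION (hypothetical helper): scaffold a Skill folder.
# Assumption: instructions live in SKILL.md with name/description front matter.
make_skill() {
  mkdir -p "$1/$2/scripts" "$1/$2/resources"   # illustrative subfolder names
  cat > "$1/$2/SKILL.md" <<EOF
---
name: $2
description: $3
---
Write the step-by-step instructions for this task here.
EOF
}

root=$(mktemp -d)   # scratch location for the example
make_skill "$root" weekly-report 'Drafts the weekly status report in the team format'
cat "$root/weekly-report/SKILL.md"
```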
Claude Code Training Resources
Provide these resources to help users get started with Claude Code:
- Quick Start Guide
- Claude Code Walkthrough
- Mastering Claude Code in 30 minutes
- Claude Code: DeepLearning.ai Short Course
- Claude Code Best Practices
- Building and Prototyping with Claude Code
Internal Support Channels
Establish ongoing support infrastructure for your Claude users:
- Dedicated Slack/Teams channel for Claude questions and tips
- Weekly office hours with champions or power users
- IT helpdesk integration for access and technical issues
- Monthly user group meetings to share best practices
- Dedicated Claude Code support channel for developer-specific questions
Phase 4: Scaling Adoption
After initial deployment, focus on expanding usage, building internal ownership, and demonstrating sustained value across the organization.
Expanding Across Teams
Prioritize teams with strong use case fit and willing champions. For each new team:
- Conduct a brief needs assessment to identify high-value workflows
- Provision seats (including Claude Code for developer teams) and deliver tailored onboarding
- Appoint a local champion to drive adoption and share early wins across the organization
Measuring Impact
Shift from tracking activity metrics to demonstrating business value. Focus on outcomes that matter to leadership:
- Track adoption (active users, department penetration, feature usage) via the Admin dashboards and API
- Measure productivity gains (hours saved, tasks augmented) through periodic user surveys
- Pair quantitative data with qualitative examples – short case studies from team leads illustrating real impact
- Establish a regular reporting cadence (e.g., quarterly business reviews) to keep stakeholders informed
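Department penetration is a useful figure for these reviews because it shows where adoption lags. The sketch below defines it as active users divided by seats in each department, which is an assumption; the CSV layout, helper name, and sample rows are hypothetical rather than an Admin dashboard or API format.

```shell
# dept_penetration (hypothetical helper): read a CSV on stdin, print percent active per department.
# Assumed columns: email,department,active
dept_penetration() {
  awk -F, '
    NR > 1 { seats[$2]++; if ($3 == "yes") active[$2]++ }   # tally per department
    END { for (d in seats) printf "%s %.0f%%\n", d, 100 * active[d] / seats[d] }
  ' | sort   # awk array order is unspecified, so sort for a stable report
}

# Hypothetical sample data.
members='email,department,active
ana@example.com,Engineering,yes
ben@example.com,Engineering,yes
cam@example.com,Sales,yes
dee@example.com,Sales,no'

printf '%s\n' "$members" | dept_penetration
# Engineering 100%
# Sales 50%
```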
Feature Rollout & Governance
Introduce advanced capabilities gradually so teams can build confidence without feeling overwhelmed. A natural progression might move from core features (Projects, Artifacts, Connectors) to intelligence features (Enterprise Search, Research) to integrations (Claude Code, Skills) and finally to automation (scheduled tasks, custom connectors).
As usage grows, revisit your governance posture:
- Review data retention policies, audit log cadences, and project visibility defaults
- Maintain an allowlist of approved connectors and extensions, routing new requests through your standard IT governance process
- Configure usage guardrails to manage consumption as the user base expands
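The connector allowlist can be as simple as a version-controlled text file that incoming requests are triaged against. This minimal sketch assumes one connector name per line; the helper name and the sample entries are hypothetical, and it sorts requests only, without enforcing anything in Claude.

```shell
# review_connectors ALLOWLIST (hypothetical helper): read requested names on stdin.
review_connectors() {
  while IFS= read -r name; do
    [ -n "$name" ] || continue               # skip blank lines
    if grep -Fxq -- "$name" "$1"; then       # -Fx: literal, whole-line match
      echo "approved: $name"
    else
      echo "needs review: $name"             # route to IT governance
    fi
  done
}

# Hypothetical allowlist, one name per line.
allowlist=$(mktemp)
printf '%s\n' 'Google Drive' 'GitHub' 'Microsoft 365' > "$allowlist"

printf '%s\n' 'GitHub' 'Internal Wiki' | review_connectors "$allowlist"
# approved: GitHub
# needs review: Internal Wiki
```

Whole-line matching keeps a partial name such as "Git" from passing as an approved "GitHub" entry.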
Sustaining Momentum
Long-term success depends on building internal ownership and feedback loops:
- Designate a program owner and consider forming a lightweight Center of Excellence to curate prompts, Skills, and playbooks
- Run periodic user surveys, champion roundtables, and usage analytics reviews to surface what's working and what needs attention
- Refresh training materials quarterly to reflect new features and lessons learned
- Incorporate Claude onboarding into your standard new hire orientation
- At each phase of rollout, consider a brief retrospective:
  - What use cases emerged?
  - What barriers remain?
  - What should change for the next phase?
Appendix: Resource Directory
A comprehensive directory of support, training, and enablement resources for Claude Enterprise administrators and end users.
Getting Started
Essential resources for new deployments and first-time users:
- Getting started with Claude: First steps, basic navigation, and starting your first conversation
- What are some things I can use Claude for? Common use cases including writing, analysis, coding, research, and creative tasks
- What is the Enterprise plan? Enterprise features including SSO, SCIM, audit logs, custom retention, and dedicated support
- Release Notes: Chronological log of new features, improvements, and changes across all Claude products
- How to get support: Contacting Anthropic support, submitting tickets, and self-service resources
Training & Enablement
Resources to upskill your organization on Claude:
- Claude Academy: Self-paced courses on prompt engineering, Claude features, and best practices
- Prompt Engineering Guide: Comprehensive documentation on advanced prompt engineering techniques
- Introduction to Prompt Design: Foundational prompt engineering principles
- Claude Enterprise Help Center: Central hub for all Claude help articles and documentation
- Use Case Library: Real-world examples of how organizations use Claude
Identity & Access Management
- Identity Management: SSO setup (SAML 2.0 / OIDC), JIT and SCIM provisioning, and IdP migration
- Restrict access with IP allowlisting: Network-level access control by restricting Claude to approved IP ranges
- Enforce Tenant Restrictions: Prevent users from accessing unauthorized Claude organizations from your network
- Configuring session security settings: Session timeout, re-authentication, and session management policies
User & Seat Management
- Managing members on Team and Enterprise plans: Inviting, removing, and managing user roles from the admin console
- Roles and Permissions: Primary Owner, Owner, Admin, and User permission levels
- Purchasing and managing seats: Seat allocation, scaling, and license management
- Find and join your organization: How end users discover and join their company's Claude organization
- Migrating individual accounts to Enterprise: Migration paths and data handling when transitioning plan types
- What happens to a user's data when removed? Data retention and cleanup policies when removing users
Governance & Compliance
- Exporting organization data: Bulk data export for compliance, migration, or backup
- Usage analytics: Dashboard for tracking adoption, usage patterns, and seat utilization
- Audit logs: Track user activity, conversation events, and admin changes
- Custom Data Retention Controls: Configure retention windows from 30 days to indefinite
- Compliance API: Programmatic access for DLP, eDiscovery, and regulatory needs
- HIPAA-ready Enterprise plans: HIPAA compliance capabilities, BAA availability, and healthcare configuration
- Business Associate Agreements (BAA): How to request and execute a BAA with Anthropic
- Security & Compliance Overview (Trust Center): Certifications (SOC 2 Type II, CSA STAR), pen test reports, and compliance documentation
Billing & Usage
- Enterprise billing: Billing structure, invoicing, and payment options
- Usage credits: Buying and tracking usage credits, and reviewing members' requests for more
- Usage limits and best practices: Tips for staying within limits and optimizing conversation efficiency
Admin Controls
- Project visibility and sharing: Admin controls for project sharing policies
- Control project sharing for your organization: Turn off project sharing or public projects, for the whole organization or by role
- Managing user feedback settings: Configure whether user feedback is shared with Anthropic
- Cowork for Enterprise: Enabling and configuring Cowork mode for your organization
- Visual and interactive content controls: Admin controls for visual content generation features
Projects & Knowledge Management
- What are projects? Persistent workspaces for grouping conversations, uploading reference files, and setting custom instructions
- How can I create and manage projects? Creating projects and organizing them across different roles and workflows
- RAG for projects: How Claude searches uploaded project files for grounded, accurate responses
- Chat search and memory: Search past conversations and let Claude remember key details across sessions
Content Creation & Artifacts
- What are artifacts? What artifacts are, the kinds Claude makes, and how to edit and share them
- Artifacts admin guide for Team and Enterprise plans: Which templates members can use, who can share outside the organization, and where to change each setting
- Create and edit files with Claude: Generate Word docs, spreadsheets, presentations, and other file types
- Visual and interactive content: Charts, diagrams, interactive web apps, and visual outputs
- Uploading files to Claude: Supported file types, size limits, and best practices
Research & Reasoning
- Using Research: Deep research mode that searches the web and synthesizes findings into comprehensive reports
- Web search: Real-time web search to supplement Claude's knowledge with current information
- Extended thinking: Step-by-step reasoning for complex problems
- When to use search vs. thinking vs. Research: Decision guide for choosing the right tool
Skills & Customization
- What are Skills? Reusable instruction sets that teach Claude specialized workflows and domain expertise
- How to create custom Skills: Build skills through natural conversation or manual configuration
- Provisioning Skills for your organization: Deploy skills across teams and manage the organizational skills catalog
Cowork & Desktop Agent
- Getting started with Cowork: Desktop agent mode where Claude creates files, runs code, and automates workflows
- Using Cowork safely: Safety guidelines and sandboxing details
Personalization
- Personalization features: Memory, preferred name, and options that shape Claude's responses
- Custom styles: Create and apply response styles (concise, detailed, formal, casual, etc.)
- Language preferences: Multilingual support and language settings
Enterprise Search & Data
- Using Enterprise Search: Search across connected organizational data sources within Claude
Integration Overview
- When to use desktop vs. web connectors: Comparison of web-based (Remote MCP) and desktop connector architectures
- Interactive Connectors: Connectors that let Claude take actions (not just read data) in external tools
- Claude Tag: Use Claude Tag to bring Claude into Slack
Pre-Built Connectors
Ready-to-use integrations with popular enterprise tools:
- Google Drive: Access, search, and reference Google Drive files in conversations
- GitHub: Browse repos, review PRs, search code, and manage issues
- Microsoft 365: Connect Outlook, OneDrive, Teams, and other M365 services
- Microsoft 365 Security Guide: Data handling, permissions, and security architecture for the M365 connector
- All pre-built web connectors: Full list of available pre-built connectors using Remote MCP
Custom Connectors
Build your own connectors for proprietary or specialized tools:
- Building custom connectors: Technical guide for developing and deploying Remote MCP server connectors
- Building desktop extensions with MCPB: MCPB tooling for installable desktop extensions
Desktop & Browser
- Claude Desktop: Installation, enterprise deployment (Windows/macOS via MDM), managed configuration, and extension allowlists
- Claude in Chrome: Browser extension setup, permissions, admin controls, safety best practices, and troubleshooting
Mobile
- Claude Mobile Apps: iOS and Android installation, voice mode, dictation, widgets, and shortcuts
Productivity Suites
- Claude in Excel: AI-powered formulas, data analysis, and chart creation within Excel
- Claude in PowerPoint: Generate and edit slide decks directly inside PowerPoint
Developer Tools
- Claude in Xcode: Code completion, debugging, and refactoring in Apple's Xcode IDE
- Claude in Microsoft Foundry: Access Claude models through Microsoft Foundry
Claude Code Setup & Configuration
- Claude Code: Team/Enterprise setup, model configuration, security reviews, and usage analytics
- Using Claude Code with Team or Enterprise Plan: Configuration and deployment for organizational plans
- Claude Code Usage Analytics: Track adoption and usage across your organization
- Claude Code Troubleshooting: Common issues, fixes, and debugging steps
Claude Code Training
- Claude Code in Action (Claude Academy): Self-paced course on Claude Code workflows
Function-Specific Guides
Share these guides with team leads to accelerate adoption in their departments:
- Claude for Engineering Teams: Code review, debugging, architecture, and technical workflows
- Claude for Marketing Teams: Content creation, campaign analysis, and brand voice
- Claude for Sales Teams: Outreach drafting, research, and pipeline management
- Claude for Product Management: PRDs, competitive analysis, and user research synthesis
- Claude for Human Resources: Policy drafting, interview prep, and employee communications
Industry Solutions
Specialized resources and connectors for regulated and vertical industries:
- Claude for Financial Services: Getting started, workflows, prompting strategies, skills, and market data connectors (FactSet, S&P Global, Moody's, Morningstar, PitchBook, LSEG, Aiera, Daloopa)
- Claude for Life Sciences: Getting started plus connectors for BioRender, PubMed, Benchling, Synapse.org, 10x Genomics, and Scholar Gateway
- Claude for Education: Admin deployment guide, Canvas LTI integration, FERPA-compliant data controls, and end-user FAQs
- Claude for Nonprofits: Getting started plus connectors for Benevity, Blackbaud, and Candid
Privacy & Data Handling
- Privacy practices: How Anthropic handles user data, model training, and privacy controls
- Who can view my conversations? Data visibility, access controls, and conversation privacy by plan type
- Data ownership for teams: Data ownership policies for organizational plans
- Data Processor vs. Controller: GDPR role clarification for Anthropic's data handling
- Data deletion for Enterprise: Data deletion requests and processes for organizational plans
- Data Processing Addendum (DPA): Where to view the DPA, which is automatically incorporated into the Commercial Terms of Service
- Safeguards: Usage policy, safeguard appeals, agent guidelines, content reporting, and vulnerability reporting
Troubleshooting
Common issues and resolution guides:
- Understanding error messages: Decode common error messages and their solutions
- Incorrect or misleading responses: Understanding hallucinations and how to get more accurate answers
- Content filtering errors: Why outputs may be blocked and how to adjust your approach
Video Tutorials
Share these video walkthroughs with your team for visual, hands-on learning.
Getting Started Videos
- Getting started with Claude.ai: Interface walkthrough, first conversation, and key features
- Intro to Artifacts: Creating and using artifacts in conversations
- Intro to Projects: Setting up and managing projects
- Intro to Connectors: Connecting external tools and data sources
- Using Research: Demo of deep research capabilities
Feature Deep Dives
- Connect your tools for a smarter AI companion: Setting up integrations for enhanced capabilities
- Create and edit files to eliminate busy work: Document automation with Claude's file creation features
- Prototype AI apps with artifacts: Building functional app prototypes using artifacts
- Teach Claude your way of working using skills: Creating and applying skills for consistent outputs
- Create a skill through conversation: Building skills via natural conversation
- Claude in Chrome: Walkthrough of the Claude in Chrome extension
Integration Tutorials
- Using the GitHub integration: GitHub connector setup and usage
- Using the Google Docs integration: Working with Google Docs in Claude
Function & Industry Videos
- Claude for Engineering: Code review, debugging, architecture, and technical workflows
- Claude for Marketing: Content creation, campaign analysis, and brand voice
- Claude for Sales: Outreach drafting, research, and pipeline management
- Claude for Product Management: PRDs, competitive analysis, and user research synthesis
- Claude for Human Resources: Policy drafting, interview prep, and employee communications