How to use this kit
This kit gives Claude Enterprise admins what they need to tell employees about the unified Claude experience and roll it out in stages. Copy any piece, fill in the bracketed blanks, and send it under your own name.
Unified Claude isn't yet available for organizations using zero data retention for Claude Code, the HIPAA-ready configuration, or customer-managed encryption keys, so this kit doesn't apply to them.
| Piece | Who it's for | When to use it |
|---|---|---|
| Announcement template | All employees | A few days before each group gets access |
| What's changing for you | All employees | Linked from the announcement |
| Quick-start | All employees | The first week each group has access |
| End-user FAQ | All employees | Linked from the announcement and your intranet |
| Rollout plan template | Admins and IT | When you plan your pilot and org-wide rollout |
| IT helpdesk cheat sheet | Your internal support team | Before the pilot starts |
Announcement template
Send this a few days before each group gets access. There is an email version and a shorter version for your internal messaging tool.
Subject: Chat and Cowork are becoming one Claude on [date]
Body:
Hi team,
Starting [date], Claude will work a little differently. Chat and Cowork are coming together into one experience, so you no longer pick between them before you start.
What changes
- You ask in one place. Claude decides whether it's a quick answer or a bigger task.
- For bigger tasks, Claude does the work and gives you a finished document, analysis or deck to review.
- Tasks run in the cloud, so you can start on your computer and pick up on web or mobile.
What stays the same
- Your chats, projects, connectors and skills carry over.
- A quick question still gets a quick answer.
When
[Pilot group or team] starts on [date]. Everyone else follows on [date].
What to do
There is nothing to install. If you don't see the new experience on your start date, refresh the Claude app. Then try handing Claude one task you'd normally build yourself this week.
Read [What's changing for you] and the [FAQ] for more. Questions go to [messaging channel or helpdesk contact].
[Your name]
Short internal message
Heads up: starting [date], Chat and Cowork in Claude become one experience. You ask in one place, and Claude decides whether it's a quick answer or a bigger task it should run for you. Your chats, projects, connectors and skills carry over, and there's nothing to install. Details: [link to What's changing for you]. Questions: [channel]
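Admins: if you send the announcement to several groups, a short script can fill the bracketed blanks and stop you from sending one with a blank left in it. This is a minimal sketch, not part of any Claude product. The `fill` helper, the team name and the dates are hypothetical. It assumes every bracketed phrase in the text is a blank to fill.

```python
import re

# Matches a bracketed blank such as [date] and captures its label.
# Assumption: every bracketed phrase in the template is a blank.
BLANK = re.compile(r"\[([^\]]+)\]")


def fill(template, values):
    """Hypothetical helper: replace each blank with its next value, in order."""
    # Copy the lists so the caller's values are not consumed.
    queues = {label: list(items) for label, items in values.items()}

    def substitute(match):
        label = match.group(1)
        if not queues.get(label):
            # Fail instead of returning text with an unfilled blank.
            raise ValueError(f"no value left for [{label}]")
        return queues[label].pop(0)

    return BLANK.sub(substitute, template)


# The "When" line from the email. The team and dates are made-up examples.
when_line = "[Pilot group or team] starts on [date]. Everyone else follows on [date]."
filled = fill(
    when_line,
    {"Pilot group or team": ["Finance"], "date": ["March 3", "March 24"]},
)
print(filled)  # Finance starts on March 3. Everyone else follows on March 24.
```

Values are listed in order because the email uses [date] for two different dates: the pilot start and the start for everyone else.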
What's changing for you
Chat and Cowork are now one Claude. You start every conversation the same way, and Claude moves into a bigger task only when the work needs it.
What changes
- You don't choose first. Chat and Cowork are no longer separate options to pick between. Ask for what you need.
- Claude can do the whole task. When a request needs code or files, Claude does the work and returns a finished document, analysis or deck for you to review.
- Tasks continue across devices. Tasks run in the cloud, so you can start on desktop and pick up on web or mobile.
What stays the same
- A quick question still gets a quick answer.
- Your chats, projects and session history carry over.
- Most scheduled tasks keep running with no changes. Tasks that use files or tools on your computer need that computer on and the Claude desktop app open.
- Your connectors, skills and plugins carry over. Some local tools need the Claude desktop app open on your computer.
- Local folders and applications stay available through the Claude desktop app, if your organization allows it.
Staying in control
By default, Claude works on files and code in its cloud workspace on its own and asks before most actions outside it. You review what Claude makes before you use or share it.
Quick-start
Five things to try in your first week. Each one takes a few minutes.
- Ask a quick question. Use Claude the way you do today. A quick question still gets a quick answer.
- Hand over a whole piece of work. Pick a report or deck you'd normally build yourself and ask Claude for the finished version.
- Step away and come back. Start a task on your computer, then check on it from web or mobile.
- Ask for changes. Review what Claude made and ask for edits in the same conversation.
- Make it repeat. Ask Claude to run the same task on a schedule, if your organization has turned on scheduled tasks for you.
Starter prompts by team
| Team | Try this |
|---|---|
| Sales | "Review these call notes and draft a follow-up email and a one-page account summary." |
| Finance | "Analyze this spreadsheet, flag the three biggest variances from last quarter, and put the findings in a short memo." |
| HR | "Turn this policy document into a one-page FAQ for new hires." |
| Marketing | "Create a weekly report from these results, flag anything that slipped, and put the highlights in five slides." |
| Engineering | "Read this incident timeline and write a postmortem draft with open questions at the end." |
Use cases by team on Claude Academy: Sales, Finance, HR, Marketing and Engineering.
Admins: swap in prompts that use your own connectors and files. People adopt faster when the examples look like their work.
End-user FAQ
Where did Cowork go?
It's part of every conversation now. There is no separate place to open. Start a conversation and ask for what you need.
Do I need to tell Claude when something is a task?
No. Claude decides whether your request needs a quick answer or a bigger task.
Where are my old chats and Cowork sessions?
They carry over. Sessions you ran locally stay on that computer.
Are quick questions slower now?
A quick question still gets a quick answer.
Will Claude take action without asking me?
By default, Claude works on files and code in its cloud workspace on its own and asks before most actions outside it. Your organization decides whether you can change that.
Can Claude still work with files on my computer?
Yes, through the Claude desktop app, if your organization allows it.
Can I check on a task from my phone?
Yes. Tasks run in the cloud, so you can start on desktop and pick up on web or mobile, if your organization allows it.
Do my connectors and skills still work?
Yes. Your connectors, skills and plugins carry over. Some local tools need the Claude desktop app open on your computer.
Do my scheduled tasks still run?
Most scheduled tasks keep running with no changes. Tasks that use files or tools on your computer need that computer on and the Claude desktop app open.
Rollout plan template
Plan backward from the default-on date and cutoff in your general availability email. If you take no action, unified Claude turns on by default, so select Keep disabled in Organization settings > Capabilities if your security review won't be finished in time. The security review takes the longest, so it starts first. We recommend piloting with a small test group during the review, then turning unified Claude on for the whole organization.
| Stage | What to do |
|---|---|
| 1. Security review | Share the admin setup guide and security best practices with IT, security and procurement. A review of Cowork in the cloud that is already underway carries over. |
| 2. Check settings | Review network egress, connectors, sharing, remote control, approvals and Efficient mode. Confirm that two settings are on: Chat, and Cloud code execution and file creation. |
| 3. Pilot during review | Where your security team can accept the risk, start a small test group while the review runs. Move everyone outside the pilot, except Owners and Admins, to a custom role that keeps their current access but doesn't include Chat and Cowork unified. Give Chat and Cowork unified to the pilot role, then turn it on in Organization settings > Capabilities. Pilot members you remove later keep their moved chats as read-only. Brief your helpdesk before the pilot starts, then use pilot feedback to adjust settings and starter prompts. |
| 4. Whole organization | Once the security review clears, give Chat and Cowork unified to the remaining roles. Send the announcement a few days before. |
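The order of the stage 3 steps matters, and a small model can show why. This sketch uses the helpdesk rule that Chat and Cowork unified must be on for both the organization and the member's role. The role names, member names and the `audience` helper are hypothetical, and it assumes members start in a role that includes the capability. It doesn't call any Claude admin API.

```python
from dataclasses import dataclass


@dataclass(frozen=True)
class Role:
    name: str
    has_unified: bool  # whether the role includes Chat and Cowork unified


def audience(org_enabled, members):
    """Hypothetical helper: names of members who would see unified Claude."""
    if not org_enabled:
        return []  # the organization setting gates everyone
    return sorted(name for name, role in members.items() if role.has_unified)


# Hypothetical roles. Assumption: the starting role includes the capability.
starting = Role("starting role", has_unified=True)
pilot = Role("pilot", has_unified=True)
holding = Role("custom role without unified", has_unified=False)

# Turning it on before moving anyone reaches members outside the pilot.
before_move = {"ana": pilot, "ben": starting, "cho": starting}
print(audience(True, before_move))  # ['ana', 'ben', 'cho']

# Moving non-pilot members to the custom role first limits it to the pilot.
after_move = {"ana": pilot, "ben": holding, "cho": holding}
print(audience(True, after_move))  # ['ana']
```

In this model, stage 4 amounts to setting `has_unified` to true on the remaining roles. Owners and Admins are left out of the example because the plan doesn't move them.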
Before the pilot and org-wide rollout
- Send the announcement with the start date and where to ask questions
- Link What's changing for you, the Quick-start and the FAQ
- Give your helpdesk the cheat sheet
- Name one person on each team who collects feedback
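Planning backward from the default-on date is mostly date arithmetic, sketched here as one possible approach. The `plan_backward` helper, every date and every duration are hypothetical, so substitute your own. The sketch assumes you go org-wide on the default-on date, the review clears by the day the org-wide announcement goes out, and "a few days" of notice means three. It doesn't model the cutoff in your general availability email.

```python
from datetime import date, timedelta


def plan_backward(default_on, today, review_days, pilot_days, notice_days=3):
    """Hypothetical helper: latest dates for each step, working backward."""
    if pilot_days > review_days:
        raise ValueError("the pilot is assumed to run inside the review")
    notice = timedelta(days=notice_days)  # assumption: "a few days" is 3
    # Assumption: the review clears by the org-wide announcement.
    review_end = default_on - notice
    review_start = review_end - timedelta(days=review_days)
    # The pilot occupies the final stretch of the review.
    pilot_start = review_end - timedelta(days=pilot_days)
    return {
        "review_start": review_start,
        "pilot_announcement": pilot_start - notice,
        "pilot_start": pilot_start,
        "org_announcement": review_end,
        "org_wide": default_on,
        # If the latest review start has passed, the review won't finish in time.
        "keep_disabled": review_start < today,
    }


# Made-up dates and durations for illustration only.
plan = plan_backward(
    default_on=date(2026, 4, 1),
    today=date(2026, 2, 16),
    review_days=42,
    pilot_days=14,
)
for step, value in plan.items():
    print(step, value)
```

With these example numbers, the review would have needed to start on February 15, one day before `today`, so the plan suggests selecting Keep disabled. Brief your helpdesk before `pilot_start`.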
IT helpdesk cheat sheet
These are the ten issues your internal support team is most likely to hear about, each with what to check. Settings are in Organization settings unless noted. Full detail is in the admin setup guide.
| An employee says | What to check |
|---|---|
| "I don't see the new experience." | Ask them to refresh the Claude app. Then check that Chat and Cowork unified is on for the organization and for their role. |
| "I can't find Cowork." | Nothing is missing. Cowork is part of every conversation now. Point them to What's changing for you. |
| "Claude can't reach a website during a task." | Whether Allow network egress is on, under Capabilities > Code execution. It is off by default for Enterprise. |
| "A connector is blocked, or asks for approval every time." | Connector policies, and whether Always allow for connector tools is on. |
| "Claude keeps asking me to approve actions." | Whether Automatically approve mode is allowed. |
| "I can't share a conversation." | A conversation that used its sandbox can be shared only when Share chats and Share cloud sessions are both on. |
| "I can't use my computer from the web or mobile." | Remote control, and whether Require Trusted Devices is asking them to verify the device. Check the org setting and the member's role. |
| "I can't create a scheduled task." | Scheduled tasks. Check the org setting and the member's role. |
| "I can't pick the model I used before." | Efficient mode and your model allowlist, on the Models page or the role's Models tab. |
| "I can't add a local folder or MCP server." | Your device policy for the Claude desktop app, in your device management tool. |
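Several rows in the cheat sheet come down to "every one of these settings must be on." If your helpdesk keeps a runbook or ticket macro, those rows might be encoded as a lookup like this minimal sketch. The setting names come from the table. The issue keys and the `settings_to_check` helper are hypothetical, and it assumes someone records by hand which settings are on, since it doesn't read them from Claude.

```python
# Hypothetical issue keys mapped to (scope, setting) pairs that must all be on.
# Assumption: both sharing settings are checked at the organization level.
REQUIRED = {
    "new experience": [
        ("org", "Chat and Cowork unified"),
        ("role", "Chat and Cowork unified"),
    ],
    "website during task": [("org", "Allow network egress")],
    "share sandbox conversation": [
        ("org", "Share chats"),
        ("org", "Share cloud sessions"),
    ],
    "scheduled task": [("org", "Scheduled tasks"), ("role", "Scheduled tasks")],
}


def settings_to_check(issue, enabled):
    """Hypothetical helper: required settings that are not recorded as on."""
    return [
        f"{scope}: {name}"
        for scope, name in REQUIRED[issue]
        if name not in enabled.get(scope, set())
    ]


# Example state, entered by hand for one employee.
enabled = {
    "org": {"Chat and Cowork unified", "Share chats", "Scheduled tasks"},
    "role": {"Chat and Cowork unified"},
}
print(settings_to_check("share sandbox conversation", enabled))  # ['org: Share cloud sessions']
print(settings_to_check("scheduled task", enabled))  # ['role: Scheduled tasks']
```

An empty result means the listed settings are all on, so the cause may be something else, such as an app that needs a refresh.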