Unified Claude brings chat and Claude Cowork together on web, desktop, and mobile. Until now, a member of your Claude Enterprise organization chose between the two before they started working with Claude. With unified Claude, they no longer have to choose, and both kinds of work can happen in the same conversation.
Chat is the back-and-forth your members already know: they ask, Claude responds, and they decide what happens next. For example, a member shares the variances they've already worked out and asks Claude to help draft a summary.
Agentic work is where Claude runs code or works with files and returns finished work to review. For example, that member points Claude to the quarter's budget and actuals, and Claude runs the variance analysis and drafts the findings as a one-page memo.
As your organization moves to unified Claude, what Claude can do for your members in a single conversation changes, so your spend may change with it. The usage and spend data available in your Claude Enterprise account can support you as you plan.
This tutorial shows you how to understand and use that data to revisit your spend controls and make the case for your spend to your stakeholders.
By the end, you'll be able to:
- Find the usage and spend data available to you
- Interpret that data to understand how your members work with Claude
- Identify the controls you can use to manage spend
- Run a pilot to test your plan with a small group first
- Make the case for your spend by pairing it with the work it went toward
What you need
- A Claude Enterprise organization on usage-based billing
- The Owner or Primary Owner role, which can change your spend controls and access all analytics. Only your Primary Owner can turn on the Analytics API and create its key
- Usage and spend data in your Claude Enterprise account, from how your members have used Claude so far
What you're budgeting for now
Your current spend controls were set when chat and Cowork were separate, and a member started in one or the other. With unified Claude, every conversation starts in the same place and moves into agentic work when the task calls for it.
Pricing stays usage-based, so what you spend depends on how your members use Claude. That means you're budgeting for one mix of chat and agentic work, shaped by the tasks your members bring. Depending on the task, agentic work can use more tokens than a quick chat. Claude Enterprise admins have controls for managing this usage, and now is the time to revisit yours with that mix in mind.
What you can see, and what it tells you
Your Claude Enterprise account already holds usage and spend data from how your members work with Claude today. You can use it to set a baseline, so you can track how your spend changes with unified Claude. You can look at this data in Analytics and on the Usage page, or bring it into your own tools.
A good starting point is what could shift after the move: how much your organization spends on Claude, how that spend is spread across your members, how agentic the work is, what the spend is going toward, and whether anyone is reaching a spend limit. You'll have questions of your own too. Knowing what you can see lets you decide where your controls need to change, and where they don't.
Here are your data sources, grouped by where you find them.
In Analytics
- Analytics dashboard. The dashboard in your Claude Enterprise account, where you can see your organization's usage and spend.
- Spend report. You can export a CSV of your spend data from the analytics dashboard, for the period you choose, up to 90 days back. Each row is one member's use of one model.
- Smart reports. Reports Claude writes about how a team uses Claude, from a sample of the team's sessions. Smart reports are off by default. They aren't designed for, and shouldn't be used for, evaluating individual performance or making employment decisions.
- Surveys. Short questions you create in Analytics, which your members answer inside Claude.
- Analytics chat. You can ask about the same analytics in plain language and get back a chart and a short summary.
In Organization settings
- Usage page. A page where you can see your members' spend next to their spend limits.
For your own tools
- Analytics API. You can use it to bring the same analytics into your own tools as data: activity for each member by day, and, in beta, usage and cost by day, product, model, or group. Only your Primary Owner can turn it on and create the key.
- OpenTelemetry. You can stream Cowork events into the observability tools you already use. The events include each request's model, token counts, estimated cost, and duration.
| Question | Where to look | What it tells you |
|---|---|---|
| How much are we spending? | Analytics dashboard: total spend and spend by model, for the month, quarter, or year. Spend report: the product, requests, tokens, and spend in each row. | Where you stand today, and which products and models your spend sits in. |
| How is spend spread across our members? | Analytics dashboard: spend concentration. Usage page: month-to-date spend for each member, next to their spend limit status. | Whether spend is even across your organization or carried by a smaller number of members, and who they are. |
| How agentic is the work? | Analytics dashboard: "How agentic is their work?" (beta), a chart on the Overview page. Analytics API: unified Claude activity for each member, split into chat and sessions (sessions cover the cloud sessions where agentic work runs and the Cowork desktop app). OpenTelemetry: the model, token counts, estimated cost, and duration of each request in a Cowork session. | How agentic the work is across your organization. With the Analytics API, you can also see how each member's unified Claude activity splits between chat and sessions, and how that shifts over time. |
| What is the spend going toward? | Smart reports: workstreams and types of output, with spend attached to each at list price. Surveys: what your members use Claude for, and what it's worth to them. | What your spend is going toward, in the shape of the work itself and in your members' own words. |
| Is anyone reaching a spend limit? | Usage page: Blocked by a spend limit (who is blocked right now, who is near their limit, and the member-days lost this month), and time at limit (for all members, and for your top 10% by spend). | Where your limits are working as intended, and where your most engaged members may need more headroom. |
You can ask Analytics chat some of these questions in plain language. You can also bring your data into the tools you already use, with the spend report, the Analytics API, or OpenTelemetry, and set it beside what you know about your own teams.
After your members move: the unified Claude line
Everything above works with the data you have today, and it keeps working after the move, with a few changes to know about. Once a member has unified Claude, most of their chat and Cowork usage is reported on its own line, "Chat and Cowork unified." The Top connectors and Top skills cards don't include that line yet. How usage is counted and billed does not change. Keep the new line in mind when you compare spend before and after. For more on how unified Claude usage is reported, see Set up and manage the new unified Claude experience for your Enterprise organization.
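Because usage moves to a new line, comparing the chat line alone would show a drop that isn't a real saving. The sketch below adds the related lines together for each period. The `Chat` and `Cowork` labels, the row layout, the function name, and the amounts are assumptions for illustration, so use the product labels that appear in your own data.

```python
from collections import defaultdict

# "Chat" and "Cowork" are assumed labels for the separate product lines.
COMPARABLE = {"Chat", "Cowork", "Chat and Cowork unified"}


def comparable_spend(rows):
    """Total chat, Cowork, and unified spend for each period."""
    totals = defaultdict(float)
    for period, product, spend in rows:
        if product in COMPARABLE:  # skip unrelated products
            totals[period] += spend
    return dict(totals)


# Hypothetical (period, product, spend) rows.
rows = [
    ("before", "Chat", 70.0),
    ("before", "Cowork", 30.0),
    ("after", "Chat", 5.0),
    ("after", "Chat and Cowork unified", 110.0),
    ("after", "Other product", 40.0),
]

print(comparable_spend(rows))  # {'before': 100.0, 'after': 115.0}
```

The separate lines stay in the "after" total because most, not all, of a member's usage moves to the unified line.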
Going further: combining sources
You'll have questions of your own that reach across more than one source. One way to think about combining them is to let each answer point you to the next place to look.
Who is reaching a spend limit, and what are they working on?
- Usage page. Which group spends the most time at its limit
- Smart report. Scoped to that group: what they're working on, and the spend attached to it
- Survey. Sent to that group: what the work is worth to them
- What you have. One group's time at limit, the work behind it, and their view of it, side by side
Usage page → smart report → survey → what you have
How did things change for the same members after they moved?
- Analytics API: usage and cost (beta). Spend by day for the same members, before and after
- Analytics API: activity. How much of their unified Claude activity is chat and how much is sessions
- Analytics. "How agentic is their work?" (beta), for the wider view across products
- What you have. The change in spend next to the change in how they work
Usage and cost → activity → Analytics → what you have
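The first two steps can be sketched as follows, assuming you have already pulled the API results into simple rows. The row layout, function names, dates, and amounts are hypothetical and don't reflect the API's actual response format.

```python
from collections import defaultdict
from datetime import date
from statistics import fmean


def average_daily_spend(rows, members, move_date):
    """Average spend per day, before and after, for one fixed set of members.

    Only days that appear in `rows` are counted, and both periods need data.
    """
    by_day = defaultdict(float)
    for day, member, cost in rows:  # assumed row layout
        if member in members:
            by_day[day] += cost
    before = [v for d, v in by_day.items() if d < move_date]
    after = [v for d, v in by_day.items() if d >= move_date]
    return fmean(before), fmean(after)


def session_share(chat, sessions):
    """Fraction of activity that is sessions rather than chat."""
    total = chat + sessions
    return sessions / total if total else 0.0


# Hypothetical data. Member "c" did not move, so their row is ignored.
rows = [
    (date(2025, 1, 6), "a", 4.0), (date(2025, 1, 6), "b", 2.0),
    (date(2025, 1, 7), "a", 6.0), (date(2025, 1, 7), "b", 4.0),
    (date(2025, 1, 7), "c", 50.0),
    (date(2025, 1, 8), "a", 9.0), (date(2025, 1, 8), "b", 3.0),
    (date(2025, 1, 9), "a", 7.0), (date(2025, 1, 9), "b", 5.0),
]

print(average_daily_spend(rows, {"a", "b"}, date(2025, 1, 8)))  # (8.0, 12.0)
print(session_share(chat=30, sessions=10))                      # 0.25
```

Averaging per day keeps the comparison fair when the two periods differ in length.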
How does a team work with Claude today, before they move?
- Spend report. Their spend, requests, tokens, and models today
- Analytics API: activity. Their conversations, files uploaded, artifacts created, and connector use by day
- Smart report. Run on chat: the kinds of output they produce, and the spend attached to each
- What you have. A starting picture of that team to set later numbers against
Spend report → activity → smart report → what you have
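For the spend report step, a minimal sketch of a team baseline might total requests, tokens, and spend by model. The field names, the team roster, the function name, and the values are assumptions for illustration.

```python
from collections import defaultdict


def team_baseline(rows, team):
    """Total requests, tokens, and spend by model for the members in `team`."""
    baseline = defaultdict(lambda: {"requests": 0, "tokens": 0, "spend": 0.0})
    for row in rows:
        if row["member"] in team:
            # Assumed field names: match them to your export.
            for field in ("requests", "tokens", "spend"):
                baseline[row["model"]][field] += row[field]
    return dict(baseline)


# Hypothetical rows, already converted to numbers.
rows = [
    {"member": "a", "model": "model-x", "requests": 40, "tokens": 9000, "spend": 8.0},
    {"member": "b", "model": "model-x", "requests": 10, "tokens": 1000, "spend": 2.0},
    {"member": "z", "model": "model-y", "requests": 99, "tokens": 5000, "spend": 7.0},
]

baseline = team_baseline(rows, team={"a", "b"})
print(baseline)  # {'model-x': {'requests': 50, 'tokens': 10000, 'spend': 10.0}}
```

The spend report reaches up to 90 days back, so it helps to save the baseline when you take it.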
How does one group's unified Claude spend relate to its mix of chat and sessions?
- Analytics API: usage and cost (beta). The group's total on the unified line, by member and day
- Analytics API: activity. The same members and days, split into chat and sessions
- OpenTelemetry. An estimated cost for each request in a cloud session
- What you have. The group's total, how their activity splits, and an estimate for the sessions within it
Usage and cost → activity → OpenTelemetry → what you have
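One way to line up these three sources is to join them on member and day. This sketch assumes each source has already been loaded into a simple structure and that members are identified the same way in all three. The structures, names, and values are hypothetical.

```python
from collections import defaultdict


def side_by_side(totals, activity, requests):
    """Join unified-line totals, activity counts, and request cost estimates."""
    # Roll per-request estimates up to one figure per member and day.
    estimates = defaultdict(float)
    for member, day, estimated_cost in requests:
        estimates[(member, day)] += estimated_cost

    joined = []
    for member, day in sorted(totals):
        chat, sessions = activity.get((member, day), (0, 0))
        joined.append({
            "member": member,
            "day": day,
            "total": totals[(member, day)],
            "chat": chat,
            "sessions": sessions,
            "session_estimate": estimates.get((member, day), 0.0),
        })
    return joined


# Hypothetical inputs keyed by (member, day).
totals = {("a", "day1"): 12.0, ("b", "day1"): 3.0}
activity = {("a", "day1"): (6, 2), ("b", "day1"): (4, 0)}  # (chat, sessions)
requests = [("a", "day1", 5.0), ("a", "day1", 2.5)]

for row in side_by_side(totals, activity, requests):
    print(row)
```

The sketch keeps the total and the estimate in separate columns instead of subtracting one from the other, because the OpenTelemetry cost is an estimate and may not match the reported total exactly.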
Once you understand where your spend goes and what it's going toward, you're ready to think about how you can manage it.
What you can control
You can manage spend with two kinds of controls: spend limits and model settings. With spend limits, you set how much can be spent, and by whom. With model settings, you shape how many tokens a task uses along the way. You can set spend limits by group, and model settings by custom role.
Spend limits
Choosing the amount for a spend limit is a trade-off. A lower limit keeps spend close to plan but can pause members partway through work they rely on Claude for. A higher limit keeps work moving but lets spend build before you've looked at what it's going toward. Usage can go slightly over a limit before it pauses. Use what you saw in your data to choose the amount for each group's spend limit.
| Control | How it affects spend |
|---|---|
| Organization spend limit | Sets the cap for what your entire organization can spend. When it's reached, usage stops for everyone until you raise it or the next billing period begins. Alerts go out at 75% and 90%. |
| Group spend limit | Gives every member of a group the same monthly limit. It applies to each member separately, not to the group's total. |
| Individual spend limit | Sets a monthly limit for one member. It takes precedence over any group limit. |
| Pooled group budget | Gives a group one shared monthly amount to draw from, alongside each member's own limit. Usage counts against both, so a member stops when their own limit or every pooled budget they can use runs out. |
| Spend limit increase requests | Members are notified as they near their limit and can request more once they reach it. The request comes to you. |
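
The stopping rules in the table can be modeled in a few lines, which is useful for checking a plan before you set it. This is a simplified sketch of the rules as described here, not how Claude enforces them, and it ignores the small overage that can occur before usage pauses. The function names, parameters, and amounts are assumptions.

```python
def can_continue(org_spend, org_limit, member_spend, member_limit, pools):
    """Return True if no rule pauses the member.

    Hypothetical model: `member_limit` is None when the member has no limit
    of their own, and `pools` lists (spent, budget) for each pooled budget.
    """
    if org_spend >= org_limit:
        return False  # the organization limit stops everyone
    if member_limit is not None and member_spend >= member_limit:
        return False  # the member's own limit is reached
    if pools and all(spent >= budget for spent, budget in pools):
        return False  # every pooled budget they can use has run out
    return True


def alerts_reached(org_spend, org_limit):
    """List the organization alert thresholds (in percent) already crossed."""
    return [p for p in (75, 90) if org_spend * 100 >= org_limit * p]


# One pool is empty but another has room, so the member continues.
print(can_continue(800, 1000, 40, 50, [(200, 200), (10, 100)]))  # True
# The only pool is empty, so the member stops under their own limit.
print(can_continue(800, 1000, 40, 50, [(200, 200)]))             # False
print(alerts_reached(800, 1000))                                 # [75]
```
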
When spend limits overlap, a member's individual spend limit applies first, then their group's. A member with neither, and no seat-type default, has no spend limit of their own, but the organization limit and any pooled budget still apply.
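That order can be sketched as a short lookup. The function name and amounts are hypothetical, and the sketch covers a member with at most one group limit and no seat-type default.

```python
def effective_limit(individual=None, group=None):
    """Return the member's own limit, or None if they have none."""
    for limit in (individual, group):
        if limit is not None:  # compare to None so a value of 0 still counts
            return limit
    return None


print(effective_limit(individual=200, group=100))   # 200
print(effective_limit(group=100))                   # 100
print(effective_limit())                            # None
```

In the first call, the individual limit wins even though it is higher than the group's: the rule is about order, not about the lowest amount.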
Model settings
With model settings, the choice is who decides which model to use. Some organizations set model choice centrally, and others leave it with members as part of learning to work well with Claude. You can take either approach with your controls.
| Control | How it affects spend |
|---|---|
| Default model | Sets the model new conversations start on, for your organization or for a custom role. Model choice has a direct effect on spend, and the default shapes what most members run day to day. |
| Model access | Sets which models are available at all, for your organization or for a custom role. |
| Effort level | Higher effort uses more tokens than lower effort. You can set the level new conversations start at, and cap the highest level members can select. |
| Efficient mode | Keeps unified Claude on Sonnet and Haiku models and starts new sessions at low effort, for your organization or for specific custom roles. Other products aren't affected. |
The controls work together. Spend limits decide where usage pauses. Model settings change how quickly members get there. Spend limit increase requests give members a way to keep going.
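A rough calculation shows how the two kinds of controls interact. This sketch assumes steady daily usage and a single blended price per million tokens. Every number is a placeholder rather than a real price or token count, and the function name is hypothetical.

```python
def days_until_limit(limit, tasks_per_day, tokens_per_task, price_per_million):
    """Estimate working days before a member reaches a spend limit.

    Assumes steady usage and one blended (placeholder) token price.
    """
    daily_spend = tasks_per_day * tokens_per_task * price_per_million / 1_000_000
    return limit / daily_spend


# Same limit and workload, with placeholder numbers.
print(days_until_limit(100, 10, 200_000, 5))  # 10.0
# Half the tokens per task, for example from a lower effort level.
print(days_until_limit(100, 10, 100_000, 5))  # 20.0
```

The limit is the same in both cases. Only the time it takes to reach it changes.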
Once you know what you can control, you can run a pilot to try a change with a small group of members before you apply it to everyone.
Run a pilot to get your own numbers
You may want to run a pilot before you widen access. By giving a small set of members unified Claude first, you can use their usage to estimate numbers for your wider organization. Consider monitoring usage and gathering feedback for two weeks before expanding in waves.
Here's what you could get out of a pilot:
- A before and after. The same members' spend before the move, next to their spend after it.
- The work itself. What members start handing to Claude, and what they say about it.
- How your limits fit. Who nears a spend limit, who reaches one, and how requests for more reach you.
- A control in action. What a change to a spend limit or a model setting does before it applies to everyone.
You'll learn the most from a pilot when the pilot group looks like your organization: a mix of functions, and members who have used Cowork alongside members who haven't. Use what you want to learn to decide which sources you'll want in place before it starts.
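The mix matters when you extrapolate. As a minimal sketch, you could scale each segment of your organization by the change the pilot showed for that segment, instead of applying one pilot-wide ratio. The segment names, function name, and amounts are hypothetical, and the approach assumes pilot members behave like the rest of their segment.

```python
def project_spend(pilot, org_baseline):
    """Scale each segment's baseline by that segment's pilot after/before ratio."""
    return sum(
        org_baseline[segment] * after / before
        for segment, (before, after) in pilot.items()
    )


# Hypothetical pilot spend as (before, after), over periods of equal length.
pilot = {"used_cowork": (500, 550), "new_to_cowork": (200, 300)}
# Hypothetical current spend for the whole organization, by segment.
org_baseline = {"used_cowork": 4000, "new_to_cowork": 6000}

print(project_spend(pilot, org_baseline))  # 13400.0

# For comparison: one ratio across the whole pilot, ignoring segments.
before = sum(b for b, _ in pilot.values())
after = sum(a for _, a in pilot.values())
pooled = sum(org_baseline.values()) * after / before
print(round(pooled))  # 12143
```

Here the single ratio gives a lower figure, because members who are new to Cowork account for less of the pilot's spend than of the organization's. Treat either result as an estimate.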
A pilot is one way to get these numbers. If your whole organization moves together, you have the same data and the same controls, and you review and adjust as you go. For the steps, see the setup article and Set up role-based permissions on Enterprise plans.
Make the case for your spend
Making the case means showing your spend and the work it went toward side by side. A number on its own tends to prompt one question: can it be lower? A number paired with the work prompts a more useful one: is this the work you want your members relying on Claude for? You can shape the conversation around three questions, using the data sources above to answer them.
- How much are we spending? Start everyone from the same figure. A trend says more than a total, and a view by team or function says more than an organization-wide average.
- What is it going toward? Tie the spend to the work: the workstreams it supports, the kinds of output it produces, and what members say it changed for them. Smart reports cover the first two, and surveys cover the third.
- Does this spend make sense for us? This one is yours to answer. You know your organization's priorities, so you're the one who can say which work you want more of. The answer can differ from one team to the next, and it can change as members find new uses.
The order matters. Look at the spend, understand what it's tied to, and then decide. A decision made that way is one you can explain, whether it leads to more room for a team, less, or no change at all.
These aren't questions you answer once. The mix of work may keep shifting as your members settle into unified Claude, so it helps to make a specific person or team responsible for reviewing these numbers regularly.
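A regular review could start from the trend by team. This sketch shows how a flat organization total can hide teams moving in opposite directions. The team names, function name, and monthly amounts are assumptions for illustration.

```python
def percent_change(series):
    """Percent change from the previous month to the latest month."""
    previous, latest = series[-2], series[-1]
    return (latest - previous) * 100 / previous


# Hypothetical monthly spend per team, oldest month first.
monthly = {"finance": [100, 150], "support": [200, 150]}

by_team = {team: percent_change(values) for team, values in monthly.items()}
org_total = [sum(month) for month in zip(*monthly.values())]

print(by_team)                    # {'finance': 50.0, 'support': -25.0}
print(percent_change(org_total))  # 0.0
```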
Go deeper
You can now look at your data, adjust your controls where it makes sense, and make the case for what you decide. To go deeper into any of these topics, see the resources below.
The move to unified Claude
- Set up and manage the new unified Claude experience for your Enterprise organization: turning it on, rollout, how usage is reported, and Efficient mode
- The unified Claude experience: what admins need to know: an overview of cost, controls, rollout, and data retention
- Unified Claude: end-user rollout kit: materials for telling your members about the move
- Set up role-based permissions on Enterprise plans: custom roles that set which features members can access
Seeing your usage and spend
- View usage analytics for Team and Enterprise plans: the analytics dashboard and the spend report
- How am I billed for my Enterprise plan?: the Usage page and spend limits
- Get started with smart reports: how they work, what they show, and how to create one
- Create surveys for your organization: asking your members short questions and reviewing the answers
- Use analytics chat to ask Claude about usage: what you can ask, and how to review and export results
Bringing data into your own tools
- Analytics API: engagement, adoption, and cost data, and how to get access
- Usage and Cost Analytics API: token usage and cost, by model and other dimensions
- Monitor Claude Cowork activity with OpenTelemetry: streaming Cowork events into the observability tools you already use
Controlling spend
- Manage groups and group spend limits on Enterprise plans: creating groups, setting group spend limits, and which spend limit applies
- Manage pooled group budgets on Enterprise plans: how pooled budgets work, and how to set and monitor them
- Spend Limits API: individual spend limits and spend limit increase requests
- Set a default model for your organization: the model and effort level new conversations start on
- Manage model access for your organization: which models members can use, and capping the effort level