Claude for financial services overview

An overview of how Claude helps financial professionals with research, analysis, and document creation.

4 min · Claude.ai

Claude for Financial Services provides financial professionals with AI assistance for research, analysis, and documentation tasks. This article explains what it offers and how it supports common financial workflows.

Who uses Claude for Financial Services

Claude for Financial Services assists professionals who work with financial data and investment analysis:

  • Investment analysts at private equity firms and hedge funds
  • Corporate finance teams
  • Investment banking analysts
  • Portfolio managers and asset managers

These professionals use Claude to conduct research, build financial models, and create investment documentation. It works best for users who need to process large volumes of financial information and turn it into analytical outputs.

Core capabilities

Financial data integration

Claude connects directly to financial data providers through integrations called Connectors. You can access:

  • Daloopa: Provides financial data from 3,500+ public companies, including SEC filings, financial statements, and operational KPIs.
  • Morningstar: Offers investment research, fair value estimates, economic moat ratings, and proprietary analytical metrics.

These integrations let you pull financial data directly into your analysis without switching between platforms. For setup instructions and detailed capabilities, see "Using Daloopa for Financial Analysis" and "Using Morningstar for Investment Research."

Document creation and analysis

Claude can help you work with common financial document formats. For more on its document creation and analysis capabilities, see "Create and edit files with Claude to eliminate hours of busy work."

Excel spreadsheets

  • Build financial models, including discounted cash flow (DCF), leveraged buyout (LBO), and comparables analyses
  • Generate formulas and structure spreadsheets with proper formatting
  • Analyze existing models and extract insights from complex workbooks
  • Create simple, well-structured models to validate the assumptions in more complex ones
  • Extract financial data from PDFs and other documents, such as confidential information memoranda (CIMs), public information books (PIBs), and data packs, into structured Excel formats
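
To make the idea of a simple validation model concrete, here is a minimal sketch of a back-of-the-envelope LBO check that you could compare against a full workbook. It is an illustration, not how Claude builds its models. The function name, its parameters, and the sample figures are all hypothetical, and it assumes constant EBITDA growth, a fixed annual debt paydown, and no fees or interim dividends.

```python
def lbo_returns(ebitda, entry_multiple, leverage, ebitda_growth,
                exit_multiple, annual_paydown, years):
    """Hypothetical helper: return (MOIC, IRR) for a simplified buyout."""
    # Entry: purchase price is funded by debt plus sponsor equity.
    entry_value = ebitda * entry_multiple
    entry_debt = ebitda * leverage
    equity_in = entry_value - entry_debt

    # Exit: assumes constant growth and a fixed paydown each year.
    exit_ebitda = ebitda * (1 + ebitda_growth) ** years
    exit_debt = max(entry_debt - annual_paydown * years, 0)
    equity_out = exit_ebitda * exit_multiple - exit_debt

    # With one outflow and one inflow, IRR is the annualized multiple.
    moic = equity_out / equity_in
    irr = moic ** (1 / years) - 1
    return moic, irr


# Illustrative inputs only, not real deal data.
moic, irr = lbo_returns(100, 10, 5, 0.0, 10, 100, 5)
print(f"MOIC {moic:.2f}x, IRR {irr:.1%}")
```

If the detailed model's returns differ sharply from a check like this, the gap points to the assumptions worth inspecting first.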

Word documents

  • Draft investment memos and committee presentations
  • Create due diligence reports with structured findings
  • Generate market research summaries
  • Produce portfolio update letters

PowerPoint presentations

  • Create slide decks for investment committees and boards
  • Convert PDF or Word documents into PowerPoint files

Claude can process multiple documents in a single request, allowing you to analyze data rooms, extract metrics from numerous files, and synthesize findings across sources.

Financial workflow support

Claude assists with common financial analysis tasks:

  • Research and due diligence: Analyze contracts, financial statements, and business documents to identify key terms, metrics, and potential risks
  • Financial modeling: Build first drafts of financial models, set up complex calculations, and structure your analysis
  • Investment documentation: Generate memos, presentations, and reports following your organization's formats
  • Portfolio monitoring: Track performance metrics, compare actual results to budgets, and create standardized reporting
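
The actual-versus-budget comparison used in portfolio monitoring can be sketched in a few lines. This is a minimal example under stated assumptions: the function name, the 5% flagging threshold, and the sample line items are hypothetical, and costs are entered as positive numbers.

```python
def variance_report(budget, actual, cost_items=frozenset(), threshold=0.05):
    """Hypothetical helper: compare actual results to budget by line item."""
    report = {}
    for item, planned in budget.items():
        diff = actual[item] - planned
        # A percentage variance is undefined when the budget is zero.
        pct = diff / abs(planned) if planned else None
        # Coming in under budget is good for costs and bad for revenue.
        favorable = diff <= 0 if item in cost_items else diff >= 0
        # The threshold is an assumption; use your own materiality level.
        flagged = diff != 0 if pct is None else abs(pct) > threshold
        report[item] = {"diff": diff, "pct": pct,
                        "favorable": favorable, "flagged": flagged}
    return report


# Illustrative figures only.
budget = {"Revenue": 200, "Opex": 50}
actual = {"Revenue": 180, "Opex": 49}
for item, row in variance_report(budget, actual, {"Opex"}).items():
    print(item, row)
```

Separating cost items from revenue items matters because the same negative variance has opposite meanings for each.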

Common use cases

Due diligence

Analyze documents from data rooms to extract key commercial terms, financial metrics, and risk factors. Claude can process hundreds of documents to identify material issues, create data extraction templates, and organize findings for review.
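
A data extraction template is essentially a fixed set of columns filled in once per document. The sketch below shows one possible shape, written as CSV so it opens in Excel. The column names, the "NOT FOUND" marker, and the sample contracts are hypothetical, and your own template would likely differ.

```python
import csv
import io

# Hypothetical columns; source_file and page keep each finding traceable.
FIELDS = ["source_file", "page", "counterparty",
          "term_months", "change_of_control"]


def findings_to_csv(findings):
    """Hypothetical helper: write one CSV row per extracted finding."""
    buffer = io.StringIO()
    # restval fills in any column a finding does not provide.
    writer = csv.DictWriter(buffer, fieldnames=FIELDS,
                            restval="NOT FOUND", lineterminator="\n")
    writer.writeheader()
    writer.writerows(findings)
    return buffer.getvalue()


# Illustrative entries only.
findings = [
    {"source_file": "contract_a.pdf", "page": 4, "counterparty": "Customer A",
     "term_months": 36, "change_of_control": "yes"},
    {"source_file": "contract_b.pdf", "page": 2, "counterparty": "Customer B"},
]
print(findings_to_csv(findings))
```

Marking missing values explicitly, rather than leaving cells blank, tells reviewers which documents need a second look.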

Financial modeling

Build basic valuation models and comparative analyses. You can create simple DCF frameworks with key assumptions, set up revenue projections with growth scenarios, and structure financial calculations. Claude can also review existing models to help identify formula errors.
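
As a rough picture of what a simple DCF framework with growth scenarios contains, here is a minimal sketch. It assumes a constant free cash flow margin, end-of-year discounting, and a Gordon growth terminal value. The function name, parameters, scenario labels, and all rates are hypothetical placeholders.

```python
def dcf_value(revenue, growth, fcf_margin, discount_rate,
              terminal_growth, years=5):
    """Hypothetical helper: enterprise value from a simplified DCF."""
    if discount_rate <= terminal_growth:
        raise ValueError("discount rate must exceed terminal growth")

    present_value = 0.0
    fcf = 0.0
    for year in range(1, years + 1):
        # Project revenue, then convert it to free cash flow (FCF).
        revenue *= 1 + growth
        fcf = revenue * fcf_margin
        present_value += fcf / (1 + discount_rate) ** year

    # Gordon growth: next year's FCF divided by (r - g),
    # then discounted back from the final projection year.
    terminal = fcf * (1 + terminal_growth) / (discount_rate - terminal_growth)
    return present_value + terminal / (1 + discount_rate) ** years


# Illustrative scenarios only.
scenarios = {"downside": 0.02, "base": 0.06, "upside": 0.10}
for name, growth in scenarios.items():
    print(name, round(dcf_value(100, growth, 0.20, 0.10, 0.02), 1))
```

One quick formula check: when projected growth equals terminal growth, the result should match the first year's cash flow divided by the discount rate minus the growth rate.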

Investment memos

Generate investment committee documentation that includes financial analysis, market research, and investment rationale. Claude can follow your firm's standard templates and maintain consistency across different sections of lengthy documents.

Market research

Compile sector trends, competitive analysis, and company comparisons using data from integrated sources. Claude can help synthesize information from earnings calls, SEC filings, and research reports to build comprehensive market views.

For detailed workflow examples and step-by-step guidance, see "Financial Analysis Workflows with Claude."

Tips for organizing financial projects

When working on complex analyses, consider using Claude's projects feature to organize related documents:

  • Create separate projects for each deal or investment thesis
  • Upload relevant source materials like 10-Ks, investor presentations, and financial models
  • Keep different analysis phases organized in dedicated project spaces
  • Maintain clear naming conventions for easy reference

Projects let you build a knowledge base that Claude can reference across multiple conversations, so context carries through your analysis. For more information, see "What are projects?"

Current limitations

Be aware of these limitations when using Claude for Financial Services:

  • PowerPoint creation has limited support for complex templates and formatting
  • Complex formulas in Excel models may require manual review and adjustment
  • Large files or large numbers of documents may exceed Claude's input limit
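
One possible way to work within the input limit is to split a document set into smaller batches before submitting it. The sketch below groups documents greedily, in order. The estimate of 2.5 characters per token comes from the rough figure for Claude's current tokenizer, where 1M tokens is roughly 2.5M Unicode characters. The budget value, the function name, and the file names are all assumptions for illustration and do not reflect Claude's actual limits.

```python
CHARS_PER_TOKEN = 2.5  # A rough estimate, not an exact count.


def batch_documents(docs, budget):
    """Hypothetical helper: group documents under an estimated token budget."""
    batches, oversized = [], []
    current, used = [], 0
    for name, text in docs.items():
        size = len(text) // CHARS_PER_TOKEN
        if size > budget:
            # Too large for any batch; set aside to split by hand.
            oversized.append(name)
            continue
        if used + size > budget:
            # Close the current batch and start a new one.
            batches.append(current)
            current, used = [], 0
        current.append(name)
        used += size
    if current:
        batches.append(current)
    return batches, oversized


# Placeholder text and a deliberately tiny budget.
docs = {"a.txt": "x" * 240, "b.txt": "x" * 200,
        "c.txt": "x" * 160, "d.txt": "x" * 800}
print(batch_documents(docs, budget=160))
```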