Six skills for financial services professionals

An introduction to six specialized AI skills for financial professionals, covering valuation modeling, competitive analysis, research reports, and due diligence.

5 min · Claude

Claude for Financial Services Skills are specialized tools for the core workflows of financial services professionals. They give Claude targeted capabilities for common financial analysis, research, and document creation tasks, so you can work faster and produce more consistent output.

These Skills are in research preview and available only to Claude for Financial Services users who sign up on our waitlist. We review the waitlist periodically and grant access from it. If you have an Enterprise plan, contact your account manager for priority access.

A comps table, a DCF model, and an earnings update each follow a structure your team already expects, and rebuilding that structure takes time that belongs to the analysis itself. These Skills carry the structure so your effort goes to the judgment calls. Decide what a good output looks like before you start: a clear bar for format and content lets you evaluate the result instead of reacting to it. If you’re looking for information about Skills in general, see What are Skills?

Prerequisites

For admins (Enterprise plans): Owners must first turn on both code execution and Skills for the organization. To find the two switches, open Organization settings, search for “Skills” and click the first result. Members won’t see Skills until both are on. The Help Center has more on managing skills for your organization.

For individual members: once Skills are enabled for your organization, you can manage your skills.

How to enable Skills

  1. Make sure Create and edit files (also called Code execution and file creation) is enabled. On Enterprise plans your admin controls this at the organization level (the code execution switch above); individual Free, Pro, Max, and Ultra accounts manage it in Settings. Skills run in Claude’s secure sandboxed computing environment.
  2. Open your skills.
  3. Add or remove skills as you need them. You can also upload your own.

Read more about using Skills in Claude.

Comps analysis with public/private peers

This Skill generates peer benchmarking tables with valuation multiples and operating metrics that auto-refresh with live data.

What it does: Compares a target company against selected peers using both public and private company data.

Suggested data sources:

  • Public company fundamentals (FactSet/CapIQ/Daloopa)
  • Private company fundamentals (PitchBook)
  • M&A transactions data (PitchBook)

Key outputs:

  • Excel spreadsheet with peer company financial data and valuation multiples
  • Written analysis documenting peer selection rationale and key insights
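
To make the contents of a comps table concrete, here is a minimal sketch of the arithmetic behind common multiples. It is not the Skill’s implementation. The Company class, the peer names, and all figures are hypothetical placeholders, and it assumes a simplified enterprise value (EV) of market cap plus net debt.

```python
from dataclasses import dataclass
from statistics import median


@dataclass
class Company:
    """Hypothetical peer record; all amounts in $ millions."""
    name: str
    market_cap: float
    net_debt: float
    revenue: float
    ebitda: float
    net_income: float

    @property
    def enterprise_value(self) -> float:
        # Assumption: ignores minority interest and preferred stock.
        return self.market_cap + self.net_debt


def multiples(c: Company) -> dict[str, float]:
    """Return three common valuation multiples for one company."""
    return {
        "EV/Revenue": c.enterprise_value / c.revenue,
        "EV/EBITDA": c.enterprise_value / c.ebitda,
        "P/E": c.market_cap / c.net_income,
    }


# Placeholder figures, not real company data.
peers = [
    Company("Peer A", 900, 100, 500, 100, 50),
    Company("Peer B", 1100, 100, 400, 100, 55),
    Company("Peer C", 600, 200, 400, 100, 40),
]

table = {p.name: multiples(p) for p in peers}
peer_median = {
    key: median(row[key] for row in table.values())
    for key in ("EV/Revenue", "EV/EBITDA", "P/E")
}

# Apply the peer median EV/EBITDA to a hypothetical target's EBITDA.
target_ebitda = 80
implied_ev = peer_median["EV/EBITDA"] * target_ebitda
print(peer_median, implied_ev)
```

The sketch uses the median rather than the mean so that one outlier peer moves the implied value less, which is also why the peer selection rationale deserves a careful read.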

Discounted cash flow (DCF) modeling

This Skill builds discounted cash flow models with weighted average cost of capital (WACC) calculations, scenario toggles, and sensitivity tables.

What it does: Constructs comprehensive DCF valuation models with detailed cash flow projections and scenario analysis.

Suggested data sources:

  • Public company fundamentals (FactSet/CapIQ/Daloopa)
  • Consensus estimates (FactSet)
  • Broker research

Key outputs:

  • Excel DCF model with detailed cash flow projections and valuation
  • Sensitivity analysis showing impact of key assumptions
  • Executive summary with valuation range and key drivers
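
The pieces of a DCF model (WACC, discounted projections, a scenario toggle, and a sensitivity table) can be sketched in a few lines. This is an illustration under stated assumptions, not how the Skill builds its workbook: it assumes year-end cash flows and a Gordon growth terminal value, and the function names, scenario multipliers, and figures are hypothetical.

```python
def wacc(equity: float, debt: float, cost_of_equity: float,
         cost_of_debt: float, tax_rate: float) -> float:
    """Blend the cost of equity and after-tax cost of debt by market weight."""
    total = equity + debt
    return (equity / total * cost_of_equity
            + debt / total * cost_of_debt * (1 - tax_rate))


def dcf_value(cash_flows: list[float], rate: float, growth: float) -> float:
    """Enterprise value from year-end free cash flows plus a terminal value."""
    if rate <= growth:
        raise ValueError("discount rate must exceed terminal growth")
    pv = sum(cf / (1 + rate) ** t for t, cf in enumerate(cash_flows, start=1))
    # Assumption: Gordon growth terminal value, discounted from the final year.
    terminal = cash_flows[-1] * (1 + growth) / (rate - growth)
    return pv + terminal / (1 + rate) ** len(cash_flows)


# Placeholder inputs in $ millions, not real company data.
base_fcf = [100.0, 110.0, 120.0, 128.0, 135.0]
rate = wacc(equity=800, debt=200, cost_of_equity=0.10,
            cost_of_debt=0.05, tax_rate=0.25)  # 8.75%

# Hypothetical scenario toggle: scale every projected cash flow.
scenarios = {"bear": 0.9, "base": 1.0, "bull": 1.1}
by_scenario = {
    name: dcf_value([cf * k for cf in base_fcf], rate, 0.02)
    for name, k in scenarios.items()
}

# Sensitivity table: value at each (discount rate, terminal growth) pair.
sensitivity = {
    (r, g): dcf_value(base_fcf, r, g)
    for r in (0.08, 0.09, 0.10)
    for g in (0.01, 0.02, 0.03)
}
for (r, g), value in sensitivity.items():
    print(f"WACC {r:.0%}, growth {g:.0%}: {value:,.0f}")
```

The terminal value divides by the gap between the discount rate and the growth rate, so small changes in either input move the valuation noticeably. Those two inputs are natural axes for the sensitivity table.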

Initiating coverage research

This Skill researches a company for a coverage initiation, including business model analysis, competitive positioning, and a financial performance review.

What it does: Produces thorough research reports with investment recommendations, financial models, and valuation analysis for new coverage initiations.

Suggested data sources:

  • Web search on key company developments
  • SEC filings (EDGAR)
  • Public company fundamentals (FactSet/CapIQ/Daloopa)
  • Earnings transcripts (Aiera)

Key outputs:

  • Comprehensive initiation report with investment recommendation and price target
  • Detailed financial model with projections and valuation analysis
  • Executive summary presentation for investment committee review
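
One way a valuation analysis can turn into a price target is sketched here, so you know which numbers to check in the report. The 50/50 blend of DCF and comps values, the helper names, and the figures are assumptions for illustration, not the Skill’s method.

```python
def value_per_share(enterprise_value: float, net_debt: float,
                    diluted_shares: float) -> float:
    """Bridge from enterprise value to equity value per share."""
    return (enterprise_value - net_debt) / diluted_shares


# Placeholder inputs ($ millions, shares in millions), not real data.
net_debt, shares, current_price = 200.0, 50.0, 15.0
per_share = {
    "dcf": value_per_share(1200.0, net_debt, shares),    # 20.0
    "comps": value_per_share(1000.0, net_debt, shares),  # 16.0
}

# Assumption: equal weight on each valuation method.
weights = {"dcf": 0.5, "comps": 0.5}
price_target = sum(per_share[m] * w for m, w in weights.items())
upside = price_target / current_price - 1
print(f"Target {price_target:.2f}, upside {upside:.0%}")
```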

Strip profile/business overview creation

This Skill creates concise 1-2 page company summaries, with key metrics and investment highlights, for pitch books and buyer lists.

What it does: Generates professional company profiles with executive summaries, business overviews, financial summaries, and supporting appendices.

Suggested data sources:

  • Public company fundamentals (FactSet/CapIQ/Daloopa)
  • Private company fundamentals & developments (PitchBook)

Key outputs:

  • Professional company profile presentation with executive summary
  • Business overview document with key metrics and positioning
  • Investment thesis summary with growth drivers and risks

Due diligence data pack creation

This Skill processes data room documents into structured Excel data packs with financials, customer lists, and contract terms.

What it does: Extracts key information from confidential information memorandums (CIMs), offering memorandums, and other due diligence materials and organizes it into standardized formats.

Suggested data sources:

  • Due diligence / CIM documents (SharePoint, Egnyte)

Key outputs:

  • Standardized financial data pack with historical and projected financials
  • Executive summary highlighting key investment metrics
  • Normalized data for comps analysis and modeling
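
Normalizing data room figures typically means mapping different line-item labels to one vocabulary and converting amounts to one unit. A minimal sketch of that idea follows; the label map, unit names, and sample rows are hypothetical, and the Skill may normalize differently.

```python
# Hypothetical mapping from source labels to standard line items.
LABELS = {
    "net sales": "revenue",
    "total revenue": "revenue",
    "adj. ebitda": "adjusted_ebitda",
}
# Divide by these values to express every amount in $ millions.
DIVISORS = {"dollars": 1_000_000, "thousands": 1_000, "millions": 1}


def normalize(rows):
    """Return (standardized values, labels that need manual review)."""
    pack, unmapped = {}, []
    for year, label, value, unit in rows:
        item = LABELS.get(label.strip().lower())
        if item is None:
            unmapped.append(label)  # flag the row instead of guessing
            continue
        pack[(year, item)] = value / DIVISORS[unit]
    return pack, unmapped


# Placeholder rows as they might appear across two source documents.
raw = [
    (2023, "Net Sales", 12_500, "thousands"),
    (2024, "Total Revenue", 14.0, "millions"),
    (2024, "Adj. EBITDA", 2_500_000, "dollars"),
    (2024, "Other income", 300, "thousands"),
]
pack, unmapped = normalize(raw)
print(pack, unmapped)
```

Returning unrecognized labels for review keeps the mapping decision with the analyst rather than burying it in the data pack.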

Earnings analysis

This Skill creates equity research earnings updates that analyze quarterly results for companies already under coverage.

What it does: Produces a fast-turnaround earnings update covering beats and misses, key metrics, updated estimates, and the revised thesis. The output is an 8-12 page document (3,000-5,000 words) with summary tables and charts.

Suggested data sources:

  • Earnings call transcripts (Aiera)
  • Investor presentations (Daloopa, Aiera)
  • Public company fundamentals (FactSet/CapIQ/Daloopa)
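
Beat/miss analysis compares each reported metric with an expected value. The sketch here assumes the comparison is against consensus estimates and that results within 1% count as in line; that threshold, the function name, and the figures are hypothetical, so use your team’s own convention.

```python
def classify(actual: float, consensus: float, band: float = 0.01):
    """Return the percent surprise and a beat/miss/in line label."""
    # abs() keeps the sign meaningful when consensus is negative.
    surprise = (actual - consensus) / abs(consensus)
    if surprise > band:
        return surprise, "beat"
    if surprise < -band:
        return surprise, "miss"
    return surprise, "in line"  # assumption: within a 1% band


# Placeholder (actual, consensus) pairs, not real results.
quarter = {
    "Revenue": (1030.0, 1000.0),
    "Operating income": (190.0, 200.0),
    "EPS": (1.99, 2.00),
}
results = {name: classify(a, c) for name, (a, c) in quarter.items()}
for name, (surprise, label) in results.items():
    print(f"{name}: {surprise:+.1%} ({label})")
```

The labels assume higher is better; for cost metrics, the beat and miss labels would be reversed.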

How to use these Skills

Claude for Financial Services Skills activate automatically when they are relevant to your task. You don’t need to invoke them explicitly; Claude decides which Skill to use based on your request.

For example, if you ask Claude to “Create a DCF model for Company XYZ,” Claude will automatically use the DCF modeling Skill. Similarly, asking for “comps analysis for ABC Corp” will trigger the comps analysis Skill.

To make sure Claude uses a particular Skill, name it in your prompt. For example, append “please use the DCF skill” to your request.

Practice: run one Skill on a company you know

Pick a company you cover or know well and ask for a comps analysis. Name the skill and spell out the shape of the output, since the spreadsheet has to fit how your team reads it:

Build a comps analysis for [a company you know well] with five public peers. Include valuation multiples and operating metrics for each peer, and a short write-up of the peer selection rationale. Please use the comps analysis skill.

When the spreadsheet comes back, check it the way you would check a first draft from a new analyst. Trace two or three of the multiples back to the underlying fundamentals, and read the peer selection rationale against the set you would have chosen yourself. Expect to adjust the first pass: a peer you would swap out or an assumption you would set differently is normal, because the Skill produces the draft and the judgment stays yours. If something doesn’t tie out, point it out and ask Claude to revise.
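
Tracing a multiple back to its fundamentals amounts to recomputing it from source figures and comparing the result with the spreadsheet. A small sketch of that check follows, assuming EV is market cap plus net debt and the sheet rounds to one decimal place. The helper name and figures are hypothetical.

```python
import math


def ties_out(reported: float, market_cap: float, net_debt: float,
             ebitda: float) -> bool:
    """Recompute EV/EBITDA from source figures and compare with the sheet."""
    recomputed = (market_cap + net_debt) / ebitda
    # Assumption: the sheet shows one decimal, so allow 0.05x for rounding.
    return math.isclose(reported, recomputed, abs_tol=0.05)


# Placeholder rows: (multiple in the sheet, market cap, net debt, EBITDA).
sample = {
    "Peer A": (10.0, 900.0, 100.0, 100.0),   # recomputes to 10.0x
    "Peer B": (11.0, 1100.0, 100.0, 100.0),  # recomputes to 12.0x
}
to_flag = [name for name, row in sample.items() if not ties_out(*row)]
print(to_flag)  # ['Peer B']
```

In this made-up case, 11.0x is what you get by dividing market cap alone by EBITDA, so the mismatch suggests net debt was left out. That is a specific point to raise when you ask for a revision.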

Best practices

  • Be specific about your requirements: Clearly state the company name, analysis type, and any specific parameters you need.
  • Provide context: Share relevant details like industry, time period, or specific metrics you want to focus on.
  • Review and refine: After Claude generates output using a Skill, you can ask for adjustments or additional analysis.
  • Combine Skills: Many workflows benefit from using several Skills together. For example, use the initiating coverage research Skill to start coverage, then the DCF Skill for valuation.

One habit carries beyond these six Skills: whenever a deliverable has to fit an existing workflow, name the skill you want and the format the output needs in the same prompt, then trace the numbers that matter back to their sources before the output leaves your desk.
