What you'll have at the end
Your organization has Claude seats, and you may be just starting out or mid-rollout. Some seats may be sitting unused, and some staff may already be using personal AI accounts you can't see. Training and use cases are part of the answer, but the first step is to put in writing how to use AI safely at work and what the guardrails are. This tutorial builds that foundation in three phases.
By the end, you'll have:
- Answered "how is my data used by Claude?" in writing, with links to the public pages your executive director (ED), board or legal counsel can check for themselves.
- Written a one-page AI use policy that leadership has signed and that gives staff clear guardrails around AI use.
- Invited every staff member to your organization's Claude account and told them what the policy allows and what it doesn't. AI use moves off personal accounts and onto the account you govern.
This isn't product training or a settings walk-through. For those, see Claude Academy and the Claude Enterprise Administrator Guide. If you haven't set up your account yet, start with Getting started with Claude for nonprofits.
This tutorial covers both Enterprise and Team plans. It's written for Team. Where Enterprise differs, an On Enterprise callout says so.
Before you start
Who this is for. You, the admin in charge of your organization's Claude settings, holding the Owner or Primary Owner role (roles below). If Organization settings > Members says you're an Admin, pair up with an Owner. Throughout, "you" means you, the admin, and "staff" means everyone at your organization who uses Claude.
| Role | What they can do |
|---|---|
| Primary Owner | One per organization, usually whoever set up the account. Can do everything an Owner can do, plus an organization-wide data export. |
| Owner | Changes the organization settings in Phase 3. |
| Admin | Invites and removes people. Can't change Phase 3 settings. |
| User | Uses Claude. Sees only their own chats and what colleagues share. |
Who you need. On Team: mostly you. You'll still send three questions to staff in Phase 2, and whoever leads the organization signs the half-page policy at the end.
Setup time. Team: about 30 minutes of your time, and a few days for staff to answer three questions.
Phase 1 - Understand how Claude handles your data
Nonprofits ask us the same six questions about their data. Each is answered below in plain English, with a link to the public page behind it. This summarizes Anthropic's public documentation and isn't legal advice. If anything here differs from your organization's agreement with Anthropic (for most Team plans, the Commercial Terms you accepted at signup), the agreement governs.
Note your organization's answers as you go; you'll use them in Phase 2.
Team vs Enterprise
Default data handling is the same on both plans: no training on your data by default, same default privacy, same security certifications (SOC 2, ISO 27001, ISO 42001). Both plans have single sign-on (SSO), domain verification and just-in-time (JIT) provisioning (accounts created the first time someone signs in).
1. What data goes into Claude?
The data you already have. Claude works with what staff give it: what they type or paste, files they upload (spreadsheets, PDFs, documents), and, if you turn connectors on, what it can read from tools like Google Drive or Microsoft 365. It can't reach anything you haven't connected, and with connectors on, it pulls in only what's relevant to what someone asks.
In practice that looks like a development director uploading last year's gift spreadsheet and asking which lapsed donors to call first, or a program lead pasting in survey responses to find the themes. Start there: the spreadsheets, documents and notes staff already handle every day.
Most of this information is already covered by the confidentiality rules you have today.
What's new is the conversation history: what staff asked and what Claude answered. The next five questions cover it: whether it's used to train models, who can see it, how long it's kept and where, and what changes when you connect other tools.
2. Is our data used to train Claude?
No. By default, Anthropic does not use conversations (including inputs and outputs), files or connected data from Team or Enterprise accounts to train its models. Learn more at our Privacy Center and in the Commercial Terms of Service.
The exception you control: when a staff member clicks thumbs-up or thumbs-down on a response, that conversation is submitted to Anthropic as feedback and may be used to improve Claude (see Manage user feedback settings). Owners can turn feedback on or off, so check how yours is set.
3. Who can see our conversations?
- Colleagues. Other staff see a conversation only if the person who had it shares it with them. Sharing a project (a workspace with its own instructions, files and chats) shares its instructions and files, not the chats in it. Each person's chats stay private by default. Owners decide whether projects can be shared or made public (visible to everyone in your organization, not outside it) at all.
- Owners and Admins can't browse conversations in the app either. A few routes do reach content, and you decide who holds them. On both plans, the Primary Owner can run the organization-wide data export of all conversations. On Enterprise, compliance tools can also access them through the Compliance API.
- Memory, if you turn it on, is private to each person, though it's included in organization data exports. See memory controls for Team and Enterprise plans.
- At Anthropic. Anthropic may process data for internal processes such as safety-related review, product support or incident response. Review the Data Processing Addendum for details.
- Outside your organization. People outside your organization can see only artifacts (something Claude built in a chat, like an interactive page or tool), and only if your settings allow it. Owners control outside sharing, both by email invitation and by link. Email invitations are on by default on Team and off on Enterprise; you'll set both kinds of sharing in Phase 3. See Share artifacts.
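If your IT volunteer or board treasurer prefers rules written as logic, the visibility rules for people inside your organization can be sketched in a few lines. This is a simplified model, not how Claude is built: the names Chat and can_read and the people in the example are hypothetical, and it leaves out Anthropic's own processing and any Enterprise-only routes.

```python
from dataclasses import dataclass, field


@dataclass
class Chat:
    """Hypothetical record of one conversation."""
    author: str
    shared_with: set = field(default_factory=set)


def can_read(viewer, role, chat, via="app"):
    """Return True if this person can reach the chat's content by this route."""
    if via == "export":
        # The organization-wide export belongs to the Primary Owner only.
        return role == "Primary Owner"
    # In the app, role doesn't matter: only the author and people it's shared with.
    return viewer == chat.author or viewer in chat.shared_with


chat = Chat(author="dana", shared_with={"lee"})  # hypothetical staff
print(can_read("lee", "User", chat))                    # True
print(can_read("pat", "Owner", chat))                   # False
print(can_read("kim", "Primary Owner", chat, "export"))  # True
```

Role only matters on the export route, which is why it's worth knowing exactly who your Primary Owner is.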
4. How long is data kept, and can we delete it?
- Conversations stay in your account until the staff member deletes them (or, on Enterprise, your retention period removes them). Once deleted, they leave that person's history immediately and Anthropic's back-end systems within 30 days, except where the law requires longer retention or as described below.
- Content that automated systems flag under Anthropic's Usage Policy (Anthropic's own rules for what Claude may be used for, separate from your policy) can be kept for up to two years, and the classification itself (a score, not your content) for up to seven years. This applies to flagged content, not everyday conversations.
- On Team, there's no auto-delete: conversations stay until staff delete them.
Learn more about how long Anthropic stores your organization's data.
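To see how the deletion limits play out on a calendar, here is a minimal sketch that turns them into latest-possible dates. It ignores flagged content and cases where the law requires longer retention. The function name and the dates are hypothetical.

```python
from datetime import date, timedelta


def latest_removal(deleted_on):
    """Latest dates each kind of data could still be held, per the limits above."""
    dates = {
        "chat history": deleted_on,  # removed immediately
        "back-end systems": deleted_on + timedelta(days=30),
    }
    return dates


# An everyday conversation deleted on a hypothetical date.
print(latest_removal(date(2026, 3, 2))["back-end systems"])  # 2026-04-01
```

The 30-day clock for an everyday conversation starts at deletion, so on Team nothing counts down until the staff member deletes the chat.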
5. Where does our data live, and who else handles it?
- Data is stored in the United States. By default, processing may route through data centers in the US, Europe, Asia and Australia (Enterprise plans on usage-based billing can restrict inference to the US). See where Anthropic's servers are located.
- Anthropic uses a published list of sub-processors: cloud hosting, support, billing and similar vendors. Anthropic posts changes to the Trust Center and gives advance notice of new sub-processors under its Data Processing Addendum; you can subscribe to the Trust Center news feed.
- Anthropic holds SOC 2 Type II, ISO 27001:2022 and ISO/IEC 42001:2023 (AI management) certifications. Reports and certificates are available from the Trust Center, some on request. See what certifications Anthropic has obtained.
Review security details at the Anthropic Trust Center.
6. What happens when we connect Claude to our other systems, or use skills?
Connectors (Google Drive, Gmail, Microsoft 365, Slack, your CRM via a custom connector, and others) let Claude read from a system when it's relevant to what a staff member asks, and take actions in it if you allow them.
- In your connected systems, Claude sees only what the staff member has access to. Take Google Drive: if a staff member can't open a file in Drive, Claude can't open it for them either. Each person signs in to the connected tool with their own account. There are two exceptions, both of which you'd set up on purpose. A custom connector (one your IT team or a vendor builds) that uses one shared login reaches whatever that login can access. With enterprise-managed authorization, IT authorizes a connector once for everyone. Making a connector available doesn't hand Claude anyone's login.
- Claude retrieves what's relevant at the time of the request. Whatever it retrieves becomes part of that conversation and follows the rules in questions 2-5: not used for training by default, visible to other staff only if the conversation is shared and to admins as described in question 3, and kept for the same retention period. The connected service itself still handles your data under its own terms. See how the Google Workspace connectors handle your data.
- Owners decide which connectors are available at all, what each may do (always allow, needs approval or blocked, per action) and, on Enterprise, which groups get which. Desktop extensions in the Claude Desktop app are open by default until you turn on the allowlist. You'll set all of this in Phase 3.
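The connector rules above stack: the Owner's settings apply, and so do the permissions of whichever login the connector uses. A minimal sketch follows. It's a mental model rather than Claude's actual logic; the rule table, file names, logins and the decide function are all hypothetical.

```python
# Hypothetical Owner settings: connector -> action -> rule.
ORG_RULES = {
    "drive": {"read": "always allow", "write": "needs approval"},
    "custom": {"read": "always allow", "write": "blocked"},
}

# Hypothetical permissions in the connected system: file -> logins that can open it.
FILE_ACCESS = {
    "gifts.xlsx": {"dana", "shared-bot"},
    "casework.docx": {"lee", "shared-bot"},
}


def decide(connector, action, resource, user, shared_login=None):
    """What happens when a staff member asks Claude to act on a resource."""
    rules = ORG_RULES.get(connector)
    if rules is None:
        return "connector not available"
    rule = rules[action]
    if rule == "blocked":
        return "blocked"
    # A shared-login connector acts as that login, not as the person asking.
    identity = shared_login or user
    if identity not in FILE_ACCESS.get(resource, set()):
        return "no access"
    return rule


print(decide("drive", "read", "casework.docx", "dana"))                 # no access
print(decide("custom", "read", "casework.docx", "dana", "shared-bot"))  # always allow
```

The last two lines show why a shared login deserves a second look: the same person asking for the same file gets a different answer.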
Skills are packaged instructions and reference files that teach Claude how your organization does a specific task, such as "draft a grant report in our format." Anything you put in a skill is treated like anything else you give Claude: not used for training by default, visible only where it's shared and to admins as described in question 3. Owners decide who can create, share and publish skills; see provision and manage skills for your organization.
What this means for donor, client and health data
- Donor and client information: most of it can go into your organization's Claude account, within your policy.
  - Donor data such as names and giving history: yes, within your policy.
  - Client-identifying information such as names and case notes: also within your policy, and the Phase 2 template makes it an ask-first item.
  - Health and disability details: leave them out unless your organization has the HIPAA-ready version of Claude (Enterprise plans only). If protected health information (PHI) is central to the work you want help with, read "Covered by HIPAA?" below first.
  - Immigration status: handle it like health details.
- In every case, none of this is used for training by default, it's visible only to the staff it's shared with and to admins as described in question 3, and your organization is responsible for complying with the laws that apply to its data (see the Commercial Terms and the Data Processing Addendum).
- Covered by HIPAA? If you're a clinic or a health plan, or you handle health records for one, PHI needs a Business Associate Agreement (BAA) with Anthropic. That's available with the HIPAA-ready configuration on Enterprise plans, and not on Team. On Team, keep PHI out of Claude entirely and use Claude for everything else: grant writing, board reports, policies, de-identified program summaries. If PHI is central to the work you want help with, contact our sales team about Enterprise.
- Not sure whether HIPAA applies to you? That depends on the services you provide and who you provide them for. Anthropic can't make that determination for you. Check with your legal counsel or compliance lead before client health details go in.
- When in doubt, ask one question: would I be comfortable if a colleague saw this in a shared project? If not, leave it out or strip the identifying details first. Staff can apply that test without legal training.
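One document often mixes several kinds of data, and the strictest rule is the safe one to follow. Here is a minimal sketch of that triage using the categories above. The category labels and the triage function are hypothetical. It assumes that health and immigration details become ask-first (not automatically fine) with the HIPAA-ready version, and that any category not listed is ask-first too. It doesn't replace your legal counsel's view on HIPAA.

```python
LEVELS = ["ok within policy", "ask first", "leave out"]  # least to most strict


def rule_for(kind, hipaa_ready):
    """Rule for one hypothetical data category."""
    if kind == "donor":
        return "ok within policy"
    if kind in ("health", "immigration"):
        # Assumption: still ask-first even with the HIPAA-ready version.
        return "ask first" if hipaa_ready else "leave out"
    # Client-identifying data, plus (assumption) anything not listed.
    return "ask first"


def triage(kinds, hipaa_ready=False, ok_if_colleague_saw=True):
    """Strictest rule across every kind of data in one document."""
    if not ok_if_colleague_saw:
        return "leave out"  # or strip the identifying details and try again
    rules = [rule_for(kind, hipaa_ready) for kind in kinds]
    return max(rules, key=LEVELS.index, default="ok within policy")


print(triage(["donor"]))             # ok within policy
print(triage(["donor", "client"]))   # ask first
print(triage(["client", "health"]))  # leave out
```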
Phase 2 - Write your AI use policy
If you don't have a written AI policy yet, that's normal. Write something short first and treat it as a living document. You're not starting from scratch: as Phase 1 said, your existing confidentiality rules still apply, and this policy mostly says how they carry over to Claude.
Don't try to cover every team and every scenario in one pass. Start where the need is clearest (one program team, one type of data, one connector) and add to it as staff bring you new use cases and as Claude changes. Holding out for one comprehensive policy is how organizations stall, and the next product update would reopen it anyway.
Step 1 asks staff before you draft anything, so the policy answers their real questions in their own words.
Step 1. Run a three-question staff check-in (give people 3-4 days to answer)
Before you write anything, find out what's already happening. Leadership and staff usually see AI use differently, and NTEN and The Bridgespan Group's State of Nonprofit AI Adoption and Governance report (2026) describes the gap. A short check-in closes most of it and gives you raw material for the policy.
Send the questions below to all staff (Team) or through team leads (Enterprise), as an anonymous form:
We are in the process of putting together an AI use policy, and would like your input so that the policy reflects how you actually work and what you need to be successful. Please take a few minutes to answer these three questions - there are no wrong answers, and all responses are anonymous.
1. What are you already using AI for at work, if anything?
2. What would you want to use it for if you knew it was OK?
3. What type of data do you want to use with AI?
Anything else you'd like to share? (optional)
Step 2. Make six decisions
Work through these with your signer (the leader who will approve the policy, such as your ED). Each decision becomes a short section of the policy. Under each one is example text you can adapt, from a fictional organization, Riverbend Community Services.
1. Purpose - why we use AI. Frame it around the time it gives staff back.
Riverbend uses AI tools to give staff time back for the work only people can do. This policy exists so everyone knows what's encouraged, what's off-limits, and who to ask when something is unclear.
2. What we encourage, what needs a conversation first, and what's off-limits. The staff check-in answers go here (see Step 3). Lead with what you want staff to use Claude for, and keep the not-permitted list short. A long list of limits reads as a warning, and staff stop using the ask-first route.
Encouraged. Everyday work in your organization's Claude account, under two standing rules: a person reviews anything before it goes outside the organization, and staff leave out names and identifiers when the task doesn't need them. Examples include:
- Drafting and editing: grant proposals and reports, donor appeals and acknowledgements, newsletters, board memos, job postings
- Summarizing and analyzing: meeting notes, survey results, research and policy scans
- Donor and supporter information: names, contact details, giving history
- Program and client data in aggregate or with identifiers removed
- Internal operations: budgets and spreadsheets, process documentation, planning, translating materials
Ask first. Some work is legitimate but higher-stakes, and usually only a few people or one team need it. Bring the use case to [policy owner] before you start; we'll agree on guardrails together and write the decision down so the next person doesn't have to ask again. Most asks end in "yes, and here's how."
- Client-identifying information: names, service history, assessments, case notes, anything about minors. For some programs, being identified as a client is itself sensitive, so [policy owner] decides once whether client names are ask-first or off-limits for us. Health and disability details stay out unless we have the HIPAA-ready version of Claude; treat immigration status the same way.
- Bulk donor exports, wealth screening or major-gift research on named individuals
- HR and personnel matters: hiring screens, performance write-ups, investigations
- Connecting Claude to a new system of record (CRM, case management, finance) through a connector
- Preparing filings or formal responses to a regulator, auditor or attorney
Not permitted. A short list of hard lines that apply to everyone, with no exception process.
- Entering client health or disability records, unless we have the HIPAA-ready version of Claude
- Using Claude's output as the final decision on a client's eligibility, benefits or services
- Anything that impersonates a real person
- Using a personal Claude account, or any other AI tool, for work covered by this policy
3. How Claude handles our data. A few lines, lifted from Phase 1. Say whether feedback is on or off.
Our Claude account is on Anthropic's [Team/Enterprise] plan. Under Anthropic's commercial terms, by default our conversations and files are not used to train AI models and aren't visible to colleagues unless we share them. Our Primary Owner can export all conversations [on Enterprise, add: and our compliance tools can access them through the Compliance API]. Anthropic may process them for internal processes such as safety-related review, product support or incident response (see Anthropic's Data Processing Addendum). They're covered by Anthropic's Commercial Terms of Service (or our organization's agreement with Anthropic) [link]. The feedback buttons are [on/off]. [If on: don't submit feedback on conversations that contain client or donor details.]
4. A person checks the output. Every version of your policy needs this line. Checking well is a skill: the AI Fluency for nonprofits course teaches it as Discernment. Point staff there.
A staff member reviews anything AI produces before it is sent externally, published, or used to make a decision about a person.
Staff who use AI complete the AI Fluency for nonprofits course in their first 30 days.
5. Which tools. Use the organization's account. Name the connectors and skills that are on and tell staff to use them: that's where most of the time savings are. Say whether memory is on.
Use Riverbend's Claude account (you'll receive an invitation). Please don't use personal AI accounts for Riverbend work. Connected and encouraged: Google Drive, Gmail. Skills on: [your list] - start with [the one staff asked for most]. Not yet: Salesforce. Ask [policy owner] before connecting anything else. Memory: on. Switch it on under Settings > Memory so Claude keeps Riverbend's context between chats.
6. Policy owner, Primary Owner, signer, review date. Name the policy owner and the Primary Owner on the Claude account.
Policy owner: [Name, title]. Claude account Primary Owner: [Name, title]. Approved by: [ED name], [date]. We'll revisit this in 90 days, or sooner if Anthropic changes how it handles data or we connect a new system that holds client information.
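The example text uses square brackets for everything you have to fill in, and it's easy to miss one before signing. A minimal sketch of a last check, assuming you've saved the draft as plain text and that square brackets appear only around placeholders. The function names and the filled-in name are hypothetical.

```python
import re

# Matches one bracketed placeholder with no nested brackets, e.g. [date].
PLACEHOLDER = re.compile(r"\[[^\[\]]+\]")


def fill(draft, answers):
    """Replace each placeholder with its answer (every occurrence)."""
    for placeholder, value in answers.items():
        draft = draft.replace(placeholder, value)
    return draft


def unfilled(draft):
    """List the placeholders still left in the text, in order."""
    return PLACEHOLDER.findall(draft)


draft = "Policy owner: [Name, title]. Approved by: [ED name], [date]."
draft = fill(draft, {"[Name, title]": "Alex Doe, Operations Manager"})  # hypothetical
print(unfilled(draft))  # ['[ED name]', '[date]']
```

Searching the document for "[" does the same job by hand. Fill [Name, title] one at a time if the policy owner and the Primary Owner are different people.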
Step 3. Let Claude draft decisions 2 and 5 from what staff said
Staff find a policy easier to recognize and follow when it uses their own words. You're an Owner and this is the account you govern, so it's fine to use it before the policy is signed. Open your organization's Claude account, paste in the staff check-in responses and run this prompt:
I'm writing a one-page AI use policy for a nonprofit. Below are anonymous staff answers to three questions: what they already use AI for, what they'd use it for if they knew it was OK, and what types of data they want to use with it.
Draft two sections for me:
(a) "What we encourage, what needs a conversation first, and what's off-limits." Group what staff already do and want to do into a short encouraged list. Sort the data types they named, plus these fixed rules [no client health or disability records; human review before anything external; no impersonation; no personal AI accounts for work], into a short ask-first list for higher-stakes work and a short not-permitted list. Use their language where you can.
(b) "Which tools and connected systems." Based on what they mention using, suggest which connectors we should approve first and which to hold.
Then write a three-sentence "you said, we decided" paragraph I can send to staff showing how their input shaped the policy. Plain language, warm, no jargon.
[paste staff responses here]
Review what comes back with your signer before it goes in the policy.
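If your form tool exports the check-in as a CSV file, a short script can group the answers by question and mask contact details staff typed in by accident. This is a minimal sketch: the column names and sample answers are hypothetical, the phone pattern assumes US-style numbers, and it won't catch names, so read the result before you paste it.

```python
import csv
import io
import re

EMAIL = re.compile(r"[\w.+-]+@[\w-]+(?:\.[\w-]+)+")
# Assumption: US-style numbers such as 555-010-0000 or (555) 010-0000.
PHONE = re.compile(r"(?:\(\d{3}\)\s?|\b\d{3}[\s.-])\d{3}[\s.-]\d{4}\b")


def scrub(text):
    """Mask email addresses and phone numbers. Names are not detected."""
    return PHONE.sub("[phone removed]", EMAIL.sub("[email removed]", text))


def format_responses(csv_text):
    """Group non-empty answers under each question, ready to paste."""
    reader = csv.DictReader(io.StringIO(csv_text))
    rows = list(reader)
    sections = []
    for question in reader.fieldnames:
        answers = [(row[question] or "").strip() for row in rows]
        lines = [f"- {scrub(answer)}" for answer in answers if answer]
        sections.append("\n".join([question] + lines))
    return "\n\n".join(sections)


# Hypothetical export: one column per question, one row per person.
SAMPLE = (
    "Using now,Would use,Data types\n"
    "Drafting emails,Grant reports (ask sam@example.org),Donor lists\n"
    ",Meeting notes,\n"
)
print(format_responses(SAMPLE))
```

Grouping by question instead of by person also makes it harder to tell whose answers are whose, which helps keep the anonymity you promised.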
Step 4. Get it signed
Send your signer the draft policy from Steps 2 and 3, plus Phase 1 of this tutorial for the facts behind it, and ask for a yes or comments by a specific date. If legal or your board wants the underlying documents, the claims in Phase 1 link to Anthropic's public pages.
For a starting point, use the AI use policy template from Step 2. No Claude account yet? Use the Google Docs version instead. If you want a fuller policy document, NTEN's AI for nonprofits resource hub has two downloadable policy templates (NTEN's and ANB Advisory Group's) plus community examples. The Integration lesson in AI Fluency for nonprofits walks you through drafting one step by step. Most organizations under 50 staff won't need more than one page. Larger ones usually start from one of the NTEN templates.
Phase 3 - Roll it out and keep it current
You have a signed policy. Now set the handful of settings that enforce it, then tell staff.
Step 1. Set the few settings that enforce the policy
Most of these are under Organization settings.
| Setting | Where | What to do | On Enterprise |
|---|---|---|---|
| Who's an Owner | Organization settings > Members | Keep Owners to one or two named people, and make one of them the policy owner from Phase 2. Organization settings > Members shows who holds each role, and the roles table under Before you start explains each one. See roles and permissions. | Enterprise can also add custom roles. |
| Which connectors are on | Organization settings > Connectors; Organization settings > Connectors > Desktop | Decide your day-one list and add only those. On both plans you can also restrict what each connector may do, organization-wide. On Team, a connector you add is available to all staff, so limiting who uses it is a policy rule. See use connectors to extend Claude's capabilities. If staff use the Claude Desktop app, turn on the desktop extension allowlist, then add the extensions you approve. Anything installed before that is removed and has to be reinstalled, so pick a quiet time. | On Enterprise it can be a setting: custom roles let you grant connectors (or individual actions within them) to specific groups. See set up role-based permissions. |
| Whether projects can be shared and made public | Organization settings > Data and privacy | Project sharing and public projects are both allowed by default on both plans, so a staff member can make a project visible to everyone in the organization. That's fine for most organizations. Turn Public projects off if teams handle confidential casework. See control project sharing for your organization. | |
| Sharing outside the organization, and skill publishing | Organization settings > Artifacts; Organization settings > Plugins & skills | In Organization settings > Artifacts, set outside sharing (email invitations and links) to match your human-review rule. In Organization settings > Plugins & skills, check that Publishing is set to Requires review so an Owner approves a skill before everyone gets it. | |
| Memory | Organization settings > Capabilities | Turn memory on for the organization and ask staff to switch it on under Settings > Memory; it stays off for each person until they do. Deleting a chat doesn't delete what Claude remembered from it, though people can delete individual memories. Before you turn memory off for the organization later, check the memory article for what happens to saved memory. | Settle retention before this step, since your retention setting affects memory. Memory isn't available with HIPAA or public-sector agreements; check who can use memory. |
| User feedback | The Rate chats setting under Organization settings > Data and privacy | On or off. Check how yours is set, pick one and note it in the policy (Phase 2, decision 3). See manage user feedback settings. | |
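The settings only enforce the policy if the two match. One way to check is to write down what the policy says, write down what you see in Organization settings, and compare the lists. A minimal sketch follows; nothing here reads from Claude, you type both sides in by hand, and the labels and values are hypothetical.

```python
# Hypothetical values: what the signed policy says.
POLICY = {
    "connectors": {"Google Drive", "Gmail"},
    "public projects": "off",
    "skill publishing": "Requires review",
    "memory": "on",
    "rate chats": "off",
}

# Hypothetical values: what you saw in Organization settings today.
OBSERVED = {
    "connectors": {"Google Drive", "Gmail", "Slack"},
    "public projects": "off",
    "skill publishing": "Requires review",
    "memory": "on",
    "rate chats": "on",
}


def mismatches(policy, observed):
    """Map each setting that differs to its (policy, observed) pair."""
    return {
        name: (wanted, observed.get(name))
        for name, wanted in policy.items()
        if observed.get(name) != wanted
    }


print(list(mismatches(POLICY, OBSERVED)))  # ['connectors', 'rate chats']
```

For each mismatch, either change the setting or update the policy, so staff never read one rule and meet another.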
The policy itself. Let staff look it up through Claude. If your nonprofit is verified, the Claude for Nonprofits plugin is installed by default and includes an AI use policy lookup skill, so staff can ask Claude "can I use Claude for this?" and get an answer from your rules.
- Save the signed policy where staff can already reach it, such as a shared Drive folder or your intranet.
- The first time someone asks, Claude asks where the policy lives: they point it at the document through a connector or drop it into the chat, and if memory is on, Claude remembers it for next time.
- The plugin needs Skills and Cowork (the mode where you hand Claude a whole task and it works through it across your files and connected tools) turned on for your organization (see Manage plugins for your organization).
- To save staff that first step, an Owner can add a line under Organization settings > Organization and access > Organization instructions, for example: "Our AI use policy is the document called AI use policy in the shared Policies folder".
If staff use Claude Code (both plans): have developers sign in to Claude Code with the organization's account, so the policy covers their work as well as chat. IT can restrict logins to your organization with Claude Code managed settings.
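For IT, here is a minimal sketch of what that restriction might look like as a managed settings file. The keys forceLoginMethod and forceLoginOrgUUID and the value "claudeai" are assumptions to confirm against the current Claude Code managed settings documentation, along with where the file goes on each operating system. The all-zero ID is a placeholder for your organization's own, and the function name is hypothetical.

```python
import json
import uuid


def login_settings(org_id):
    """Build JSON text for a managed settings file that pins the login."""
    uuid.UUID(org_id)  # raises ValueError if the ID isn't a valid UUID
    settings = {
        # Assumption: confirm both key names and the value in the current docs.
        "forceLoginMethod": "claudeai",
        "forceLoginOrgUUID": org_id,
    }
    return json.dumps(settings, indent=2)


# Placeholder ID: replace with your organization's.
print(login_settings("00000000-0000-0000-0000-000000000000"))
```

Try it on one developer's machine before IT deploys it to everyone.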
Step 2. Tell staff
1. Invite everyone you have seats for, not just the people who asked. The policy says "use our account, not personal ones," so everyone needs an invitation or that line is empty.
- Each invitation takes up a seat the moment you send it, so first check your count under Organization settings > Organization and access (Total seats). See purchase and manage seats on Team or Enterprise plans, or on Enterprise ask your Anthropic contact.
- Fewer seats than staff? Invite in waves: start with the teams whose check-in answers showed the most use, tell everyone else when their turn comes, and keep the policy organization-wide from day one.
- For a structured pilot, the launch section of the Enterprise Administrator Guide covers champions and phased rollout.
- Send the invitations and the note today; the domain work below can follow when IT is ready.
- Both plans offer two ways to add people, and they differ when seats run out.
  - By email (Organization settings > Members): each pending invitation uses one of your purchased seats.
  - By invite link (Organization settings > Organization and access; on by default on Team, off on Enterprise, not available with SSO) or organization discovery (staff on your domain are prompted to join when they sign up): once your purchased seats are used, each new joiner can add a paid seat automatically (see Find and join a Team or Enterprise organization).
  - To stay inside your count, invite by email. See manage members on Team and Enterprise plans.
- Staff whose email is on another domain first need that domain added to your allowed domains (the email domains permitted to join, in Organization settings).
- To stop new personal accounts on your domain (both plans): verify your email domain (whoever manages your website domain adds one DNS record; it can take up to two days to show as verified) and turn on Restrict organization creation. After that, nobody can create a new personal Claude account with a work address; they join yours by invitation, invite link or organization discovery instead.
2. Communicate, more than once. Send the note below today, then say it again at your next all-staff meeting, ask managers to raise it with their teams, and pin the policy where staff already look. To start, copy Riverbend's and swap the brackets (drop the ask-Claude line if the plugin isn't on for your organization):
Hi all - we now have an AI use policy, shaped by what you told us recently (thank you). Short version: [link to policy].
You'll get an invitation to [organization]'s Claude account today. Use it instead of personal AI tools for [organization] work.
[You said / we decided paragraph from Phase 2, Step 3.]
Questions about what's OK: ask [policy owner], or ask Claude "can I use Claude for this?" Something not working: [support route].
Want to learn how to use it well: the Claude for Nonprofits session for staff: A Staff Guide to Making Claude Useful on Day One.
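If you have fewer seats than staff, the first wave of invitations comes down to simple arithmetic: free seats are total seats minus current members minus pending invitations. A minimal sketch of planning that wave, assuming you invite whole teams at a time and can estimate each team's current AI use from the check-in. The team names, numbers and function names are hypothetical.

```python
def free_seats(total, members, pending):
    """Pending email invitations already hold a seat, so subtract them too."""
    return max(total - members - pending, 0)


def plan_wave(teams, seats):
    """Invite whole teams, highest reported use first; the rest wait."""
    invite, wait = [], []
    for name, size, _ in sorted(teams, key=lambda team: team[2], reverse=True):
        if size <= seats:
            invite.append(name)
            seats -= size
        else:
            wait.append(name)
    return invite, wait, seats


# Hypothetical teams: (name, staff to invite, staff reporting AI use).
TEAMS = [("Development", 6, 5), ("Programs", 14, 9), ("Operations", 8, 2)]

seats = free_seats(total=30, members=4, pending=2)  # 24
print(plan_wave(TEAMS, seats))
# (['Programs', 'Development'], ['Operations'], 4)
```

The count only holds if people join by email invitation; invite links and organization discovery can add paid seats beyond it.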
Step 3. Keep it current
A week after the invitations go out, open Organization settings > Members and resend anything still pending, then open Analytics from your user menu to see who has started. Put a 90-day reminder in your calendar to review the policy. Revisit it sooner if:
- Anthropic changes how it handles data. Follow the Help Center release notes and in-product notifications. For the source documents, click Subscribe to updates on the Trust Center, and keep an eye on the Privacy Center and the Commercial Terms.
- You want to connect a system that holds client or donor data.
- Staff keep asking the policy owner the same question, and the policy doesn't answer it.
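The schedule above can be sketched as two dates, with any of the three triggers pulling the review forward. This assumes the 90 days count from the day invitations go out; count from the signing date instead if your policy says so. The function name and dates are hypothetical.

```python
from datetime import date, timedelta


def follow_ups(invited_on, trigger_dates=()):
    """Return (pending-invitation check, next policy review)."""
    check = invited_on + timedelta(days=7)
    # Assumption: the 90 days start when invitations go out.
    scheduled = invited_on + timedelta(days=90)
    # The earliest trigger wins if it comes before the scheduled review.
    review = min([scheduled, *trigger_dates])
    return check, review


check, review = follow_ups(date(2026, 3, 2))
print(check, review)  # 2026-03-09 2026-05-31

# Planning to connect a CRM in April moves the review up.
print(follow_ups(date(2026, 3, 2), [date(2026, 4, 15)])[1])  # 2026-04-15
```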
What's next
Enterprise admins: continue with the Claude Enterprise Administrator Guide for configuration in depth. Everyone: send staff the Claude for Nonprofits session for staff, A Staff Guide to Making Claude Useful on Day One, along with the note above. Questions after reading this: the session for admins, An Admin's Guide to Data Handling and AI Use Policy, walks through this tutorial with live Q&A.
Learn more
- Getting started with Claude for nonprofits: nonprofit pricing, verification and the nonprofit connectors, from Claude Academy.
- AI Fluency for nonprofits: the full course from Anthropic and GivingTuesday. Its Integration lesson is the policy-drafting exercise referenced in Phase 2.
- Claude 101: the self-paced introductory course on Claude Academy, for staff once they have their invitation.
- Is my data used for model training? and How long do you store my organization's data?: the two Privacy Center articles to forward to whoever signs.
- Anthropic Trust Center and the Data Processing Addendum: certifications, sub-processors, security documentation and the contractual data terms.