“Can I put our donor list into Claude?” A development associate has thank-you letters to write and takes care with donor information, so she asks before connecting any tools or sharing the list.
Each time she asks, Claude checks the organization’s own AI use policy and tells her what the policy says. She then connects the tools and shares the list, and Claude drafts a letter for each donor.