Tell Claude where things live, once. An operations lead who is new to Claude asks it to learn where her organization keeps everything.
Claude asks a few quick rounds of questions, she connects the one tool it can’t reach yet, and Claude saves a map of what lives where to memory. Weeks later, when a grant report comes due, Claude goes straight to the right tools and drafts it.