Plan a year-end campaign with Claude

An operations lead at an organization with no marketing staff has a year-end campaign to plan and five hours a week to do it.

Claude Cowork

Claude builds a plan that fits her hours and, after checking that the parent featured in the story agreed to share it, drafts the appeal in the organization’s voice. Before the appeal goes out, Claude flags the tax wording for an accountant to confirm and notes that it can’t find a source for one impact number. After the campaign, she gets a short board deck built from the results.
