Hire and onboard a new team member with Claude

From open role to first 90 days. An operations manager has an open seat for a development associate.

Claude Cowork

Claude builds the hiring packet: job post, interview guide and screening rubric. Once the manager makes the hire, Claude plans the first 90 days, starting with the paperwork and setup due before day one. When the new associate asks whether she can keep a donor’s gift card, Claude answers from the handbook.
