Welcome to the Claude for nonprofits community. This guide provides everything you need to successfully launch and scale Claude at your organization.
The framework below is flexible and self-paced. Move through the phases at whatever speed works for your team.
Phase 1: Foundation (technical setup and access)
Key resources
- Getting started guides covering SSO, user management, and technical configuration
- Driving adoption at your organization course with customizable templates for change management
- Deploying Claude Enterprise with confidence course on the five decisions that shape a rollout, for Enterprise plans
Recommended actions
- Complete user management and technical configuration (SSO, plus SCIM on Enterprise plans)
- Set data retention and sharing policies
- Define success metrics using your usage analytics dashboard and surveys
- Plan your change management strategy, including its success criteria
Implementation tips
- Identify an implementation leader to complete adoption training
- Acknowledge challenges early and maintain open communication
- Establish Slack or Teams channels and office hours, each with a designated owner
- Bookmark the Claude help center for technical support
Phase 2: Activation (first users and early wins)
Key resources
Recommended actions
- Create shared projects and upload Claude documentation
- Recruit 3–5 team members as champions to give pilot feedback
- Select use cases strategically: start with a horizontal productivity win (one that helps people across departments), then add department-specific cases
Implementation tips
- Launch Slack or Teams channels for ongoing discussion
- Host 30-day retrospectives to capture lessons learned
- Use Claude itself to facilitate planning. Try a prompt like:
  "Help me design a 30-day pilot plan for introducing Claude to our fundraising team. Include milestones, success metrics, and potential challenges."
- Send baseline surveys to track progress and use cases
Phase 3: Acceleration (scaling and integration)
Key resources
- Use case library
- View usage analytics for Team and Enterprise plans
- MCP connector directory
Recommended actions
- Build a weekly use case spotlight schedule
- Track activity metrics in your usage analytics dashboard and with surveys
- Enable appropriate connectors and capabilities in admin settings
Implementation tips
- Monitor leading indicators, each as a percentage: weekly active users, users with 10+ chats, and project adoption
- Share success stories internally and regularly
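
If you keep per-user activity counts, the three leading indicators above reduce to simple ratios. Here is a minimal sketch, assuming one record per person with access to Claude. The `UserActivity` fields, the `leading_indicators` function, the definitions of "active" and "project adoption", and the sample numbers are all hypothetical, and your usage analytics dashboard may define or report these metrics differently.

```python
from dataclasses import dataclass


@dataclass
class UserActivity:
    """Hypothetical per-user record (assumed, not a real export format)."""
    chats_last_7_days: int
    total_chats: int
    projects_used: int


def leading_indicators(users: list[UserActivity]) -> dict[str, float]:
    """Return each indicator as a percentage of all users in the list."""
    if not users:
        raise ValueError("at least one user record is required")

    def pct(count: int) -> float:
        # Share of all users, rounded to one decimal place.
        return round(100 * count / len(users), 1)

    return {
        # Assumption: "active" means at least one chat in the last 7 days.
        "weekly_active_pct": pct(sum(u.chats_last_7_days > 0 for u in users)),
        # Assumption: the 10-chat threshold counts all chats to date.
        "ten_plus_chats_pct": pct(sum(u.total_chats >= 10 for u in users)),
        # Assumption: "project adoption" means using at least one project.
        "project_adoption_pct": pct(sum(u.projects_used > 0 for u in users)),
    }


# Made-up sample data for a four-person pilot group.
pilot_group = [
    UserActivity(chats_last_7_days=5, total_chats=30, projects_used=2),
    UserActivity(chats_last_7_days=1, total_chats=10, projects_used=0),
    UserActivity(chats_last_7_days=0, total_chats=4, projects_used=0),
    UserActivity(chats_last_7_days=3, total_chats=9, projects_used=0),
]

indicators = leading_indicators(pilot_group)
print(indicators)
# {'weekly_active_pct': 75.0, 'ten_plus_chats_pct': 50.0, 'project_adoption_pct': 25.0}
```

Including people with zero activity in the list keeps the denominator at everyone with access, so the percentages reflect adoption across the whole group rather than only among existing users.
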
Phase 4: Expansion (advanced use cases and impact)
Key resources
- Claude train the trainer program (self-paced course)
- Case studies hub
Recommended actions
- Run internal train-the-trainer programs to build expertise
- Identify additional teams or functions interested in adopting Claude
Implementation tips
Sustainable adoption means building internal expertise. As AI shifts from optional to an expected part of each role, your trained champions become the peer support network that scales its impact across your organization.
Note: There's no "right" timeline for implementation. Whether you're moving quickly toward organization-wide adoption or taking a measured, department-specific approach, we're here to support your journey.