Claude for Teachers in action

Claude for Teachers can help you be more effective in your classroom. Give it the class data you already keep (roster, scores, attendance, your own notes), and it can plan differentiated lessons for each group of your students. It can also coach your teaching based on each day's lesson, on a schedule you set.

Understand My Classroom, Build Tomorrow

See a high school teacher use Claude for Teachers to build an understanding of his classroom from the class data he already has, then plan differentiated lessons from that understanding. Hand Claude one folder of scores, attendance, and grouping notes. It comes back with a class report and a lesson that gives each group of students the personalized work they need. You decide what reaches the classroom.

Every Day at Four

See how an elementary school teacher uses Claude for Teachers to analyze their teaching and get coached on it. One spoken brief sets the routine: every school day at four, Claude reads the day's lesson from your TeachFX recording, tells you what worked and what to adjust, and drafts tomorrow's plan with supports for English language learners built in, all while you drive home.

Claude for Teachers is available now, free for verified US K-12 educators.