Claude for Word: Turn a draft into a finished document with Claude

Claude for Word works with you directly in your document. This video shows how to turn a rough draft into a polished, finished document without leaving Word.

7 min · Claude for Word