Claude Tag is Claude working in your team's Slack channels, with its own accounts in your tools. People tag Claude the way they'd tag a colleague, and Claude Tag picks up the work and follows through in the thread. Hand it standing work and it runs on its own: a Monday-morning routine posts its report before anyone opens Slack. Out of the box, anyone in your Slack workspace can tag Claude, whether or not they have a Claude account, and Claude Tag answers using your team's connected tools, from Google Drive to BigQuery to GitHub. By the end of this guide you'll have paired the workspace, decided who can use Claude Tag, connected its tools, capped its spending, and planned the rollout.
1. Before you start
You will need:
- A Team or Enterprise plan: individual plans and third-party deployments don't qualify (the prerequisites cover what to do if you don't have one).
- An Owner (or Primary Owner) in the Claude organization that will hold the pairing: pairing is Owner-only, and so are access bundles unless you're on Enterprise, where a Claude Tag admin (a member whose custom role has the Claude Tag Admin permission) can manage them and a channel manager can create one for their assigned channel (section 4). Owner status in another Claude organization does not apply.
- A Slack workspace admin: installs the app and generates the pairing code. On Enterprise Grid, a Grid org admin also qualifies. The code is single-use and expires 15 minutes after generation, so coordinate to be online at the same time. This person can be the same as the Owner.
- A funded usage balance: on a Team plan, Claude Tag won't answer in channels until your organization's usage balance is funded. How channel work bills, and the card-billed vs. invoiced difference, is in "Set a spend limit".
- An IP allowlist entry, filed early: if a connected service restricts by source IP, add Anthropic's published egress range now; enterprise allowlist changes can take days, and every connected service must be reachable from the internet ("network requirements" has the range).
- A Claude organization without Zero Data Retention (ZDR), customer-managed encryption keys (CMEK), or Anthropic's HIPAA configuration for Claude Code and Cowork in local mode: none of these permits Claude Tag. If other Claude products need them, ask your account team about a separate Claude organization to hold the Slack pairing.
- On an Enterprise plan, the Enable Claude Tag switch turned on: launching Claude Tag (section 3) turns on this switch, at the top of the Claude Tag admin page (Enable Claude Tag for your organization on the earlier admin page). While it's off, every mention and direct message (DM) gets a reply that Claude Tag has been turned off for your organization. An Owner can turn it on. Where the Claude Tag docs mention Enable Claude Tag in Slack at the top of the Claude Tag admin page, they mean this switch, not the one with that name on the Slack page (section 4).
- One Claude organization to hold the pairing: a Slack workspace (or Enterprise Grid) pairs with one Claude organization at a time. If your company has multiple organizations, determine which one holds the pairing before you connect.
The six decisions you own
- Where Claude Tag lives: the paired workspace and which channels it works in (sections 3–4).
- Who steers it: Owners hold the admin controls (on Enterprise, they can share most of them through a custom role); channel members shape their own channel from within it (sections 4–5).
- What it can touch: repositories, credentials, connections, and plugins, organized into access bundles and scoped to different levels (section 4).
- How it behaves: ambient or mention-only, set with the How Claude participates choice on each channel's Configure page, plus written instructions (section 5).
- What it remembers: channel and workspace memory that you can open, edit, and delete (section 5).
- What it costs: a monthly ceiling for the organization and a limit per channel (section 6).
When a question about Claude Tag comes up later, start by working out which of the six it touches.
2. The map: five surfaces, three scopes
Claude Tag's settings are spread across several pages in claude.ai and Slack, each controlling a different type of configuration.
| Surface | Who changes it | What it controls |
|---|---|---|
| The Claude Tag admin page, under Organization settings › Products | An Owner (on Enterprise, a Claude Tag admin can manage most of it; section 4) | Access, custom instructions, the default model, and where Claude Tag may operate, per scope, plus each channel's How Claude participates choice |
| The Usage page, under Organization settings › Usage | An Owner | The organization spend limit, per-channel limits, and the per-channel spend breakdown |
| The Configure link, in the footer of Claude's replies in Slack (Grid-shared channels have no Configure link) | Channel members in your Claude organization | That one channel's How Claude participates choice, its instructions, and its plugins (an Owner or a Claude Tag admin can block member edits to this page) |
| Personal connectors on claude.ai | Each user | Which of their own tools apply in their one-to-one direct messages with Claude Tag and, after they allow it, for their own tasks in a channel or group DM |
| The Analytics page, under Analytics › Claude Tag | Anyone who can view the Analytics dashboard | Read-only: spend to date and projected, spend by channel, and spend by kind of work |
Channel memory and individual routines aren't created on a settings page: you shape both by talking to Claude Tag in the channel. An Owner can review both (memory files from the ⋯ menu on a workspace's or channel's page, section 5; routines from the Activity page's Scheduled work tab, section 7). The settings map is the one-page reference.
Access is granted in scopes, and scopes inherit downward
Access is packaged into access bundles: named sets of connections, repository grants, domains, plugins, and instructions. Bundles attach to scopes. There are three scopes:
- The Slack page: the organization-wide root that every channel gets.
- A workspace: everything Claude Tag does in that paired workspace.
- A single channel: just that one room.
Scopes stack downward, so a channel sees the union of everything above it plus its own:
- Narrower scopes only ever add: detaching a channel's bundle removes only that channel's additions; the workspace's and the Slack page's bundles still apply there.
- When two scopes hold a credential for the same host, the narrowest scope supplies it: channel beats workspace beats the Slack page, with no fallback. If the winning credential returns a 401 or 403, Claude Tag does not quietly retry with the next one.
- Custom instructions concatenate top-down: Slack first, then workspace, then channel. A channel's instructions add to what's set above it.
- A thread keeps what it started with: a running thread keeps the skills, plugins, and custom instructions it began with, while connections and domain rules apply on every request, so a connection added mid-thread works if you name the service. After any configuration change, test from a new top-level thread.
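The first three stacking rules can be sketched as one pass from the broadest scope to the narrowest. This is a mental model, not Claude Tag's implementation: the `Scope` class, `resolve`, and every repository, host, and credential name are hypothetical.

```python
from dataclasses import dataclass, field


@dataclass
class Scope:
    """Hypothetical model of one scope and what its bundles attach."""
    name: str
    repos: set = field(default_factory=set)
    credentials: dict = field(default_factory=dict)  # host -> credential label
    instructions: str = ""


def resolve(chain):
    """Resolve access for scopes ordered broadest to narrowest."""
    repos, credentials, instructions = set(), {}, []
    for scope in chain:
        repos |= scope.repos                   # narrower scopes only ever add
        credentials.update(scope.credentials)  # the narrower scope wins per host
        if scope.instructions:
            instructions.append(scope.instructions)  # concatenated top-down
    return {"repos": repos, "credentials": credentials,
            "instructions": instructions}


# Hypothetical scopes, hosts, and names.
slack = Scope("Slack", {"handbook"}, {"api.example.com": "org-key"}, "Be concise.")
workspace = Scope("Workspace", {"infra"})
channel = Scope("#oncall", {"runbooks"}, {"api.example.com": "oncall-key"}, "Link the runbook.")

access = resolve([slack, workspace, channel])
```

Each host keeps exactly one credential, so once the channel's key wins there is nothing left to fall back to, which matches the no-retry rule.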
3. Get live: the setup flow, screen by screen
Aside from two moments in Slack itself (installing the app and sending the connect message) and, if you connect GitHub, installing the Claude GitHub App, every setup step runs on one page: claude.ai's Organization settings › Products › Claude Tag (claude.ai/admin-settings). Your pairing is saved if you leave, but your choices on the Launch step aren't.
Step 1. Pair your Slack workspace
Pairing takes one code. It links your Claude organization to Slack, and Claude Tag joins the workspace like a new member with its own profile.
- Add the Claude app to Slack from the Slack Marketplace. A Slack workspace admin does this.
- Invite Claude and send @Claude connect: in a channel with no guests that belongs only to this workspace, run /invite @Claude (Claude posts a short welcome), then send @Claude connect as a new message with no other text. Claude Tag can decline to reply in guest channels. Claude replies with a one-time pairing code that only you can see.
- Paste the pairing code into the Paste the pairing code field on this screen; Connected to and your workspace name appear when it's accepted.
- Click Pair workspace.
Where Claude Tag can reply
Pairing covers the whole workspace: after launch, people can tag Claude Tag in any channel it has joined. It joins the public channels you select at launch, if the Launch step lists any; after that, members bring it in one channel at a time, and it joins on its own only where an admin has set an auto-join channel-name rule (section 4). To keep it to channels you choose, for a pilot for example, see "Limit Claude Tag to specific channels". How members add it, and how those joins appear in Slack's audit log, is covered in "What the Claude Slack app can access".
The console shown is an illustration of a fictional company; all names and numbers are invented.
What access pairing grants
Pairing grants Claude Tag no one's existing access. It takes nothing from:
- The Slack admin who installs the app
- The Owner who redeems the code
- Any workspace member's connected tools
It creates a new participant in Slack, tied to your Claude organization, and that participant has no access to your external systems until an Owner (or, on Enterprise, a Claude Tag admin or a channel manager) adds connections. A member's own connectors are separate: they can serve that member's own requests once the member allows it (see Connections and connectors, below).
Pairing on Enterprise Grid
On Slack Enterprise Grid, when a Slack Org Owner or Org Admin sends @Claude connect, the reply carries two codes: workspace_… pairs one workspace, and enterprise_… pairs the whole grid. One-to-one DMs work only for people whose home workspace is paired, so pair the grid if they should work for everyone. The pairing steps in the setup docs cover both codes and have the complete walkthrough.
After launch: Claude Tag's first tools
Setup doesn't ask for your other tools: you give Claude Tag access to them after launch (see "Give Claude access to your tools"). In those tools, Claude Tag works with its own account, so it acts as itself, not as you.
Connections and connectors
A connection is Claude Tag's; a connector is yours. The tools you connect on the Claude Tag admin page become connections: Claude Tag's own sign-ins, shared by the workspace or a channel, recording every action under Claude Tag's name for audit and revocation. A connector is a tool on your own claude.ai account, listed under your connectors: private to you, and used in your one-to-one direct messages with Claude Tag.
Claude Tag can also offer to use your connectors for a task you asked for in a channel or group DM, after you allow it, and never for anyone else's request. The boundary otherwise runs both ways: your connectors don't do the channel's shared work, and a channel's connections don't follow anyone into a DM.
Step 2. Connect GitHub
If your GitHub organization doesn't yet have the Claude GitHub App, this step appears, and an owner of your GitHub organization installs it here (see the setup docs).
Grant repositories after setup
The Connect GitHub step only installs the Claude GitHub App. You grant repositories afterward on the Claude Tag admin page, for all of Slack, a workspace, or a channel.
Treat grants for all of Slack or a workspace as a floor: a bundle bound to a workspace or channel adds repositories on top, and narrower scopes only ever add. The real ceiling is upstream of any bundle, in the Claude GitHub App installation's repository selection on github.com.
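The floor and the ceiling can be read as two set operations: a union of the grants, capped by the installation's repository selection. A minimal sketch follows; `reachable_repos` and the repository names are hypothetical.

```python
def reachable_repos(scope_grants, installation_selection):
    """Union the grants from every scope, then cap them at the app installation."""
    granted = set().union(*scope_grants)          # floor: narrower scopes only add
    return granted & set(installation_selection)  # ceiling: set on github.com


# Hypothetical repository names.
slack_grants = {"handbook"}
workspace_grants = {"infra"}
channel_grants = {"billing"}
installation = {"handbook", "infra", "website"}

repos = reachable_repos([slack_grants, workspace_grants, channel_grants], installation)
```

Under this model, `billing` stays out of reach even though the channel grants it, and `website` stays out of reach because no scope grants it.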
You can skip Connect GitHub during setup, then install the app and grant repositories later. See "granting repository access".
After launch: create accounts for Claude Tag's other tools
Claude Tag needs its own account in a tool before it can do the channel's shared work there. A member's own connector to that tool can still serve their requests once they allow it. The account is usually an email address Claude Tag can be invited with; some tools that do not support email accounts offer service accounts instead, which serve the same purpose.
Create the account and paste its keys
The work is four sub-steps:
- Create an email address for Claude Tag.
- Invite it to each tool the way you'd invite a new hire (scoped to only what it needs).
- Create an API key as Claude Tag in each tool.
- On the Claude Tag page, under Claude’s access, select the Claude’s connectors tab, which lists Claude Tag's connections, and add each key. A service's first key is on in every channel once you save it, so read "where a new connection applies" first.
The setup docs detail each sub-step; work one tool end to end before starting the next.
Limit what each account can reach
For the recommended account pattern per service type, and how to limit each account to only the folders, projects, or spaces Claude Tag should reach, see "creating a dedicated account per service"; the per-service connection guides have the exact credential fields and allowed-website values per tool.
Step 3. Buy usage credits
Claude Tag runs on usage credits: its channel messages and tool actions draw from your organization's usage balance.
Load the credits on this setup screen:
- Type an amount ($5 or more).
- Confirm the total. Buy now charges your saved card.
You can skip and fund later from the Usage page, but Claude Tag stays silent in channels until the balance is funded. See "Set a spend limit".
Step 4. Launch Claude Tag
If the step lists public channels, select at least one; Launch Claude Tag stays unavailable until you do. One more decision, unless you paired a whole Enterprise Grid: the Let members know they can now tag Claude toggle, which has Claude Tag DM each member to say it's available. Those messages do not count toward billing. The toggle is on by default; turn it off until your pilot channel is running well and you want wider adoption.
Then press Launch Claude Tag.
4. Access and identity
After launch, come back to the Claude Tag page (claude.ai's Organization settings › Products › Claude Tag). It's your control room:
- The enable switch for the organization
- The Who can tag Claude row, whose Edit lets you choose who may use Claude Tag
- The Direct messages row, whose Edit opens the Allow direct messages toggle
- The included-usage meter if you started on a promotion
- Below them, Claude’s access, whose Channels tab has a page for Slack and for each workspace and channel
One setting decides who may use Claude Tag
On the Claude Tag page, click Edit on the Who can tag Claude row, choose an option, and click Save. The setting decides who can use Claude Tag, and it applies to channels and direct messages alike:
- Anyone in your connected Slack workspaces (the default): anyone in the workspace can use Claude Tag in channels, whether or not they have a Claude account, and so can the other company's people in a Slack Connect channel where it answers. Someone who hasn't connected a Claude account, other than a Slack guest, can also DM Claude Tag one-to-one for a limited time on your organization's bill (section 6); after that, Claude Tag asks them to connect one, and their one-to-one DMs then run on that account (the identity model below). In a group DM they can ask without connecting one, and the per-person limits in section 6 don't apply.
- Only members of your organization on a Team plan, Only roles with Claude Tag access on Enterprise: only Slack users who have connected a Claude account in your organization can use Claude Tag. On Enterprise, their role must also grant Claude Tag access. On a Team plan, people from another company can sometimes still use it in a Slack Connect channel. To stop Claude Tag answering there, set How should Claude work in channels with guests to Restrict.
On Enterprise, every built-in role already grants the Claude Tag in Slack capability, so in an organization with no custom roles, choosing Only roles with Claude Tag access simply limits Claude Tag to your organization's members. To narrow further, create a custom role that grants or withholds the capability; see "restrict by role on Enterprise".
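For a member of your own workspace asking in an ordinary channel, the setting reduces to a short check. This sketch is an illustration only: `may_tag` and its argument values are hypothetical, and it deliberately leaves out guests, Slack Connect channels, and the limited-time DM allowance.

```python
def may_tag(setting, plan, connected_in_org, role_grants_access=True):
    """Can a workspace member tag Claude in an ordinary channel?

    Hypothetical values: setting is "anyone" or "restricted",
    plan is "team" or "enterprise". Guests and Slack Connect are not modeled.
    """
    if setting == "anyone":
        return True  # no Claude account needed
    if not connected_in_org:
        return False  # the restricted option needs an account in your organization
    if plan == "enterprise":
        # Built-in roles grant the capability; a custom role can withhold it.
        return role_grants_access
    return True


# An Enterprise member whose custom role withholds the capability.
allowed = may_tag("restricted", "enterprise", connected_in_org=True,
                  role_grants_access=False)
```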
The Slack page's Advanced tab, under Access, has a Who can tag Claude row too, and its Edit takes you to the setting on the Claude Tag page. If your organization sits under a parent enterprise organization, that Access group also offers Restrict to your verified domains. Each connected workspace has a Disconnect under Connected workspaces on the Slack page's General tab. Disconnecting starts deleting that workspace's Claude Tag data right away (your access bundles stay), so read "disconnect a workspace" before you use it. See "restricting who can use Claude Tag".
Three settings that are easy to mix up
| # | Setting | What it controls | Where you set it |
|---|---|---|---|
| 1 | Who can invoke it | Which people can address Claude Tag at all | The Who can tag Claude row on the Claude Tag page (above) |
| 2 | Where it answers | Which channels and workspaces respond | Each scope's enable switch (Enable Claude Tag in Slack on the Slack page, Enable Claude Tag in this workspace, or Enable Claude Tag in this channel); its Claude Tag version under Advanced: New or Inherit (use the parent scope's value); a scope still on Legacy, the earlier per-user Claude in Slack, answers in channels only with a retirement notice (see below); in channels with guests or Slack Connect channels, also How should Claude work in channels with guests (Guests and Slack Connect, below) |
| 3 | What it can touch | Credentials and repositories | Access bundles bound to scopes, the only one of the three that controls credentials |
Scope switches and Inherit
Turning a scope's switch off stops Claude Tag there; a workspace or channel with its own On setting stays on even when the scope above it is off. On the Enterprise plan, launching setup for a single workspace turns that workspace's own switch on.
To make a scope follow the one above it again, set its Claude Tag version under Advanced back to Inherit while its switch is on, or use the Use inherited setting link under its switch (an "Inherited: On" or "Inherited: Off" byline there shows what the scope above passes down until you set the switch yourself).
On the Team plan you usually see a single Enable Claude Tag in Slack switch on the Slack page (Enable Claude Tag on Default Slack on the earlier admin page) and no per-scope switches (see the exceptions in the docs); it turns Claude Tag on or off in the channels of every connected workspace at once.
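Where per-scope switches exist, they resolve differently from access: the nearest explicit setting wins, while the organization-wide switch from section 1 overrides everything when it is off. A minimal sketch, with a hypothetical `is_on` helper and `None` standing for "inherit":

```python
def is_on(org_enabled, slack, workspace=None, channel=None):
    """Resolve the enable switch. True/False is explicit; None inherits."""
    if not org_enabled:
        return False  # the organization-wide switch turns everything off
    for setting in (channel, workspace):  # narrowest scope first
        if setting is not None:
            return setting
    return slack  # the Slack page's switch sets the default


# A channel with its own On setting stays on when its workspace is off.
pilot_on = is_on(org_enabled=True, slack=False, workspace=False, channel=True)
```

This is why turning a workspace off is not enough to silence it everywhere: check for channels beneath it that carry their own On setting.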
Guests and Slack Connect
Claude Tag is off in any channel that includes a Slack guest unless the scope's How should Claude work in channels with guests is set to Channel only or Full access. Under Channel only and Full access alike, guests can read what Claude Tag posts there. Under Channel only, treat the channel's own instructions, and those in any bundle attached directly to it, as visible to them; under Full access, treat everything the scope inherits as visible too.
The same setting decides whether Claude Tag answers in Slack Connect channels, the ones your workspace shares with another company, so a scope you've opened to guests also answers in its Slack Connect channels. Under Restrict, the default, it stays silent there. Under Channel only or Full access, it answers, but with limited access either way: no memory, skills, repositories, or workspace search, and nothing inherited from the workspace or the organization except a bundle attached specifically for Slack Connect channels.
Where it answers, treat the channel's instructions and everything Claude Tag can use there as available to the other company: their people can read its replies and, unless you're on an Enterprise plan and have set Who can tag Claude to Only roles with Claude Tag access, ask it for help with its connectors there. Before you turn it on in a Slack Connect channel, or share a channel where it's already on, check the bundles listed on the channel's page and remove the channel from any bundle you don't want used there. For exactly what it can use there, which bundles apply, and when it still won't answer, see "Slack Connect channels".
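One setting covers two kinds of channel, so it can help to see the outcomes side by side. This sketch is a simplification: `guest_outcome` and its result labels are hypothetical.

```python
def guest_outcome(setting, has_guest, slack_connect):
    """Summarize how Claude Tag behaves; the result labels are hypothetical."""
    if not (has_guest or slack_connect):
        return "normal"  # the setting doesn't come into play
    if setting == "Restrict":
        return "silent"
    if slack_connect:
        # Same limits under Channel only and Full access.
        return "slack-connect-limited"
    if setting == "Channel only":
        return "channel-settings-only"  # nothing inherited from above
    return "inherited-access"  # Full access in a channel with a guest


outcomes = {
    setting: (guest_outcome(setting, True, False), guest_outcome(setting, False, True))
    for setting in ("Restrict", "Channel only", "Full access")
}
```

Reading `outcomes` shows the side effect to watch for: any value other than Restrict that you pick for guests also opens the scope's Slack Connect channels.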
Grid-shared channels
Claude Tag answers in a channel shared across Enterprise Grid workspaces that are all paired to your Claude organization, and doesn't answer when they're paired to different ones. If one of the workspaces isn't paired to any Claude organization, it can answer when the app is installed for the entire Slack organization. Where it answers, it uses just the Slack page's settings (workspace and channel bundles, instructions, and memory don't reach it). See "grid-shared channels" for the guest check, the refusal cases, and why there is no per-channel override.
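The pairing part of that rule can be sketched as follows. The function and organization names are hypothetical, the guest check and other refusal cases are left out, and the sketch covers channels where at least one workspace is paired to your organization.

```python
def pairing_allows_answer(pairings, my_org, installed_org_wide):
    """pairings holds each sharing workspace's Claude organization, or None if unpaired."""
    paired = {org for org in pairings if org is not None}
    if paired - {my_org}:
        # Paired to different organizations.
        return False
    if None in pairings:
        # An unpaired workspace needs the app installed for the whole Slack organization.
        return installed_org_wide
    return True


# Hypothetical organizations: one workspace paired to "acme", one unpaired.
answers = pairing_allows_answer(["acme", None], "acme", installed_org_wide=True)
```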
The Legacy version
Legacy is the earlier Claude in Slack; skip this if your organization never used it. Legacy no longer answers in the channels of a paired workspace, and you can't switch a scope to it. One-to-one direct messages aren't affected, but Claude Tag doesn't answer group DMs in a workspace still set to Legacy.
A channel still set to Legacy, directly or by inheriting it, answers a mention only with a notice that the legacy bot is retired. To bring Claude Tag back there, set Claude Tag version to New on the channel, or on the scope it inherits from: its workspace, or the Slack page (Default Slack access on the earlier admin page). See "migrating from the earlier Claude in Slack".
Claude's access: pick a scope, read its access
Under Claude’s access, the Channels tab lists your scopes, and each scope has a page of its own.
The Channels tab: your scopes
- The Slack page: at the top is Slack, the organization-wide root. Each paired workspace sits under it with its channels underneath.
- Channels appear automatically: whenever Claude Tag is added to a channel in Slack, that channel shows up here as a scope under its workspace, with nothing to create on this page. The search field finds one by channel name or ID.
- Add the rest yourself: a public channel Claude Tag isn't in yet can get its page early, from Channels Claude isn’t in, in the search results; "attach to a channel" covers the private-channel caveat.
A scope's page
Each scope's page has a General tab, with the enable switch and the instructions, and an Advanced tab (below). A workspace's or channel's General tab also holds Model, and a channel's holds How Claude participates too:
- Model: the model new sessions start on, drawn from the models your organization allows for Claude Code. A scope without its own setting inherits its parent's. For the whole organization, the setting is the Model row on the main Claude Tag page.
- How Claude participates (a per-channel setting; workspaces and the organization have no such choice): Respond automatically by default; pick Only when @-mentioned and Claude Tag replies in that channel only when mentioned. Channel members can also change this by asking Claude Tag in Slack, unless Channel member edits is set to Block.
Each page's Claude’s access table lists every connection (shown as a connector), plugin, skill, repository, and bundle that reaches the scope, with an Inheritance column saying where each comes from. These are Claude Tag's own connections, not anyone's personal connectors (section 3's boundary). Add gives the scope a single item without a bundle, and "check or remove what a place has" covers removing each item.
Reading a scope's access
A channel's Claude’s access table is the resolved answer: every connection and repository this channel ends up with after the channel's bundles, the workspace's, and the root's are unioned together, each labeled with where it came from. When someone asks "Can Claude reach Datadog from this channel?", open the channel's page and read its table instead of reasoning about inheritance. It covers the channel's shared work; a member's own connectors aren't listed there.
Which credential acts on a host is rule-governed: Claude Tag uses the narrowest scope's credential, with no fallback to a broader one. Keep the map just as legible within a scope by binding one credential per host per scope; then the table reads one-to-one, for you and for any security review.
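If you keep your own inventory of bindings for a security review, the one-credential-per-host-per-scope habit is easy to check. A minimal sketch, assuming a hand-maintained list of (scope, host, credential) rows; the helper and all names are hypothetical, and nothing here reads from Claude Tag.

```python
from collections import defaultdict


def ambiguous_bindings(rows):
    """Return each (scope, host) pair bound to more than one credential."""
    seen = defaultdict(set)
    for scope, host, credential in rows:
        seen[(scope, host)].add(credential)
    return {key: sorted(creds) for key, creds in seen.items() if len(creds) > 1}


# Hypothetical inventory rows.
inventory = [
    ("Slack", "api.example.com", "org-read"),
    ("#oncall", "api.example.com", "oncall-read"),
    ("#oncall", "api.example.com", "oncall-write"),
]

conflicts = ambiguous_bindings(inventory)
```

The same host at two different scopes isn't flagged, because the narrowest-scope rule already settles that case; only two credentials inside one scope are.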
The rest of a scope's settings live under Advanced
A scope's Advanced tab holds Claude Tag version: New, plus Inherit on workspaces and channels (a scope can no longer be switched to Legacy; see The Legacy version, above). Team organizations with a single switch on the Slack page (see Scope switches and Inherit, above) don't have this setting. Other Advanced settings include:
- Auto mode allow rules: plain-sentence rules that pre-approve actions Claude Tag's permission checker would otherwise flag or stop. Rules inherit downward, so keep each one narrow ("auto mode allow rules" in the docs has the form and an example).
- Environment: the cloud environment the scope's sessions run in, which sets their network access level (see Credentials never reach the sandbox, below).
- Channel name rules: two pattern lists on the Slack page and each workspace's page: blocked channel patterns keep Claude Tag out of channels whose names match, and auto-join channel patterns add it to new public ones.
- How should Claude work in channels with guests: three values. Restrict, the default, means Claude Tag doesn't reply wherever a guest is present. Channel only lets it answer with only what's set directly on the channel (its own instructions and connections, plus any bundle attached directly to it; treat those as in use while guests are present, and check the channel's bundles before you open it to guests), with nothing inherited from the workspace or the organization, no memory or skills, and the standard environment in place of the scope's own ("how Channel only works" has the full exclusion list). Full access lets Claude Tag use everything the scope gives it. Even on Full access, workspace search is unavailable while a guest is present, and Channel only takes effect only on scopes set to New. This setting also decides whether Claude Tag answers in Slack Connect channels, with limited access (see Guests and Slack Connect, above).
- Channel member edits: whether channel members can edit this channel's settings from the Configure link in Slack. Block on a workspace's page or the Slack page makes the whole Configure page read-only for members across every channel beneath it, and Claude Tag declines to change How Claude participates when anyone asks in Slack (section 5 has the details). A channel manager (on Enterprise, someone an Owner or a Claude Tag admin has delegated that channel's setup to) can still edit the instructions and the default model, and change How Claude participates, regardless of this setting.
Several of these offer Inherit, which follows the scope above. A scope with no Environment of its own can still run sessions on an environment set on the workspace or the Slack page (see "which environment a channel's sessions use"), so check those too when one channel behaves differently from its siblings. See "which settings admins control".
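Channel name rules are worth dry-running against your naming scheme before you save them. This sketch rests on two rules from the docs: patterns are lowercase, with `*` matching any run of characters and `?` matching exactly one, and a blocked pattern takes priority when a name matches both lists. The helper and patterns are hypothetical.

```python
from fnmatch import fnmatchcase


def name_rule(channel, blocked, auto_join, public_created_or_renamed):
    """Classify a channel name against the two pattern lists."""
    # Patterns use * and ?, and blocked takes precedence.
    if any(fnmatchcase(channel, pattern) for pattern in blocked):
        return "blocked"
    # Auto-join applies when a public channel is created or renamed.
    if public_created_or_renamed and any(fnmatchcase(channel, pattern) for pattern in auto_join):
        return "auto-join"
    return "no rule"


# Hypothetical patterns.
blocked = ["hr-*", "*-legal"]
auto_join = ["eng-*"]

results = {name: name_rule(name, blocked, auto_join, public_created_or_renamed=True)
           for name in ("eng-oncall", "eng-legal", "random")}
```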
Inside a bundle, and who can edit what
Click a bundle to open it. Its page has:
- What's in it: the connections (listed as connectors), repositories, domains, and plugins the bundle carries, each added with
Add; pick a service, or useCustom connectorfor anything with an API. A connection'sEditcan narrow what it may do by HTTP method and path (add a connection(opens in new tab)). A domain lets a host through with no credential attached. A domain entry takes the host, plus a port when the service isn't on 443, and allows only read requests until you change its methods(opens in new tab). - Where it applies: every place the bundle reaches.
- Instructions: text that rides along wherever the bundle applies.
Check Where it applies before you edit a shared bundle.
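A domain entry's defaults (port 443, read requests only) can be sketched as a small matcher. `DomainEntry` and the hosts are hypothetical.

```python
from dataclasses import dataclass
from urllib.parse import urlsplit


@dataclass(frozen=True)
class DomainEntry:
    """Hypothetical model of a domain entry; it carries no credential."""
    host: str
    port: int = 443
    read_only: bool = True  # read requests only until you change its methods

    def allows(self, is_read, url):
        parts = urlsplit(url)
        # Use the scheme's default port when the URL names none.
        port = parts.port or (443 if parts.scheme == "https" else 80)
        return (parts.hostname == self.host and port == self.port
                and (is_read or not self.read_only))


# Hypothetical hosts: one on the default port, one on 8443.
docs = DomainEntry("docs.example.com")
status = DomainEntry("status.example.com", port=8443)
```

Under this model, a request to `docs.example.com` that isn't a read is refused until its methods change, and `status.example.com` matches only when the request uses port 8443.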
Who can do what
The built-in Admin role in your Claude organization can't do any of these:
- Pair a workspace
- Manage access bundles
- Open the Activity page or memory files
Those need an Owner (on Enterprise, a Claude Tag admin can also manage access bundles; see below). The built-in Admin role can't set spend limits either. An Owner sets those on the Usage page. On Enterprise, an Owner can delegate in two ways: a Claude Tag admin can administer most of Claude Tag, and a channel manager takes on the setup of the channels assigned to them (both below). "Delegate Claude Tag administration" has the steps for giving a member the Claude Tag Admin permission, including the permissions to add for someone who is an Admin today, because changing their role to Custom takes them off the built-in Admin role.
| Who | What they can do |
|---|---|
| A Claude Tag admin (Enterprise) | Most of the Claude Tag admin page: access bundles (create, edit, and attach to the organization, a workspace, or a channel); workspace and channel settings, such as instructions and the default model; the switches that turn Claude Tag on or off for every channel, a workspace, or a channel; channel managers, if the admin's role also sets Identity & Access to Can manage; and a scope's guest setting, to Restrict or Channel only |
| A channel manager (Enterprise) | Create a bundle for an assigned channel and edit that bundle's connections and plugins (not its repositories, domains, or instructions), plus the channel's own instructions and default model, and, from the channel's Configure page, repositories their own GitHub account is an admin of; organization and workspace settings are read-only for them, and they can't pair a workspace |
| Channel members | Work from inside the channel: memory, routines, the Configure page |
Even on Enterprise, these stay Owner-only: the switch at the top of the Claude Tag page that turns Claude Tag on or off for the whole organization, Allow direct messages, Who can tag Claude, pairing or disconnecting workspaces, channel name rules and the bundles on them, Channels Claude can search, and Full access or Inherit for guests.
The full table is in the docs; see "permissions by role".
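When you plan delegation on Enterprise, a handful of these rules can be written as a lookup that answers "who do I need for this?". It is a partial sketch covering only the actions shown; the role and action keys are hypothetical labels, not product identifiers.

```python
# Hypothetical keys; a partial view of the Enterprise rules.
ALLOWED = {
    "pair_workspace": {"owner"},
    "set_spend_limits": {"owner"},
    "set_who_can_tag": {"owner"},
    "guests_full_access": {"owner"},
    "guests_restrict_or_channel_only": {"owner", "tag_admin"},
    "attach_bundle_to_workspace": {"owner", "tag_admin"},
    "create_bundle_for_assigned_channel": {"owner", "tag_admin", "channel_manager"},
}


def can(role, action):
    """True if the role is listed for the action; unlisted actions raise KeyError."""
    return role in ALLOWED[action]


# Actions in this sketch that can't be delegated away from an Owner.
owner_only = sorted(action for action, roles in ALLOWED.items() if roles == {"owner"})
```

The built-in Admin role appears in none of these sets, so it needs the Claude Tag Admin permission (through a custom role) before it can manage bundles.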
The identity model: Claude Tag acts as itself by default
In a channel, Claude Tag acts with its own service accounts:
| Where | Claude Tag's account |
|---|---|
| In Slack | The Claude app |
| On code | The Claude GitHub App |
| In every other tool | The service account you provisioned |
Claude Tag doesn't use the requester's own access for a channel's shared work. Two things follow: every action taken through the channel's connections is attributable to Claude Tag, which makes audit clean; and least privilege becomes a decision you make when you connect each tool. Three points to carry into that decision:
- Its own accounts: the channel's own connections give everyone in it the same capability, so the shared work doesn't change based on who asked. (A member's own connectors can additionally serve that member's own task, with their approval.)
- Grant read broadly, write narrowly: read-only connections across the tools your teams work in are a sound day-one default. Add write access per team's bundle, only where you want Claude Tag changing things, and revisit as it earns trust.
- Keep a human as the approver: pull requests Claude Tag opens are authored by the Claude GitHub App, so required-review branch protection still demands a human approval. But it no longer keeps the asker from approving their own request, because GitHub blocks only the PR's author (under Legacy, the asker was the author). To make sure a second person reviews Claude Tag's work, require two approving reviews in the branch protection rule, and dismiss stale approvals on new commits.
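Both review settings can also be applied through GitHub's REST API. A minimal sketch, assuming the branch already has a classic branch protection rule (not a ruleset) and that your token can administer the repository; the owner, repository, branch, and token are placeholders. It builds the request without sending it.

```python
import json
from urllib.request import Request


def two_reviewer_request(owner, repo, branch, token):
    """Build a request that updates a branch's pull request review protection."""
    url = (f"https://api.github.com/repos/{owner}/{repo}"
           f"/branches/{branch}/protection/required_pull_request_reviews")
    body = {
        "required_approving_review_count": 2,  # the asker alone can't satisfy this
        "dismiss_stale_reviews": True,         # new commits clear earlier approvals
    }
    return Request(
        url,
        data=json.dumps(body).encode("utf-8"),
        method="PATCH",
        headers={
            "Accept": "application/vnd.github+json",
            "Authorization": f"Bearer {token}",
            "Content-Type": "application/json",
        },
    )


# Placeholder values; pass the result to urllib.request.urlopen to send it.
request = two_reviewer_request("example-org", "example-repo", "main", "YOUR_TOKEN")
```

With two approvals required, the asker can still give one, but merging then needs someone else's as well.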
Direct messages are the exception. A one-to-one DM has no channel to scope it to, so for someone who has connected a Claude account it runs on that account, with their personal connectors, billed to their seat, and attributed to them. Pull requests are the one carve-out: the Claude GitHub App authors those from DMs too, though it can only reach repositories connected on that user's own account.
Someone who hasn't connected a Claude account, other than a Slack guest, can also DM Claude Tag one-to-one for a limited time, on your organization's bill (section 6). That DM runs as Claude Tag itself, with the access bundles a channel they created in that workspace would get and no personal connectors.
A group DM, a Slack conversation among several people that includes Claude, works like a channel instead: Claude Tag uses its own service accounts with the workspace's and the organization's access (not any one channel's), and the work bills to your organization.
Channels and group DMs are the shared, service-identity surface and one-to-one DMs are personal, with two exceptions. When a member's own connectors serve their request in a channel or group DM, that work runs with their permissions and under their name. And a one-to-one DM from someone who hasn't connected a Claude account runs as Claude Tag. See how agent identity works.
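The identity rules are easier to check as a decision table. This is a sketch of the rules above, not Claude Tag's code; every name in it is hypothetical, and it leaves out pull request authorship.

```python
from dataclasses import dataclass
from typing import Optional


@dataclass(frozen=True)
class Identity:  # hypothetical model, for illustration only
    acts_as: str    # "claude_tag" or "member"
    billed_to: str  # "organization" or "seat"


def resolve_identity(
    surface: str,
    connected: bool = False,
    guest: bool = False,
    within_window: bool = False,
    own_connector: bool = False,
) -> Optional[Identity]:
    """Return who acts and who pays, or None if the DM isn't served."""
    if surface in ("channel", "group_dm"):
        # Exception 1: the member's own connector serves their own request.
        return Identity("member" if own_connector else "claude_tag", "organization")
    if surface != "dm":
        raise ValueError(f"unknown surface: {surface}")
    if connected:
        return Identity("member", "seat")
    if not guest and within_window:
        # Exception 2: no Claude account yet, still inside the limited time.
        return Identity("claude_tag", "organization")
    return None


print(resolve_identity("channel"))
print(resolve_identity("dm", connected=True))
```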
Credentials never reach the sandbox
Each channel task runs in an isolated sandbox, one per thread, and that sandbox holds no keys. In an Anthropic-hosted environment, when the work needs an outside system the request crosses Agent Proxy, the network boundary, which checks it against your rules and attaches the matching credential there. The model and the sandbox are not handed the key.
A request that matches no connection rule, no domain entry, and no environment setting is blocked, and only HTTP and HTTPS cross at all. See security and data handling.
What Claude Tag can reach: the environment layer starts at the Trusted access network level, a documented set of package registries and developer hosts. For broader access, create an organization-shared environment from the Cloud environments page in Organization settings with a more permissive level (Full access allows any domain) and pin it on the scope. Do not create it at claude.ai/code, where environments belong to your individual account and never appear in the picker.
Allow-all egress, a * domain entry with its ports listed, lets any host through on those ports with no credential, for the methods the entry allows; see allowing all hosts.
Web search runs on Anthropic's servers, outside all these layers; web search vs. network requests explains why Claude Tag can quote a page it can't open.
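To see how the three layers combine into default-deny, here is a minimal sketch of the decision. It is not Agent Proxy's implementation: it leaves out a connection's method and path limits, and all names and hosts are hypothetical.

```python
from dataclasses import dataclass
from typing import Optional
from urllib.parse import urlsplit

DEFAULT_PORTS = {"http": 80, "https": 443}


@dataclass
class DomainEntry:  # hypothetical shape
    host: str  # the host, or "*" for allow-all egress
    ports: set[int]
    methods: set[str]


@dataclass
class EgressRules:  # hypothetical shape
    connections: dict[str, str]  # host -> name of the credential to attach
    domains: list[DomainEntry]
    environment_hosts: set[str]  # hosts the network level allows
    full_access: bool = False


def decide(method: str, url: str, rules: EgressRules) -> tuple[bool, Optional[str]]:
    """Return (allowed, credential attached at the boundary)."""
    parts = urlsplit(url)
    if parts.scheme not in DEFAULT_PORTS:
        return False, None  # only HTTP and HTTPS cross
    host = parts.hostname
    port = parts.port or DEFAULT_PORTS[parts.scheme]
    connection_match = host in rules.connections
    domain_match = any(
        entry.host in ("*", host) and port in entry.ports and method in entry.methods
        for entry in rules.domains
    )
    environment_match = rules.full_access or host in rules.environment_hosts
    if not (connection_match or domain_match or environment_match):
        return False, None  # matched nothing: blocked
    return True, rules.connections.get(host)  # the matching credential, if any


rules = EgressRules(
    connections={"tickets.example.com": "ticketing-service-account"},
    domains=[DomainEntry("*", {443}, {"GET"})],
    environment_hosts={"registry.example.org"},
)
print(decide("POST", "https://tickets.example.com/issues", rules))
print(decide("POST", "https://other.example.net/", rules))
```

In this example the * entry opens GET on port 443 to any host, but a POST to an unlisted host still matches nothing and is blocked.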
For companies that handle PHI
If anyone in your Slack workspace handles protected health information (PHI), configure Claude Tag so that it cannot read, search, or connect to places that might include PHI. Claude Tag is not a HIPAA-eligible service under Anthropic's Business Associate Agreement (BAA). Do not submit PHI to Claude Tag.
If your Claude organization has Anthropic's HIPAA configuration applied to Claude Code and Cowork in local mode, Claude Tag isn't available in that organization; ask your account team about a separate Claude organization, without that configuration, to hold the Slack pairing (section 1). The Claude Tag documentation carries the fuller procedures: see Use Claude Tag at a healthcare organization.
Retention and deletion
Claude Tag retains channel memory and session transcripts (the Zero Data Retention item in section 1), so treat "what Claude can reach" as the boundary to design. Deleting a memory file doesn't delete transcripts, and there is no control that deletes a single thread's transcript.
The deletion controls run from largest to smallest:
- Disconnecting a workspace deletes the workspace's Claude Tag data: sessions and transcripts, memory, channel routines, published artifacts, scopes, and members' account links. The Disconnect control is under Connected workspaces on the Slack page's General tab, above.
- Removing a channel's scope deletes that channel's transcripts, memory, routines, and published artifacts. The control is Remove this scope in the ⋯ menu on the channel's page, if the menu lists it.
Removing a channel's scope doesn't reach what the channel's sessions left elsewhere: notes saved to shared workspace memory or transcripts in other channels (disconnecting the workspace does delete those). And neither control reaches the pages, tickets, and pull requests Claude Tag created in your connected tools; those live in those tools and are yours to clean up.
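Before you delete anything, it helps to list what each control leaves behind. A small sketch of that reach, assuming a single workspace; the record shape and names are hypothetical.

```python
from dataclasses import dataclass
from typing import Optional


@dataclass(frozen=True)
class Record:  # hypothetical inventory entry
    kind: str
    store: str  # "channel:<name>", "workspace", or "external"


def survivors(records: list[Record], control: str, channel: Optional[str] = None) -> list[Record]:
    """Return the records a deletion control does not reach."""
    if control == "disconnect_workspace":
        # What lives in connected tools remains; access bundles, not modeled here, also stay.
        return [r for r in records if r.store == "external"]
    if control == "remove_scope":
        # Only the named channel's own store is deleted.
        return [r for r in records if r.store != f"channel:{channel}"]
    raise ValueError(f"unknown control: {control}")


inventory = [
    Record("transcript", "channel:ops"),
    Record("transcript", "channel:sales"),
    Record("shared note", "workspace"),
    Record("ticket", "external"),
]
print(survivors(inventory, "remove_scope", "ops"))
```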
What to do if PHI reaches a channel
If PHI does reach a channel, follow Anthropic's steps for PHI posted where Claude can read it, alongside your own incident-response, HIPAA, retention and legal-hold obligations. When you email Anthropic as part of those steps, leave the PHI itself out.
The recommended configuration
- Run Claude Tag as an allowlist: turn off Enable Claude Tag in Slack at the top of the Slack page's General tab (Claude's access › Channels › Slack). Set any workspace or channel that has its own On setting back to Inherit (the Use inherited setting link under its enable switch, or Claude Tag version under Advanced; on the Enterprise plan, launching setup for a single workspace turns that workspace's switch on). Then turn on Enable Claude Tag in this channel for only the channels you approve. A mention anywhere else gets a disabled notice instead of a reply.
  Per-scope switches are an Enterprise-plan capability. A Claude Tag admin can change them and Enable Claude Tag in Slack too, so give the Claude Tag Admin permission only to people you trust to approve a channel as PHI-free. A Team plan has name-based blocked channel patterns, and Team plans can't enable HIPAA. If PHI may be present in your workspace and you're on a Team plan, don't deploy Claude Tag in that workspace.
  Whichever plan you're on, turn off Allow direct messages so every interaction happens in channels, where the controls and deletion ladder above apply; the toggle covers group DMs too, and a one-to-one DM from a member who has connected a Claude account runs on that account, with their personal connectors. Turning DMs off doesn't keep members' own connectors out of channels (see "Never connect PHI-bearing systems," below). See allowing or disabling direct messages.
- Keep Claude Tag out of PHI's path entirely: with its own Slack access, Claude Tag can read a channel's full history only where it has been added (a member's own Slack connector is covered in the next bullet), so never invite it to a PHI-bearing channel. It can, however, keyword-search public channels across the workspace from the channels it works in that have no guests and aren't Slack Connect channels. That is the same keyword search any workspace member has, so the allowlist only keeps PHI out of Claude Tag's reach if your workspace policy already keeps PHI out of public channels. If you can't rely on that policy, pair Claude Tag with a separate Slack workspace that has no PHI rather than one in which PHI may appear. Approve PHI-free channels only.
  In a Slack Connect channel, one your workspace shares with another company, Claude Tag replies only where the channel's How should Claude work in channels with guests value, on the channel or inherited, is Channel only (which an Owner or a Claude Tag admin of your Claude organization can choose) or Full access (which only an Owner can choose), and then with limited access (see "Guests and Slack Connect," above). And Claude Tag is off by default wherever a Slack guest is present; see restricting guest channels.
- Never connect PHI-bearing systems: Claude Tag holds no credential of its own for an external system until an Owner (or, on Enterprise, a Claude Tag admin or a channel manager) adds a connection, so leave the EHR and clinical tools unconnected. Read each approved channel's Claude’s access table to confirm the resolved set.
  Members' own claude.ai connectors are a separate path: once a member allows it, their connectors can serve their own requests in a channel, and each one, Slack included, reaches whatever that member's own account can. No organization setting turns personal connectors in channels off entirely, but a connector you block for your organization under Organization settings › Connectors stays blocked in channels too; count every connector you haven't blocked among the tools that must stay PHI-free. On an Enterprise plan, an Owner can require the requester to review every result before it posts (Require human review of every message, in the Personal connectors settings on the Claude Tag admin page); that limits what reaches the channel, not what Claude Tag reads. See per-channel access and personal connectors in channels.
- Review what accumulates: an Owner can open, edit, or delete each workspace's and channel's memory files. The Activity page lists scheduled work, and actions in connected tools land in those tools' own logs under Claude Tag's service accounts (work done with a member's personal connectors is recorded under that member's name instead; section 7). Published artifacts are pages hosted on claude.ai, so anything that reaches one is held by Anthropic until the channel's scope is removed or your organization's retention rules for shared artifacts delete it. See audit and review.
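The switch and connection settings above can be turned into a repeatable check. A minimal sketch, assuming you copy the current values from the admin pages by hand; the data shape and names are hypothetical, and a clean result says nothing about PHI in public channels, which only your workspace policy covers.

```python
from dataclasses import dataclass


@dataclass
class SlackConfig:  # hypothetical snapshot, filled in by hand
    plan: str
    slack_switch_on: bool
    allow_direct_messages: bool
    workspace_settings: dict[str, str]  # name -> "on", "off", or "inherit"
    channel_settings: dict[str, str]
    reachable_tools: set[str]  # connections plus every unblocked connector


def audit(cfg: SlackConfig, approved: set[str], phi_free_tools: set[str]) -> list[str]:
    """List departures from the recommended allowlist configuration."""
    findings = []
    if cfg.plan != "enterprise":
        findings.append("no per-scope switches on this plan")
    if cfg.slack_switch_on:
        findings.append("Enable Claude Tag in Slack is on")
    if cfg.allow_direct_messages:
        findings.append("Allow direct messages is on")
    for name, setting in sorted(cfg.workspace_settings.items()):
        if setting == "on":
            findings.append(f"workspace {name} has its own On setting")
    for name, setting in sorted(cfg.channel_settings.items()):
        if setting == "on" and name not in approved:
            findings.append(f"channel {name} is on but not approved")
    for tool in sorted(cfg.reachable_tools - phi_free_tools):
        findings.append(f"tool {tool} is not confirmed PHI-free")
    return findings


snapshot = SlackConfig(
    plan="enterprise",
    slack_switch_on=False,
    allow_direct_messages=False,
    workspace_settings={"main": "on"},
    channel_settings={"ops": "on", "triage": "on"},
    reachable_tools={"github", "ehr"},
)
for finding in audit(snapshot, approved={"ops"}, phi_free_tools={"github"}):
    print(finding)
```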
5. What your members will do, and what you control
Claude Tag is an ambient, multiplayer presence: one Claude per channel, shared by everyone in it. Wherever Claude Tag is on, a mention guarantees a reply, but Claude Tag can also reply without one.
What it can see follows the same shape: it reads the channels it has been added to, it can keyword-search public channels across the workspace (the same search any member has, though it can't search from a channel with guests or from a Slack Connect channel; section 4), and it can't read private channels it isn't in. The exception is a member's own request: once they allow it, their own connectors, Slack included, reach whatever their account can (section 4).
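With its own Slack access, what Claude Tag can see comes down to three outcomes. A sketch of those rules with hypothetical names; it ignores personal connectors and the Channels Claude can search setting, and it assumes membership alone grants reading.

```python
def own_access(
    *,
    added_to_target: bool,
    target_private: bool,
    origin_has_guests: bool = False,
    origin_is_slack_connect: bool = False,
) -> str:
    """What Claude Tag can see of a target channel, asked from an origin channel."""
    if added_to_target:
        return "read"  # assumption: membership alone grants reading
    if target_private:
        return "none"
    if origin_has_guests or origin_is_slack_connect:
        return "none"  # no workspace search from these channels
    return "keyword search"


print(own_access(added_to_target=False, target_private=False))  # keyword search
```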
When it replies on its own
| Where the message is | Does Claude Tag reply without a mention? |
|---|---|
| A one-to-one direct message | Yes, where DMs are enabled. |
| A thread it's already in | Yes, until someone quiets the thread. |
| A channel, top-level | Sometimes, when it judges it can answer the question or pick up the task. |
| A group DM that includes Claude, top-level | Sometimes, as in a channel. |
With Claude Tag enabled for your organization (section 4), four conditions decide whether one-to-one DMs work, and all four must hold:
| One-to-one DMs work only if | Where that lives |
|---|---|
| Allow direct messages is on | The Claude Tag page (section 4) |
| The person has connected a Claude account, or, in a workspace where Claude Tag is on, is a full workspace member (not a Slack guest) still within the limited time your organization pays for | The identity model (section 4); the limited time is in section 6 |
| Who can tag Claude includes them | The Claude Tag page (section 4); the setting applies to DMs too |
| Their home workspace is paired (Enterprise Grid only) | Pairing, step 1 (section 3) |
Group DMs follow the same Allow direct messages toggle and Who can tag Claude setting, and they stop wherever Claude Tag is switched off for the workspace; no setting covers group DMs alone. Claude Tag doesn't answer a group DM that includes someone from another company through Slack Connect, one in a workspace still set to Legacy, or, on Enterprise Grid, one whose members share no workspace. Outside Enterprise Grid, a group DM with a Slack guest in it follows the guest setting, so under the default, Restrict, Claude Tag posts its guest notice instead. See group DMs.
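When someone reports that a DM went unanswered, walk the conditions in turn. A troubleshooting sketch of both DM types, assuming Claude Tag is enabled for the organization; the function and parameter names are hypothetical, and a guest in a group DM on Enterprise Grid is left unmodeled because the rules above don't cover it.

```python
def one_to_one_blockers(
    *, allow_dms, can_tag, connected=False, workspace_on=True,
    guest=False, within_window=False, on_grid=False, home_paired=True,
):
    """List the conditions that stop a one-to-one DM (empty list: it works)."""
    blockers = []
    if not allow_dms:
        blockers.append("Allow direct messages is off")
    if not (connected or (workspace_on and not guest and within_window)):
        blockers.append("no connected account and no limited-time access")
    if not can_tag:
        blockers.append("excluded by Who can tag Claude")
    if on_grid and not home_paired:
        blockers.append("home workspace isn't paired")
    return blockers


def group_dm_outcome(
    *, allow_dms, can_tag, workspace_on=True, external_member=False, legacy=False,
    on_grid=False, share_workspace=True, has_guest=False, guest_setting="Restrict",
):
    """Summarize how a group DM is handled."""
    if not (allow_dms and can_tag and workspace_on):
        return "no answer"
    if external_member or legacy or (on_grid and not share_workspace):
        return "no answer"
    if has_guest and on_grid:
        return "not modeled"  # this case isn't described in the guide
    if has_guest and guest_setting == "Restrict":
        return "guest notice"
    return "can answer"


print(one_to_one_blockers(allow_dms=True, can_tag=True, guest=True, within_window=True))
print(group_dm_outcome(allow_dms=True, can_tag=True, has_guest=True))  # guest notice
```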
Quieting a channel
The volume knob lives where the noise is heard. Anyone in the channel can turn it by telling Claude Tag there; a channel member in your Claude organization can also change How Claude participates on the channel's Configure page, and an Owner or a Claude Tag admin can change it on the channel's page in Organization settings. Either way it applies to everyone's threads there. With Channel member edits set to Block, Claude Tag declines to change it when anyone asks in Slack, and channel members can't change it on the Configure page; a channel manager you've assigned can still change it there.
Quiet one noisy thread by saying so in that thread, and remove Claude Tag entirely with /remove @Claude. The exact prompts to paste are in Control when Claude Tag responds.
Claude Tag also understands a short list of commands, sent as @Claude followed by the exact command word: !mute and !unmute quiet a thread or undo it (muting is per thread by design), !restart resets a stuck or wrong-context session, !configure returns the link to this channel's Configure page, and !status asks whether Claude Tag is still working, with an answer only you can see. The full list (including !fork, !help, !feedback, and !scheduled), with each command's exact syntax, is in Commands Claude Tag understands.
Two behaviors surprise people before they read the docs. First, reacting 👎 to one of Claude Tag's replies mutes that thread (a mention that carries a request brings it back). Second, when a lot of messages have piled up in a channel since Claude Tag last posted there, it stops reading that channel, and unprompted replies stop too; it doesn't announce this, and a mention starts it reading again.
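Both behaviors, plus the mute commands, fit a small state model. This is a sketch with hypothetical names: the backlog threshold is a made-up number.

```python
class ChannelState:  # hypothetical model of the quieting rules
    def __init__(self, backlog_limit: int):
        self.backlog_limit = backlog_limit  # placeholder threshold, not a documented value
        self.since_last_post = 0
        self.reading = True
        self.muted = {}  # thread -> "reaction" or "command"

    def message(self):
        """Someone posts without mentioning Claude Tag."""
        self.since_last_post += 1
        if self.since_last_post >= self.backlog_limit:
            self.reading = False  # stops silently

    def claude_posted(self):
        self.since_last_post = 0

    def thumbs_down(self, thread):
        self.muted.setdefault(thread, "reaction")

    def command(self, thread, word):
        if word == "!mute":
            self.muted[thread] = "command"
        elif word == "!unmute":
            self.muted.pop(thread, None)

    def mention(self, thread, has_request):
        self.reading = True
        self.claude_posted()  # a mention guarantees a reply
        # A request lifts a reaction mute and a !mute alike.
        if has_request:
            self.muted.pop(thread, None)

    def may_reply_unprompted(self, thread):
        return self.reading and thread not in self.muted


state = ChannelState(backlog_limit=3)
state.thumbs_down("t1")
print(state.may_reply_unprompted("t1"))  # False
state.mention("t1", has_request=True)
print(state.may_reply_unprompted("t1"))  # True
```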
The hard boundaries
How Claude participates and the muting commands are guidance Claude Tag follows, and there is no organization-wide mention-only setting. If your security team wants an enforced boundary, use one of these:
| Enforced control | What it stops |
|---|---|
| The spend limit | New work in a channel once either limit is reached (section 6) |
| The Who can tag Claude setting | Use of Claude Tag by anyone the setting doesn't include (section 4) |
| A connector your organization blocks under Organization settings › Connectors | That connector, when a member's own connectors serve their request in a channel (section 4, For companies that handle PHI) |
| Enable Claude Tag, at the top of the Claude Tag admin page (Enable Claude Tag for your organization on the earlier admin page), turned off | Everything, direct messages included |
| A scope's enable switch (Enable Claude Tag in this workspace or Enable Claude Tag in this channel), turned off | That workspace or channel; a scope beneath it with its own On setting stays on until set back to Inherit (section 4) |
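The last two rows behave differently: the organization switch overrides everything, while a scope switch loses to a more specific On. A minimal sketch of that resolution, with hypothetical names, assuming the most specific setting that isn't Inherit wins.

```python
def is_enabled(org_on: bool, channel: str, workspace: str, slack_switch_on: bool) -> bool:
    """Resolve whether Claude Tag is on in a channel.

    channel and workspace are each "on", "off", or "inherit".
    """
    if not org_on:
        return False  # the organization switch stops everything
    # Assumption: walk from the most specific scope outward.
    for setting in (channel, workspace):
        if setting != "inherit":
            return setting == "on"
    return slack_switch_on


# A channel's own On survives its workspace being switched off.
print(is_enabled(True, channel="on", workspace="off", slack_switch_on=False))  # True
print(is_enabled(True, channel="inherit", workspace="off", slack_switch_on=True))  # False
```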
Channel members shape their own channel
Every Claude reply in Slack ends with a footer, and outside Grid-shared channels its Configure link opens a page for that channel. Anyone in the channel who is also in your Claude organization can adjust how Claude Tag behaves there.
The page's two levers are the How Claude participates choice and Channel instructions: standing guidance read in every session there, which outranks channel memory. Instructions cover tone, scope, what to route to a human, and what never to touch. A pilot channel's might read:
Keep answers short and cite the dashboard you used. Only take on reporting questions for this team. Route anything about customer contracts to a human. Never touch production configs.
The rest of the page shows the channel's connections and allowed domains read-only, lets members add plugins, and lists the channel's routines; the tab-by-tab tour is in Configure Claude for a channel.
If you set Channel member edits to Block, the whole page goes read-only for members, the How Claude participates choice included; a channel manager you've assigned can still edit the instructions and the default model, and change How Claude participates.
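How Claude participates can be changed by three routes (see "Quieting a channel"), and Block closes only some of them. A sketch of who gets through, with hypothetical names; it assumes the person is in the channel and covers only members and channel managers on the Configure page.

```python
def can_change_participation(route: str, role: str, in_claude_org: bool, blocked: bool) -> bool:
    """role is "member", "channel_manager", "claude_tag_admin", or "owner".

    blocked means Channel member edits is set to Block.
    """
    if route == "slack":
        return not blocked  # Block declines the request whoever asks
    if route == "configure_page":
        if role == "channel_manager":
            return True
        if role == "member":
            return in_claude_org and not blocked
    if route == "organization_settings":
        return role in ("owner", "claude_tag_admin")
    raise ValueError(f"not covered: {role} via {route}")


print(can_change_participation("configure_page", "channel_manager", True, blocked=True))  # True
```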
Memory: who can see it, and how you review it
Claude Tag records memories as it works (What Claude Tag remembers has the mechanics), and where a memory lands depends on the channel it was made in.
Memory files and transcripts are separate records: deleting a memory file doesn't delete transcripts, and changing a channel between public and private doesn't move what's already saved. Deleting stored data happens at the workspace or channel level (section 4).
Who can see a memory follows two rules:
- Public channels can add to the shared workspace memory: a note Claude Tag saves there from one public channel is available when someone asks in another, by design. If that's not what a team wants, that work belongs in a private channel.
- A private channel reads the shared workspace memory but writes only to its own store: nothing Claude Tag learns in a private channel leaks into the shared pool.
Direct messages and other workspaces stay separate in both cases.
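The two rules amount to one shared pool that public and private channels read and only public channels write; Slack Connect channels, guest channels under Channel only, and Grid-shared channels don't get that memory (section 4) and are left out here. A minimal sketch for a single workspace; the class and method names are hypothetical, and how Claude Tag decides a note is worth sharing is reduced to a flag.

```python
from collections import defaultdict


class WorkspaceMemory:  # hypothetical model of the visibility rules
    def __init__(self):
        self.shared = []
        self.by_channel = defaultdict(list)

    def save(self, channel: str, note: str, private: bool, share: bool = False):
        # Only a public channel can add to the shared pool.
        if share and not private:
            self.shared.append(note)
        else:
            self.by_channel[channel].append(note)

    def visible_from(self, channel: str) -> list[str]:
        # A public or private channel reads the shared pool plus its own store.
        return self.shared + self.by_channel.get(channel, [])


memory = WorkspaceMemory()
memory.save("general", "release day is Thursday", private=False, share=True)
memory.save("hiring", "offer is pending", private=True, share=True)
print(memory.visible_from("general"))  # ['release day is Thursday']
```

Because a note's store is fixed when it is saved, switching a channel between public and private later wouldn't move it.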
From the ⋯ menu on a workspace's or channel's page, an Owner can open View memory files to read, edit, or delete the store, and anyone in the channel can curate memory just by asking Claude Tag what it remembers (see checking and correcting memory).
6. Cost aligns with the work Claude Tag does
Channel work and group DM work bill to your organization's usage balance, and a spend limit caps how much of that balance Claude Tag can draw each month. One-to-one direct messages from someone who has connected a Claude account are the exception: they bill to that user's own seat, like the rest of their claude.ai usage.
Someone in the workspace who hasn't connected a Claude account, other than a Slack guest, can DM Claude Tag one-to-one on your organization's balance for a limited time. That ends at whichever comes first: 7 days from their first such DM (or from starting the daily briefs Claude Tag offers them), $50 of usage (or your default limit for channels, if that's lower), or 50 sessions. After that, Claude Tag asks them to connect an account. The usage counts toward the organization-wide limit but doesn't show in the per-channel breakdown. Turning off Allow direct messages, limiting Who can tag Claude to your organization, or switching Claude Tag off for the workspace stops these DMs; see direct messages from members without a Claude account.
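The "whichever comes first" rule can be sketched as three checks that must all still pass. The numbers come from the paragraph above; the function name is hypothetical, and treating each boundary as closed once it is reached is an assumption.

```python
from datetime import datetime, timedelta
from typing import Optional

WINDOW = timedelta(days=7)
MAX_SPEND_CENTS = 50_00
MAX_SESSIONS = 50


def limited_time_open(
    started: datetime,
    now: datetime,
    spent_cents: int,
    sessions: int,
    default_channel_limit_cents: Optional[int] = None,
) -> bool:
    """started is the first such DM, or the start of the daily briefs."""
    cap = MAX_SPEND_CENTS
    if default_channel_limit_cents is not None:
        cap = min(cap, default_channel_limit_cents)  # the lower figure applies
    # Assumption: reaching a boundary exactly ends the limited time.
    return now - started < WINDOW and spent_cents < cap and sessions < MAX_SESSIONS


start = datetime(2030, 1, 1)
# Day 3, $25 spent, but the default limit for channels is only $20.
print(limited_time_open(start, start + timedelta(days=3), 25_00, 10, 20_00))  # False
```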
Where the limits live
The money lives on the Usage page, not on the Claude Tag settings page, and that is easy to miss. It holds:
- The organization-wide limit for the month
- The default limit for channels without their own
- One row per channel with its spend against its own limit or the default; a channel whose limit you've set to none shows No spend limit and no usage bar, because only the organization-wide limit applies there
Channel spend counts toward two limits at once, the organization-wide limit and that channel's own, and Claude Tag declines new work in a channel when either is reached. Group DM work counts the same way, with your default limit for channels applying to each group DM.
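A minimal sketch of the two-limit check, showing how a channel's own limit, the default, and "none" interact. The names and dollar amounts are hypothetical.

```python
from typing import Optional


def accepts_new_work(
    scope: str,
    spend: dict[str, int],             # month-to-date cents per channel or group DM
    limits: dict[str, Optional[int]],  # own limits; None means No spend limit
    default_limit: int,
    org_spend: int,
    org_limit: int,
) -> bool:
    if org_spend >= org_limit:
        return False  # the organization-wide limit applies everywhere
    # A scope with no entry (any group DM, for one) falls back to the default.
    limit = limits.get(scope, default_limit)
    return limit is None or spend.get(scope, 0) < limit


spend = {"ops": 300_00, "sales": 120_00, "data": 900_00}  # hypothetical figures
limits = {"ops": 500_00, "data": None}
for name in spend:
    print(name, accepts_new_work(name, spend, limits, 100_00, 1320_00, 2000_00))
```

Here sales is over the $100 default and declines work, while data keeps going until the organization-wide limit is reached.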
Limits are enforced at list price and reset each month. Negotiated discounts apply on your invoice, and promotional-credit usage shows on the Usage page as $0.00, so read the List price column on the Analytics page instead. For the fine print, see Set a spend limit.
The console shown is an illustration of a fictional company; all names and numbers are invented.
What happens at a limit, and how spend is attributed
- Claude Tag declines work that would cross a limit: it tells the requester in the thread. They can ask an Owner to raise the limit or add to the usage balance. A separate throughput limit can also pause work; the reply names a short wait, and raising the spend limit doesn't clear it. See rate limits versus the spend limit.
- Spend is shown per channel, not per user: on an Enterprise plan you can also pull per-user rows from the Analytics API's cost endpoint grouped by claude_tag_user_id; see attributing costs to users in the docs for how work maps to people. Structure channels so each maps to a team, and the per-channel breakdown reads as your per-team report, with per-channel limits acting as team budgets.
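Once each channel maps to a team, the per-team report is a simple roll-up. A sketch, assuming you copy the rows from the Usage page and every channel has a numeric limit; the channel names, teams, and figures are hypothetical.

```python
from collections import defaultdict


def team_report(rows: list[tuple[str, int, int]], team_of: dict[str, str]) -> dict:
    """Sum (channel, spent, limit) rows, in cents, into per-team totals."""
    report = defaultdict(lambda: {"spent": 0, "budget": 0})
    for channel, spent, limit in rows:
        # Unmapped channels stay visible instead of dropping out of the total.
        totals = report[team_of.get(channel, "unassigned")]
        totals["spent"] += spent
        totals["budget"] += limit
    return dict(report)


# Hypothetical rows copied from the Usage page.
rows = [("data-help", 80_00, 200_00), ("data-oncall", 40_00, 100_00), ("random", 5_00, 50_00)]
teams = {"data-help": "data", "data-oncall": "data"}
print(team_report(rows, teams))
```

The team totals can come in under the organization-wide figure, because DMs from members without a Claude account don't show in the per-channel breakdown.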
Lowering spend in a high-volume channel
A channel where Claude Tag follows every message uses more of the budget than a mention-only channel, because it starts more working sessions on its own (reading the channel itself isn't billed). Where volume is high and value is low, setting How Claude participates to Only when @-mentioned is your first lever, before the limit.
7. Review what Claude Tag has done
The Activity page (under Claude Tag in Organization settings) is the organization-wide view of:
- Scheduled work
- Memory files
- An hourly export of the network calls Claude Tag made through Agent Proxy
The page opens for Owners, not the built-in Admin role. The docs' Review what Claude Tag has done page details each tab.
Where each task is recorded
The Activity page does not log every task and who asked for it. That record lives in several places, including:
- The Slack thread: Claude Tag works in the open. The plan, progress, and the result are in the thread, visible to anyone in the channel. For a task that used a member's personal connectors, the thread has the result Claude posted, and the detailed work lives in a session only that member can open.
- The work itself: posts come from the Claude app; commits and pull requests show the Claude GitHub App and link back to the Slack thread. Who can open a published artifact follows access to the source channel, with no share setting to change; see artifact visibility in the security and data handling docs.
- Each system's own log: because you provisioned the service accounts, what Claude Tag does through a connection shows up in that tool's own audit log the same way any user's actions do, under the account your security team already watches. Work done with a member's personal connectors is recorded under that member's name instead.
- Your Claude organization's audit log (admin changes, not tasks): read through the Compliance API, it records workspace disconnects, scope removals, and what channel managers change.
8. Rollout: widen in rings, each one earns the next
Nothing here is a big-bang install. The organization ceiling is set once; everything after is a channel at a time, at the pace teams pull it. Ring one is a single pilot channel your own admin team lives in; you'll notice every quirk because you're in the room. Ring two is one team with real work in their channel and their own instructions. Ring three is everyone who asks, and by then budgets and habits are boring, which is the goal.
Day one: complete this checklist in order.
- Pair the workspace: pairing covers the whole workspace, so once you've launched (item 3), limit Claude Tag to the pilot channel. Where those steps say "Respond in all channels," use the Slack page's Enable Claude Tag in Slack switch. If the text under that switch says "Off: Claude stops responding in channels," you can't limit Claude Tag this way, so use blocked channel patterns to keep it out of specific channels.
- Connect GitHub and the other tools: create Claude Tag's own account in each tool it will use.
- Fund usage and set limits: buy usage credits during setup (organizations that don't see that step set the monthly limit at launch instead), launch, then set a limit on the pilot channel from the Usage page, plus the organization spend limit if you didn't set it at launch.
- Decide who may use Claude Tag at all: the Who can tag Claude row on the Claude Tag page.
- Bind the pilot channel's access: keep elevated credentials on private-channel scopes.
- Write the pilot channel's instructions on day one: tone, scope, what routes to a human, what never to touch; and set How Claude participates to Only when @-mentioned if it should stay quiet unless tagged.
- Run one test task: ask Claude Tag to file a ticket or create a draft document in a connected tool, and confirm the action appears in that tool's own audit log under Claude Tag's account.
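The test task passes only if the action is in the log and the actor is the service account. A sketch of that check, assuming the tool can export its audit log; the field names, account names, and ticket IDs are hypothetical, so map them to your tool's export.

```python
def verify_test_task(entries: list[dict], target: str, service_account: str) -> str:
    """Check who the audit log says created the test item."""
    # Assumed fields: "actor", "action", "target".
    actors = {
        entry["actor"]
        for entry in entries
        if entry["target"] == target and entry["action"] == "create"
    }
    if not actors:
        return "missing"
    return "ok" if actors == {service_account} else "wrong account"


log = [
    {"actor": "claude-tag@example.com", "action": "create", "target": "TEST-1"},
    {"actor": "member@example.com", "action": "create", "target": "TEST-2"},
]
print(verify_test_task(log, "TEST-1", "claude-tag@example.com"))  # ok
```

A "wrong account" result may mean the requester's personal connector served the task, since that work is recorded under the member's name.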
Watch the first week: check the Usage page for spend by channel, the Activity page for what's scheduled, or just ask Claude Tag in the channel what it's been working on. Then stop watching. Widen to ring two only after all of the above is dull.
The Claude Tag docs' after setup guidance covers the same pattern in more depth, and verifying your setup has the first-task checks.
If you're adding Claude Tag to a Claude Enterprise rollout, the lesson When a new product arrives runs Claude Tag through three questions: who gets it, what it carries, and whether it moves risk.
9. FAQ
Where do I see every channel Claude Tag is working in?
The Channels tab under Claude’s access (section 4) is the roster: every channel Claude Tag has been added to appears there automatically, whether it has spent anything or not. Spend by channel and per-channel limits live on the Usage page, and the Analytics page shows spend by channel read-only, including promotional-credit usage that the Usage page reports as $0.00 (section 6).
Can I make it mention-only across the whole organization?
Not organization-wide; the setting is per channel. Set How Claude participates to Only when @-mentioned on the channel's General tab in Organization settings, on the channel's Configure page, or just by telling Claude Tag in the channel, and it holds for everyone there. With Channel member edits set to Block, neither of the last two routes works for channel members, though a channel manager can still use the Configure page; see controlling when Claude Tag responds. If you need a hard organization-wide boundary instead, use the enforced controls listed under "The hard boundaries" in section 5.
Whose permissions does Claude Tag use?
Its own service accounts in channels and group DMs. In one-to-one direct messages, the asker's own claude.ai account; someone who hasn't connected one gets Claude Tag's own accounts for a limited time (section 6). In a channel or group DM, the asker's own connectors can also serve their own request after they allow it, recorded under their name. Section 4 has the identity model.
Can I block Claude Tag from a channel before someone invites it?
Yes: a Blocked channel pattern (the Advanced settings in section 4) keeps it out of matching channels even if someone invites it, and one channel's own Enable Claude Tag in this channel switch does the same for that channel. To confine it to chosen channels instead, see limiting Claude Tag to specific channels in the docs (on a Team plan, blocked channel patterns are the fence).
Can I read or delete what it remembers?
Yes. An Owner can open a workspace's or channel's memory files from the ⋯ menu on its page, and can edit or delete them. Anyone in a channel can also ask Claude Tag what it remembers and tell it to update or forget an entry.
Can I cap spend per user, or bill back by user?
Caps, no: limits are per organization and per channel, and channel and group DM work bill to the organization balance. (One-to-one DMs from people who haven't connected a Claude account have a built-in per-person limit; section 6.) Bill-back, yes on Enterprise, through the Analytics API's cost endpoint (section 6; the how is in attributing costs to users).
Not answered here? The full list of controls that aren't available (third-party deployment, renaming the app, per-user caps, session-length enforcement, and more) is in the docs, alongside the glossary.
For the authoritative reference on every step, see the Claude Tag documentation. For account and billing questions, the Claude Help Center is the support channel.