Choose between a cloud session and Remote Control for a long task

Decide whether your long Claude Code task runs locally or in the cloud, so it can keep going while you're away.

10 min · Claude Code

A long Claude Code task often outlasts the time you have at your desk. Say Claude is an hour into a refactor in your terminal when you have to leave. The work isn't finished, and Claude may still need a decision from you before it can go on.

Remote Control and a cloud session are two ways to keep that work moving while you're away. With Remote Control, the session keeps running on your machine and you steer it from your phone or a browser. A cloud session runs on cloud infrastructure instead of on your machine. Which one fits depends on the task, and a few questions settle it.

A long task that has to outlive your local session

In a local session, everything happens in one terminal. Claude runs there, on your machine, and you read its progress and answer its questions there too. A long task, such as a refactor across dozens of files, can run for hours, and you can't sit at that terminal the whole time.

For a task like that to finish, the work has to keep running after you walk away. You also need a way to check on it and answer Claude from somewhere else. Remote Control and a cloud session both let you check in from your phone or a browser. They differ in where the work runs, and that decides what Claude can reach while you're away.

What you get out of Claude depends mostly on what you put in front of it. On a short task, you notice a missing file or tool right away and supply it. On a long task, Claude works for hours with whatever it can reach. So before you work on the prompt's wording, ask what Claude will need for the task and where those things live.

What each one gives you, and where it stops

The key difference is where the session runs. With Remote Control, Claude keeps running locally the entire time, and the web and mobile interfaces are a window into that local session. With a cloud session, the work runs in a cloud VM that starts from a fresh clone of your repository.

To picture the difference, imagine a colleague who takes over your work for the evening. With Remote Control, they sit at your desk while you phone in. They can open every drawer, but they stop if the office closes. With a cloud session, they work in another office that stays open, with only the folder you sent.

Figure: With Remote Control, Claude runs on your machine and can reach your local environment. A cloud session runs in a cloud VM that starts from a fresh clone of your repository. The figure has two panels with the same layout, and in both you steer from a phone or browser.

  • Remote Control panel: Claude runs on your machine and can reach your filesystem, MCP servers, and tools. Your computer has to stay on.
  • Cloud session panel: Claude runs in a cloud VM that starts from a fresh clone of your repository on GitHub. What's only on your machine isn't available there. It keeps running after you close your laptop.

What you get from each one

Where the session runs decides what Claude can reach and what happens when you close your laptop.

| | Remote Control | Cloud session |
|---|---|---|
| What Claude can reach | Your full local environment. Your filesystem, MCP servers, tools, and project configuration all stay available. | Anything you've pushed to the repo, including the repo's CLAUDE.md. |
| When your laptop sleeps or closes | Claude Code reconnects automatically when your machine comes back online. | The session keeps running, and you can check on it or steer it from any device. |
| Best for | You're in the middle of local work and want to keep going from another device. | You want to start a task without any local setup, work on a repo you don't have cloned, or run multiple tasks in parallel. |
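
One way to see the difference in reach is to compare the files on your disk with the files in your pushed branch. Here is a minimal sketch, assuming you run it from the repository root and your branch has an upstream on GitHub. It treats that upstream as a stand-in for the fresh clone. The function names are hypothetical.

```python
import os
import subprocess
from pathlib import Path


def files_on_disk(root: str) -> set[str]:
    """Return every file path under root, relative to root, skipping .git."""
    found = set()
    for dirpath, dirnames, filenames in os.walk(root):
        # Editing dirnames in place stops os.walk from entering .git.
        dirnames[:] = [d for d in dirnames if d != ".git"]
        for name in filenames:
            found.add(Path(dirpath, name).relative_to(root).as_posix())
    return found


def files_pushed(root: str) -> set[str]:
    """Return the file paths in the current branch's upstream."""
    # Assumption: the upstream, as of your last fetch, matches the fresh clone.
    out = subprocess.run(
        ["git", "ls-tree", "-r", "-z", "--name-only", "@{upstream}"],
        cwd=root, capture_output=True, text=True, check=True,
    ).stdout
    return {path for path in out.split("\0") if path}


def left_behind(on_disk: set[str], pushed: set[str]) -> list[str]:
    """Return paths that exist on your machine but not in the pushed branch."""
    return sorted(on_disk - pushed)
```

Calling left_behind(files_on_disk("."), files_pushed(".")) lists paths only, so it won't flag a pushed file that you have since edited. It does list ignored files, such as a .env file, which git status hides by default.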

Where each one stops

Each one keeps working only while certain conditions hold.

| | Remote Control | Cloud session |
|---|---|---|
| What it depends on | Your computer has to stay on, and the claude process has to keep running. | GitHub. Repository cloning in Anthropic-hosted environments and pull request creation both require it. |
| What stops it | If you close the terminal or stop the claude process, the session goes offline. | It stops after a period of inactivity, and its VM is reclaimed. Reopening it restores your conversation history, but background work that was still running is gone. |
| Who can use it | Pro, Max, Ultra, Team, and Enterprise plans. API keys aren't supported. On Team and Enterprise, an Owner must first enable the Remote Control toggle in Claude Code admin settings. | Pro, Max, Ultra, and Team plans, and Enterprise users with premium seats or Chat + Claude Code seats. |
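
These stopping conditions can be pictured as two small state models. This is a toy sketch of the behavior described here, not how Claude Code works internally, and the class, field, and method names are hypothetical.

```python
from dataclasses import dataclass, field


@dataclass
class RemoteControlModel:
    """Hypothetical model: the session lives in a process on your machine."""
    machine_on: bool = True
    process_running: bool = True

    @property
    def online(self) -> bool:
        # Both conditions must hold. Waking the machine is enough only
        # if the claude process was never stopped.
        return self.machine_on and self.process_running


@dataclass
class CloudSessionModel:
    """Hypothetical model: the session lives in a VM, so your laptop has no field here."""
    history: list[str] = field(default_factory=list)
    background_work: list[str] = field(default_factory=list)
    running: bool = True

    def stop_after_inactivity(self) -> None:
        # The VM is reclaimed, and unfinished background work goes with it.
        self.running = False
        self.background_work.clear()

    def reopen(self) -> None:
        # History was never cleared, so it is still there after reopening.
        self.running = True


rc = RemoteControlModel()
rc.machine_on = False   # the laptop sleeps
rc.machine_on = True    # the laptop wakes
print(rc.online)        # True

cloud = CloudSessionModel(history=["start the build"], background_work=["build"])
cloud.stop_after_inactivity()
cloud.reopen()
print(cloud.history, cloud.background_work)  # ['start the build'] []
```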

The cloud session has one more limit, which comes from the fresh clone. Whatever lives only on your machine stays behind. Look for these before you pick a cloud session:

  • Uncommitted changes and local commits you haven't pushed. When you start from the terminal, the cloud VM clones your current directory's GitHub remote at your current branch. It doesn't copy your local checkout, so commit and push first. If the repository has no git remote, or the Claude GitHub App isn't installed on it, Claude Code uploads your local repository instead.
  • MCP servers you added at local or user scope, which are saved in ~/.claude.json on your machine.
  • An interactive sign-in such as AWS SSO. It requires a browser-based login that can't run in a cloud session.
  • Services the cloud VM isn't allowed to call. Network access is limited by default.
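
MCP servers are easy to overlook, because they don't show up in git. This minimal sketch lists the ones that exist only on your machine. It assumes ~/.claude.json keeps user-scope servers under a top-level mcpServers key and local-scope servers under projects, keyed by the project's absolute path. It also assumes the repo shares servers in a .mcp.json file. Check these layouts against your own files. The function names are hypothetical.

```python
import json
from pathlib import Path


def load_json(path: Path) -> dict:
    """Read a JSON file, or return an empty dict if it doesn't exist."""
    try:
        return json.loads(path.read_text(encoding="utf-8"))
    except FileNotFoundError:
        return {}


def local_only_mcp_servers(user_config: dict, repo_config: dict, repo_path: str) -> list[str]:
    """Return server names configured on this machine but not in the repo."""
    # Assumption: user scope is the top-level "mcpServers" key.
    user_scope = set(user_config.get("mcpServers", {}))
    # Assumption: local scope is nested under "projects", keyed by absolute path.
    project = user_config.get("projects", {}).get(repo_path, {})
    local_scope = set(project.get("mcpServers", {}))
    # Assumption: the repo's .mcp.json uses the same "mcpServers" key.
    in_repo = set(repo_config.get("mcpServers", {}))
    return sorted((user_scope | local_scope) - in_repo)


if __name__ == "__main__":
    repo = Path.cwd()
    names = local_only_mcp_servers(
        load_json(Path.home() / ".claude.json"),
        load_json(repo / ".mcp.json"),
        str(repo),
    )
    for name in names:
        print(f"Only on this machine: {name}")
```

The sketch prints names only, because server entries can contain tokens that shouldn't end up in a log or a commit.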

To close a gap, commit your own configuration to the repo and push your commits. For anything else, check the full list of what carries over from your setup.

A few questions that decide it

Ask these questions about your task, then pick the option your yes answers point to.

  1. Is the work already under way in a terminal session? A yes points to Remote Control. Run /remote-control in that session to continue it from your phone or a browser. From the terminal, you can't move an existing session to the cloud.

  2. Does the task need something that exists only on your machine? A yes points to Remote Control, where your full local environment stays available.

  3. Will you have to close or shut down your computer before the task is done? A yes points to a cloud session, which keeps running after you close your laptop.

  4. Do you want several tasks at once, or a task on a repo you haven't cloned? A yes points to a cloud session. It needs no local setup, and you can run multiple tasks in parallel.

If a task needs something on your machine and your machine can't stay on, neither option fits yet. If what it needs is code or configuration, push it to the repo and use a cloud session. If it's a database on your laptop or an interactive sign-in, find a way to leave the computer on.

If the work is under way in a terminal and your computer has to close, push what's done. Then start a new cloud session and describe what's left.
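
The four questions and the two conflict cases can be sketched as one function. The field names are hypothetical. Two results are assumptions: local work wins over question 4 when the computer can stay on, and "either" covers a task where every answer is no.

```python
from dataclasses import dataclass


@dataclass
class Task:
    """Hypothetical record of your answers about one task."""
    under_way: bool = False             # question 1
    needs_local: bool = False           # question 2
    local_need_pushable: bool = False   # is that need code or configuration?
    computer_must_close: bool = False   # question 3
    parallel_or_uncloned: bool = False  # question 4


def pick(task: Task) -> str:
    """Return the option the answers point to."""
    if task.computer_must_close:
        # Remote Control is out, so check whether the cloud VM can get what it needs.
        if task.needs_local and not task.local_need_pushable:
            return "neither yet: find a way to leave the computer on"
        if task.needs_local or task.under_way:
            return "push, then start a new cloud session"
        return "cloud session"
    # Assumption: with the computer on, local work outranks question 4.
    if task.under_way or task.needs_local:
        return "Remote Control"
    if task.parallel_or_uncloned:
        return "cloud session"
    # Assumption: no answer favors one option.
    return "either"


# A refactor already running in a terminal, on a laptop that has to close.
print(pick(Task(under_way=True, computer_must_close=True)))
# push, then start a new cloud session
```

Question 3 comes first in the function because a yes rules out Remote Control, whatever the other answers are.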

Check your pick before you leave

Test the pick against whatever would stop it. For Remote Control, make sure the computer will stay on, then open the session in the Code tab of the Claude app. For a cloud session, run git status, then commit and push what the task needs. After that, start the session with claude --cloud followed by a description of the task.
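
The cloud check can be scripted so you don't skip it in a hurry. Here is a minimal sketch, assuming git and claude are on your PATH and the task description goes to claude --cloud as a single argument. It reads git's machine-readable status format. The function names and the script name are hypothetical.

```python
import subprocess
import sys


def blockers(status_text: str) -> list[str]:
    """List local-only work in `git status --porcelain=v2 --branch` output."""
    uncommitted = 0
    ahead = None  # stays None when git prints no ahead/behind line
    for line in status_text.splitlines():
        if line.startswith("# branch.ab "):
            # The line looks like "# branch.ab +3 -0", where +3 is commits ahead.
            ahead = int(line.split()[2])
        elif line and not line.startswith("#"):
            # Every non-header line is a changed or untracked path.
            uncommitted += 1

    problems = []
    if uncommitted:
        problems.append(f"{uncommitted} uncommitted path(s)")
    if ahead is None:
        problems.append("no upstream to compare against")
    elif ahead:
        problems.append(f"{ahead} unpushed commit(s)")
    return problems


def start_cloud_session(task: str) -> int:
    """Start a cloud session only if git shows nothing left behind."""
    status = subprocess.run(
        ["git", "status", "--porcelain=v2", "--branch"],
        capture_output=True, text=True, check=True,
    ).stdout
    problems = blockers(status)
    if problems:
        print("Commit and push first: " + ", ".join(problems))
        return 1
    # Assumption: the task description is passed as one argument.
    return subprocess.run(["claude", "--cloud", task]).returncode


if __name__ == "__main__" and len(sys.argv) > 1:
    sys.exit(start_cloud_session(" ".join(sys.argv[1:])))
```

For example, save it as cloud_check.py and run python cloud_check.py "Finish the refactor and run the tests". The check covers git only, so local MCP servers, sign-ins, and network access still need a separate look.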

Pick for these tasks

For each long task below, find the sentence that decides between Remote Control and a cloud session, then pick the option it points to. After you pick, you'll see the deciding sentence and the option that fits, with the reason.

The deciding sentence states a fact that one of the questions above asks about. A sentence that's true with either option decides nothing. For example, you can steer the work from your phone either way.

What to remember

Remote Control keeps the work on your machine, and a cloud session runs it in a cloud VM from a fresh clone of your repository.

Pick Remote Control when the work is already under way on your machine, or when it needs something only your machine has. Your computer has to stay on, and the claude process has to keep running.

Pick a cloud session when everything the task needs is in your GitHub repository and your computer can't stay on. It also fits when you want several tasks at once, or a task on a repo you haven't cloned.

Before you leave any long task running, list what Claude will need for it and check where each thing lives. Do the same for any work you hand to Claude and won't be watching.

To set one up, follow the Remote Control guide or the cloud session quickstart.

Each person below made a choice for a long task. Say what happens next.

Quick check

Priya's last three commits are on her laptop, and she hasn't pushed them to her GitHub repo, which has the Claude GitHub App installed. She wants Claude to write tests for that work while she's at a conference. She starts a cloud session from her terminal and shuts the laptop. What will she run into?

Quick check

Claude is drafting release notes from 300 merged pull requests, in a terminal on Sam's desktop computer. Sam turns on Remote Control. Before he leaves, he quits the terminal app and leaves the computer on. On the train, he opens the Claude app to check on the work. What will he find?

Quick check

Nina's cloud session started a long test run in the background. Then the session stopped after a period of inactivity, with the test run still going. Later, Nina reopens the session. What will she find?