Collaborate on artifacts in Claude

Create and share artifacts in Claude so your team can edit docs, trackers, and dashboards together, right from a chat.

3 min · Claude

Create a doc with Claude, and anyone you share it with can make changes and ask Claude for updates right from the comments. No more downloading, sharing, editing, and sending back. You can now work together right in Claude, seeing each other's comments and changes as they happen.

In Claude, you can create and share artifacts like documents, slide decks, designs, animations, and even dashboards that update on their own, right from a chat. Tell Claude what you need, something like: “Here are my notes for next week. Add them to a doc my team can edit. Include what's due and who owns what, and flag anything that carried over from last week.”

Add connectors like Slack and Google Drive, and Claude can fill in the gaps.

From there, Claude creates a doc right next to your conversation. Once the doc is ready to share, you can add teammates from your organization and choose how much access each person has, from viewing and commenting to updating and editing the doc. Anyone you add can see who else is active, along with comments and changes from others.

You can even create additional artifacts right from the same conversation. Let's ask Claude: “Build a tracker from this doc with checkboxes for each priority. Make sure the check marks update and save so the whole team sees the same list, even after closing.”

From there, you can continue making changes to the tracker and how it works. Tell Claude, “Add color-coded status labels to any task that's slipping or overdue.”
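“Overdue” has a clear meaning, but “slipping” leaves room for interpretation. Here is a minimal sketch of the kind of rule a prompt like this asks for, assuming “slipping” means unchecked and due within two days. The function name, the two-day window, and the colors are all hypothetical choices for illustration, not what Claude will necessarily build.

```python
from datetime import date, timedelta
from typing import Optional, Tuple

# Assumption: a task is "slipping" if it is unchecked and due within two days.
SLIPPING_WINDOW = timedelta(days=2)


def status_label(due: date, done: bool, today: date) -> Optional[Tuple[str, str]]:
    """Hypothetical helper: return a (label, color) pair, or None for no label."""
    if done:
        return None  # checked-off tasks get no warning label
    if due < today:
        return ("Overdue", "red")  # color is an assumption
    if due - today <= SLIPPING_WINDOW:
        return ("Slipping", "yellow")  # color is an assumption
    return None  # unchecked, but the due date is still outside the window


today = date(2025, 1, 10)
print(status_label(date(2025, 1, 9), False, today))   # ('Overdue', 'red')
print(status_label(date(2025, 1, 11), False, today))  # ('Slipping', 'yellow')
print(status_label(date(2025, 1, 20), False, today))  # None
```

If your team has its own idea of what counts as slipping, spelling it out in the prompt can help the labels match what you expect.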

When the new artifact is ready to share, add your teammates. By default, anyone you add starts as a commenter. If you want to give someone access to enter information or check off tasks without being able to make changes to the tracker itself, you can make them a contributor. You can also share links to view and edit an artifact directly on its own webpage.
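One way to picture these access levels is as a ladder from viewer to editor. The sketch here is only a mental model, assuming each level includes everything the levels below it can do. The names `Role`, `MIN_ROLE`, `can`, and the action strings are hypothetical and are not part of any Claude API.

```python
from enum import IntEnum


class Role(IntEnum):
    """Hypothetical model; assumes higher levels include all lower ones."""
    VIEWER = 1
    COMMENTER = 2
    CONTRIBUTOR = 3
    EDITOR = 4


# Anyone you add starts as a commenter.
DEFAULT_ROLE = Role.COMMENTER

# Hypothetical action names mapped to the lowest role allowed to perform them.
MIN_ROLE = {
    "view": Role.VIEWER,
    "comment": Role.COMMENTER,
    "enter_info": Role.CONTRIBUTOR,
    "check_off_task": Role.CONTRIBUTOR,
    "change_tracker": Role.EDITOR,
}


def can(role: Role, action: str) -> bool:
    """Return True if the role is at or above the level the action requires."""
    return role >= MIN_ROLE[action]


print(can(DEFAULT_ROLE, "check_off_task"))      # False
print(can(Role.CONTRIBUTOR, "check_off_task"))  # True
print(can(Role.CONTRIBUTOR, "change_tracker"))  # False
```

In this model, the contributor level separates filling in the tracker from changing how the tracker is built.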

When someone leaves a comment, you can ask Claude to make the updates. Claude can change the content itself, or adjust things like the style while leaving the content and statuses untouched.

Go to the artifacts tab to start from a template and to access all the artifacts you've made or that have been shared with you. You can always go back to a shared artifact later and ask Claude things like, “What did the team get done this week?” Claude will give you a summary.

This walkthrough shows how to set access levels for each teammate, from viewer to editor, and how commenter and contributor roles work on shared trackers. When someone leaves a comment, ask Claude to make the update for you, whether it's content or styling.

What you can make and share depends on your plan. See “What your plan includes.”