What artifacts are
Ask Claude for a document, a slide deck, a design, a spreadsheet, a whiteboard, a dashboard, or an animation, and the result opens in a panel beside your conversation. The work Claude builds this way, and keeps open alongside your chat, is an artifact. Each artifact also has its own page and link, so you can share and collaborate with your team directly in Claude.
Not everything Claude makes beside the chat is an artifact. Claude can also build a file for you to download or export to another app, like PowerPoint or Google Docs. What sets an artifact apart is its page, which you can share and edit with teammates right in Claude.
Ask Claude for an artifact
You can name the kind you want, or describe the work and let Claude pick what fits the task. When your work fits none of the built-in kinds, like a quiz or a planner, Claude builds a custom artifact for it. If Claude makes the wrong one, say which you wanted, for instance "make this a Claude Slides deck" or "give me this as a file for PowerPoint."
You can ask for a whiteboard in Claude Whiteboards the same way, for example "Start a whiteboard to plan our product launch." For more on each kind, see the Help Center. To check which kinds your plan has, see "What your plan includes."
Build from the conversation
Claude builds artifacts right in the chat where you work. It can draw on anything you give it, including your connectors, your skills, and what's already in the conversation:
- The conversation itself, when you talk an idea through or brainstorm with Claude first: "Mock up a landing page for the idea we just worked out, in Claude Design, using our design system."
- Files you attach, like meeting notes, a report, or a photo of a whiteboard: "Make a six-slide Claude Slides deck from this report for my leadership team."
- Tools you have connected, like your drive, calendar, or team chat: "Pull this quarter's numbers from [the tool] into a one-page update for my team, as a Claude Doc."
- Numbers that keep changing: A doc shows the numbers as they were when Claude pulled them, and you can ask again for the latest. For numbers that stay current, ask for a dashboard or custom artifact that reads from your connected tools: "Build a dashboard of this quarter's revenue by region from [the tool]."
Get a better first version
The more context Claude has about your work, the better its first version. A few ways to give it that context:
- Name the audience and the purpose: "This is for my leadership team, who will use it to set next quarter's budget."
- Show an example: Attach a deck, doc, or screenshot you like and say what to take from it: "Match the structure of this deck, not its colors."
- Use your design system: Once your organization has set up its colors, type, and components in Claude, decks and designs come out on brand.
- Teach Claude your taste once: Put your house style (tone, layout habits, words to avoid) in a skill, so you don't have to repeat it. To learn how, see "Save your process for making artifacts."
Edit it yourself or ask Claude
You and Claude work on the same artifact. Change it yourself or ask Claude to, at any point, and pick the way that fits the size of the change.
- A small fix, like a word or a number: In a deck, doc, or design, click into it and type, drag, or resize. In an animation, open Tweaks to retype the on-screen text. It saves as you go. In a sheet, click a cell and type. In a dashboard, turn on editing, retype a title or caption, and save. On a whiteboard, rearrange what's there.
- A change to one part: Click Comment, click the spot, write the request, and keep Send to Claude checked. In a doc, select the text, add a comment, and mention @Claude.
- A change to the whole thing: Ask in the conversation, for example "Cut this to five slides" or "Restyle this in our design system."
To change a custom artifact or a dashboard's charts and numbers, ask in the conversation, or leave a comment with Send to Claude checked. If you've edited a deck or design by hand, say what to keep when you ask Claude for a rework.
Once you have one artifact, build the next from it without explaining the work again, for example "Turn this Claude Doc into a six-slide deck."
Share, collaborate, and export
You can share an artifact and edit it directly with your team, on a page that Claude hosts. Everyone opens the same page and sees the artifact and its comments, not your conversation with Claude. In a doc, deck, design, sheet, or whiteboard, people with edit access can work at the same time and see each other's changes as they happen. Claude keeps working on it too, whenever you or a teammate with edit access asks for a change.
Other people can't open an artifact until you share it. To share, click Share at the top right of the artifact and choose what each person can do. People you invite need a Claude account. For every sharing setting and the options on each plan, see Share artifacts in the Help Center.
On Team and Enterprise plans, you can also share with everyone in your organization. Anyone there can then open the artifact, even people you didn't send the link to, so check what's in it first. If only a few people should see it, share it with just those people.
An artifact shared with everyone may also show on Explore (in beta), a page on the web and in the desktop app where coworkers browse shared artifacts. To keep yours off that page, turn off Show on Explore in Share. Coworkers then need the link to find it.
When the work has to leave Claude, export a file in the format the destination needs, like PowerPoint or Google Slides for a deck, Word or Google Docs for a doc, Excel or CSV for a sheet, PNG for a whiteboard, or MP4 for an animation. Open Share or the artifact's title menu and choose Export.
What your plan includes
- Every plan, including Free: you can ask for an artifact and use Claude Docs, Slides, and Design.
- Paid plans (Pro, Max, Ultra, Team, Enterprise): Claude Sheets (in beta) for spreadsheets, Claude Whiteboards (in beta) for shared boards, Claude Data for dashboards, saving entries in an artifact, and connecting an artifact to your tools.
- Team and Enterprise: Claude Motion (in beta). An owner of your organization decides which kinds you can use and whether you can share outside it.
For the details on each plan, see What are artifacts and how do I use them in the Help Center.
See everything you've made in one place
Every artifact you make is saved on the Artifacts page in the sidebar, no matter where you started it, so you can open it again from any device. You can start an artifact on the web, in the desktop app, in the mobile app, or in Claude Code, and you can edit a doc, deck, or design in the mobile app. From the Artifacts page, you can also start a new one by picking the kind you want under Make something new.
Save your process for making artifacts
Using skills, you can save your format and your checks once, and Claude follows them each time you ask for that work. A skill is a set of instructions for one kind of work, like the Monday status deck or the monthly board update.
To make one, describe your process in a conversation, and Claude writes the skill. Say where the notes or numbers come from, the kind of artifact you want, who reads it, and what you'd check before sending it. For example: "Make a skill for my Monday status deck. Pull last week's updates from [the tool], make a five-slide Claude Slides deck for the team leads, and check each number against its source before you finish."
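To give you a sense of what such a skill might contain, here is a minimal sketch, assuming the skill is saved as a SKILL.md file with a name and description at the top. The skill name, the section headings, and the wording of each step are hypothetical, and what Claude writes for you will likely differ.

```markdown
---
# Hypothetical name and description, for illustration only
name: monday-status-deck
description: Builds the Monday status deck for the team leads. Use when asked for the Monday status deck.
---

<!-- Hypothetical sections; [the tool] stands in for your connected tool -->

## Source
Pull last week's updates from [the tool].

## Artifact
Make a five-slide Claude Slides deck.

## Audience
The team leads.

## Before you finish
Check each number in the deck against its source.
```

Each section answers one of the four questions from your request: where the numbers come from, the kind of artifact, who reads it, and what to check.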
Where to go next
Start with work you have due this week: ask Claude for a first version, then share it with a teammate.
For more detail, see:
- Decks: Making slides and presentations with Claude
- Prototypes: Using Claude for prototypes and UX
- Decks and designs that match your brand: Setting up a design system in Claude
- Quizzes, planners, and other custom artifacts: Build and share tools in Claude with custom artifacts