A design system teaches Claude your brand. Once it's set up and shared with your organization, the decks, designs and prototypes your team makes with Claude can start from your colors, type and components.
1. What a design system is
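A design system is a company's design decisions, written down once, in a form both people and software can reuse. In Claude, it's a page with an overview, tokens (such as colors, type styles, spacing and corner radii), fonts and other assets, usage notes and, if you include them, components.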
2. What changes when Claude has your design system
Claude can make a good deck or screen from a prompt with no setup. But it hasn't seen your brand, so it uses its own defaults, and the result doesn't look like your company.
With your design system, Claude uses your colors and type, and your team's real components if the design system includes them.
This applies to decks, designs and prototypes. Your colors, type styles and fonts carry into all three, and designs and prototypes can also use your real components. To see which component Claude used in a design, select that part of the design. A component's outline is a different color, and the Layers list shows the component's name.
3. Before you start
- Design systems are in beta on Pro, Max, Ultra, Team, and Enterprise plans. They aren't available on the Free plan.
- On Team and Enterprise plans, owners control the Design systems template under Organization settings > Artifacts. On Enterprise it starts switched off. If you don't see Design system in the places described below, that setting is the first thing to check.
- Anyone with access can create a design system, use it, and share it with specific people. Only an owner of your organization can share one with the whole organization or make it the default (section 7).
- If your team already has a design system in standalone Claude Design (claude.ai/design), you can bring it over instead of rebuilding it. See Migrate from standalone Claude Design below.
4. Create a design system
Start a new one
You can start a design system from the message box in any conversation, or from Settings.
From the message box: open the + menu, choose Design system, then New design system. You'll get two choices:
- Using Claude opens an empty design system beside a new conversation, where you can upload brand files, pull from your connected tools, or describe the brand.
- Using Claude Code is for a design system that already exists in a code repository. Claude Code reads your repo's tokens and components.
From Settings: Settings > Design systems lists the design systems you can use and has a New design system button.
A design system is itself an artifact. It's a page you can open, edit and share, and it appears on the Artifacts page with the rest of your work.
Pick a way to fill it in
A new design system opens as an empty page with the question "Not sure where to start?" and a card for each way to fill it in. Choose a card, and Claude starts in the conversation beside the page. With Upload brand files, you add your files first and then choose Create design system.
Sync from GitHub
Use this when your colors, type and components already exist in code. Claude asks which repository to read and what you want brought in. It reads the code, fills in the page, and is designed to leave your repository unchanged.
- Colors, type styles, spacing, corner radii, fonts, logos and docs are imported.
- Components are your choice. Claude lists the components it found and asks which to include. To bring them in, Claude has to run your project's build, so it asks you first.
- Tell Claude which folder has the interface code, so it doesn't have to read the whole repository.
- You can sync again later. Changed values update, new ones are added, and your usage notes, overview text, fonts and assets stay. If the code no longer defines a token, Claude lists it and asks before removing it.
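
If it helps to see the rules for a repeat sync side by side, here is a minimal sketch. It isn't Claude's code. The DesignSystem class, the resync function, and the token names and values are made up for illustration, and the sketch assumes tokens are simple name and value pairs.

```python
from dataclasses import dataclass, field


@dataclass
class DesignSystem:
    """Hypothetical model of the page. Field names are assumptions."""
    tokens: dict[str, str]
    notes: dict[str, str] = field(default_factory=dict)
    overview: str = ""


def resync(page: DesignSystem, repo_tokens: dict[str, str]) -> list[str]:
    """Apply the repo's values and return the tokens that need a decision."""
    # Tokens the code no longer defines are listed, not removed.
    missing = sorted(name for name in page.tokens if name not in repo_tokens)
    # Changed values update and new ones are added.
    page.tokens.update(repo_tokens)
    # Notes and overview text are never touched.
    return missing


# Placeholder tokens and values.
page = DesignSystem(
    tokens={"color.primary": "#1a56db", "radius.card": "8px"},
    notes={"color.primary": "Use for the main action on a screen."},
    overview="Calm, plain and high contrast.",
)
to_confirm = resync(page, {"color.primary": "#1e40af", "space.md": "16px"})
print(to_confirm)  # ['radius.card']
```

In this sketch, radius.card stays on the page until someone confirms it should go.
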
Build from connectors
Use this when your brand is kept in a design tool, a shared drive or a wiki that you've connected to Claude. Claude checks your connectors for brand or design work, tells you where it found some, and offers to build from it.
If you have nothing connected, Claude asks a few short questions about your brand and drafts from your answers.
Upload brand files
Use this when your brand is kept in files, such as logos, fonts, a guidelines PDF, a token file, or a few finished slides or screens. Claude reads the files you add and writes a first draft of the design system from them.
- Files that show your brand in use, such as finished decks and product screenshots, give Claude more to work from than a guidelines PDF alone.
- The first draft is deliberately small. Claude then asks whether that's enough or whether to take it further.
- Claude is designed to ask before it fills in a value your files don't show.
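
If you don't have a token file yet, a short one is easy to write. This sketch prints one as JSON. The layout, the names, the values and the font are all placeholders. Claude may not need this particular format, so treat it as one way to write your values down.

```python
import json

# Hypothetical layout and placeholder values. Replace them with your brand's own.
tokens = {
    "color": {
        "primary": "#1e40af",
        "text": "#111827",
        "background": "#ffffff",
    },
    "type": {
        "heading": {"family": "Example Sans", "size": "32px", "weight": 700},
        "body": {"family": "Example Sans", "size": "16px", "weight": 400},
    },
    "spacing": {"sm": "8px", "md": "16px", "lg": "32px"},
    "radius": {"card": "8px"},
}

# Indented JSON is easy for both people and software to read.
token_json = json.dumps(tokens, indent=2)
print(token_json)
```

Save the output as a file and upload it with your logos and fonts. If you aren't sure of a value, leave it out rather than guess, so Claude can ask you about it.
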
Migrate from standalone Claude Design
If your team built design systems in standalone Claude Design (claude.ai/design), you can bring them into Claude instead of rebuilding them. Until they're migrated, they carry a Standalone tag in Settings > Design systems, and Claude can't use them in conversations.
One migration covers your whole organization, so one person does it for everyone, and that person doesn't need to be an owner. They start it from the Artifacts page. The originals don't change.
Each migrated design system has one step left. The owner of the design system opens it, selects Finish the migration and sends the request to Claude. If a message says the request was copied, paste it into a conversation with Claude and send it. Claude then reorganizes the files so you can preview each section and edit it on the page. Until then, you can still ask Claude to make changes.
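
A design system from standalone Claude Design goes through three stages, and each one lets you do more. This sketch lays them out. The stage and action names are made up, and it assumes a design system is usable in conversations as soon as it's migrated.

```python
from enum import Enum


class Stage(Enum):
    """Hypothetical names for the three stages."""
    STANDALONE = 1  # still carries the Standalone tag
    MIGRATED = 2    # brought over, Finish the migration not done yet
    FINISHED = 3    # Claude has reorganized the files


def allowed_actions(stage: Stage) -> set[str]:
    """Return what you can do with the design system in Claude at this stage."""
    if stage is Stage.STANDALONE:
        return set()
    # Assumption: usable in conversations once migrated.
    actions = {"use in conversations", "ask Claude for changes"}
    if stage is Stage.FINISHED:
        actions |= {"preview each section", "edit on the page"}
    return actions


for stage in Stage:
    print(stage.name, sorted(allowed_actions(stage)))
```
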
The standalone version is closing. For the date, what gets shared, and what to do when a design system can't be migrated, see the Help Center article on migrating.
5. Look through the page, and leave notes for Claude
The design system's page is where your team reviews and edits it, and where you leave usage notes that tell Claude how to use it.
The page
You can edit the overview text, token values, notes, fonts and assets right on the page. To add a theme or change a component's code, ask Claude in the conversation beside the page.
Usage notes
As you review your design system, you can leave usage notes for Claude. A note tells Claude how to use a color, a type style or a component, and when not to. For example, a note on a red might say to use it for errors and never for emphasis. Claude reads a component's note before it builds with that component.
6. How Claude uses it when it builds
For each request, Claude reads the overview first, then only the parts of your design system that the task needs.
If your organization has a default design system, Claude uses it without asking. If it has design systems but no default, Claude asks which one to use.
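
Those two steps, picking a design system and reading from it, can be sketched like this. It's a rough model, not how Claude is built. The function and part names are made up. It assumes Claude falls back to its own defaults when there's no design system at all, and it puts a component's usage note just before the component.

```python
from typing import Callable, Optional


def choose_system(
    available: list[str],
    default: Optional[str],
    ask: Callable[[list[str]], str],
) -> Optional[str]:
    """Hypothetical: pick the design system for a request."""
    if default is not None:
        return default         # use the default without asking
    if available:
        return ask(available)  # no default, so ask which one to use
    return None                # assumption: nothing to use, so Claude's own defaults


def reading_order(needed: list[str], parts_with_notes: set[str]) -> list[str]:
    """Hypothetical: the overview first, then only the parts the task needs."""
    order = ["overview"]
    for part in needed:
        if part in parts_with_notes:
            order.append(f"note for {part}")  # the note comes before the part
        order.append(part)
    return order


# Placeholder names. The lambda stands in for the person answering the question.
chosen = choose_system(["Marketing", "Product"], None, ask=lambda options: options[1])
order = reading_order(["colors", "Button"], parts_with_notes={"Button"})
print(chosen)  # Product
print(order)   # ['overview', 'colors', 'note for Button', 'Button']
```

Because the overview is read for every request, it's a good place for rules that apply everywhere.
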
7. Share it with your organization
At first, only you can use a new design system. You can share it with specific people, and an owner of your organization can share it with everyone and make it the default.
Step by step
- Try it yourself first: your design system is in your + > Design system menu as soon as it has content saved in it. Ask for an ordinary deck, and say nothing about the brand. If the deck looks like your company, the design system is working.
- Share it with the people who should review it: select Share at the top of the design system's page and invite them. It appears in their + > Design system menu under Shared with you. Give edit access to anyone who should be able to change it.
- Have an owner of your organization share it with everyone: first invite them from Share and give them Owner access. In Share, they then set the audience to Anyone at [your organization] and confirm. After that, the design system is in every teammate's menu.
- Make it the default, if you want one: once it's shared with everyone, an owner of your organization turns on Default design system in Share, or chooses Set as default next to it in Settings > Design systems. There is one default per organization, and setting a new one replaces the old.
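
The last two steps have to happen in order, and each one has its own check. This sketch models those checks. The classes, method names and people are made up for illustration and aren't a Claude API.

```python
from dataclasses import dataclass, field
from typing import Optional


@dataclass
class System:
    """Hypothetical design system with its sharing state."""
    name: str
    owner_access: set[str] = field(default_factory=set)
    shared_with_everyone: bool = False


@dataclass
class Organization:
    """Hypothetical organization with at most one default."""
    owners: set[str]
    default: Optional[str] = None

    def share_with_everyone(self, user: str, system: System) -> None:
        # Needs an organization owner who also has Owner access to the system.
        if user not in self.owners or user not in system.owner_access:
            raise PermissionError("Needs an organization owner with Owner access")
        system.shared_with_everyone = True

    def set_default(self, user: str, system: System) -> None:
        if user not in self.owners:
            raise PermissionError("Needs an organization owner")
        if not system.shared_with_everyone:
            raise ValueError("This design system can't be the default yet")
        self.default = system.name  # replaces any earlier default


org = Organization(owners={"sam"})
brand = System("Brand", owner_access={"alex"})  # alex made it
brand.owner_access.add("sam")                   # alex invites sam with Owner access
org.share_with_everyone("sam", brand)
org.set_default("sam", brand)
print(org.default)  # Brand
```
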
See all your design systems in one place
Settings > Design systems lists your own design systems, the ones shared with you and the ones shared with your organization. Manage design systems, at the foot of the + > Design system menu, opens the same page.
- The Usable by column says who can use each one, and the default carries a Default badge.
- Design systems still in standalone Claude Design carry a Standalone tag.
- You can open, share, rename or delete your own from the row menu.
Owners of Team and Enterprise organizations also see every design system shared with the organization under Organization settings > Artifacts, and can set or remove the default there.
8. Use it day to day
What your teammates see
Once a design system is shared with everyone, it's in every teammate's + > Design system menu. Once it's the default, it's already selected when they start a deck or a design.
The default doesn't replace a design system you've already picked on the same device. To use none in a conversation, clear every checkbox in the + > Design system menu. The chip under the message box then reads No design system.
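
Put together, what's selected when you start could be sketched like this. The function names are made up.

```python
from typing import Optional


def starting_selection(picked_on_device: list[str], default: Optional[str]) -> list[str]:
    """Hypothetical: what's selected when you start a deck or a design."""
    if picked_on_device:
        return list(picked_on_device)  # an earlier pick wins over the default
    return [default] if default else []


def empty_chip_label(selected: list[str]) -> Optional[str]:
    """Hypothetical: the text on the chip under the message box when nothing is selected."""
    return None if selected else "No design system"


# Placeholder design system names.
print(starting_selection([], "Brand"))          # ['Brand']
print(starting_selection(["Events"], "Brand"))  # ['Events']
print(empty_chip_label([]))                     # No design system
```
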
Keeping it current
You can update your design system in a few ways:
- Small changes: edit the page. Values, overview text and notes save as you go.
- Larger changes: ask Claude in the conversation beside the page. This is how you add a theme or change a component.
- A design system that came from code: change the code, then sync from GitHub again. Your notes and page edits are kept.
- Decks and designs you've already made: each one keeps its own copy of the design system from when it was made. Ask Claude to update it.
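
That last point is easiest to picture as a snapshot. In this sketch, a deck takes a copy when it's made, so later edits to the design system don't reach it until it's updated. The dictionaries, names and colors are placeholders, not how Claude stores your work.

```python
import copy

# Hypothetical design system with a placeholder value.
design_system = {"colors": {"primary": "#1a56db"}}

# The deck keeps its own copy from the moment it's made.
deck = {"title": "Quarterly review", "design_system": copy.deepcopy(design_system)}

# A later edit changes the design system but not the deck's copy.
design_system["colors"]["primary"] = "#1e40af"
before_update = deck["design_system"]["colors"]["primary"]

# Asking Claude to update the deck is modeled here as taking a fresh copy.
deck["design_system"] = copy.deepcopy(design_system)
after_update = deck["design_system"]["colors"]["primary"]

print(before_update)  # #1a56db
print(after_update)   # #1e40af
```
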
Troubleshooting
| What you see | What to do |
|---|---|
| The result is close to your brand but not right | Give Claude more examples of your brand. Add finished decks or product screenshots, or sync from your code. Then tell Claude exactly what to change. |
| Claude keeps misusing one color or component | Write the rule in its usage note. |
| Claude didn't use your design system | Look at the chip under the message box. If it reads No design system, select your design system in + > Design system. If your organization has no default, ask an owner of your organization to set one. |
| Your fonts were replaced by other fonts | Upload the font files in the Typography section. Claude can't use a font that is named on the page but has no file. |
| Anyone at [your organization] or Default design system is grayed out in Share | Both are for owners of your organization. Share the design system with an owner, give them Owner access, and ask them to set it. |
| "This design system can't be the default yet" | An owner of your organization shares it with everyone first, then sets the default. |
| Design system isn't in the + menu | On Team and Enterprise plans, an owner turns the template on under Organization settings > Artifacts. On Enterprise, an owner may also have limited design systems to some groups. On the Free plan, design systems aren't available. |
| A design system from claude.ai/design has a Standalone tag and isn't in the + menu | It hasn't been migrated yet. See Migrate from standalone Claude Design. |
| You can't find where to start the migration | Someone in your organization may have run it already. Check Settings > Design systems to see what came over. If design systems are off for your organization, an owner turns them on under Organization settings > Artifacts. The Help Center article on migrating covers the rest. |
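
For the font problem, you can check before you upload that every font your brand names has a file. This is a small helper you might run yourself, not part of Claude. It assumes each file name starts with the font's family name, and the font names, file names and list of extensions are placeholders.

```python
from pathlib import PurePath

# Assumption: common font file extensions. Adjust for the files you have.
FONT_EXTENSIONS = {".ttf", ".otf", ".woff", ".woff2"}


def normalize(name: str) -> str:
    """Lowercase a name and drop spaces and punctuation."""
    return "".join(ch for ch in name.lower() if ch.isalnum())


def fonts_without_files(families: list[str], files: list[str]) -> list[str]:
    """Hypothetical helper: return the font families that have no matching file."""
    stems = [
        normalize(PurePath(f).stem)
        for f in files
        if PurePath(f).suffix.lower() in FONT_EXTENSIONS
    ]
    # Assumption: a font file's name starts with its family name.
    return [
        family
        for family in families
        if not any(stem.startswith(normalize(family)) for stem in stems)
    ]


missing = fonts_without_files(
    ["Example Sans", "Example Serif"],
    ["ExampleSans-Regular.woff2", "ExampleSans-Bold.woff2", "logo.svg"],
)
print(missing)  # ['Example Serif']
```

Any family it lists still needs a file in the Typography section.
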
More resources
- Making slides and presentations with Claude and Using Claude for prototypes and UX show the design system in use.
- Collaborate with your team in Claude artifacts covers sharing and editing decks and designs.
- Visit the Help Center for more on design systems in Claude Design and migrating from standalone Claude Design. Owners can find the settings for their organization in the Artifacts admin guide.