Create and edit files with Claude to eliminate hours of busy work

Learn how Claude directly creates and edits files, including spreadsheets, documents, presentations, and PDFs, to eliminate manual work.

10 min · Claude

Too often, knowledge workers spend entire days wrestling with spreadsheets, formatting documents, and building presentations, which squeezes the interesting part (spotting opportunities and crafting the narrative) into whatever time is left.

Claude can create and work directly with your files, eliminating hours of manual busywork. This doesn't just save time; it brings Claude's analytical power straight into documents, spreadsheets, presentations, and PDFs.

This guide explores what’s possible with file creation so you can get started and then go further.

If you're using a Team or Enterprise plan, see Configuring network access for additional information about code execution and file creation security.

File creation offers a different way to work with Claude

Claude can create and work directly with the documents that drive your business, then return them to you for further edits. This means you can:

  • Build Excel models: Develop financial forecasts with working formulas, create budget trackers with automatic calculations, or analyze sales data.
  • Generate documents: Create reports, memos, technical papers, and more, then download them or export them to Google Drive in one click.
  • Perform detailed analyses: Use Claude to analyze your data, build models and forecasts, and generate data visualizations.
  • Craft PowerPoint presentations: Convert documents into slides, organize research into presentations, or transform notes into decks. From there, you can edit the deck directly to polish and finalize it.
  • Fill PDF forms: Ask Claude to fill PDF forms with your information. Just give it context on how to answer, and watch it do the work.

If you don't name a file format, Claude may make the deck or document as an artifact instead. You edit an artifact in Claude and export it when you're done.

After you’re done iterating with Claude, just open the file in Drive or hit Download to finalize and share.

File preview of a TechCorp case study in Claude, with the cursor on the Google Drive icon beside the Download button.

How this saves you time

File creation combines AI’s ability to handle massive amounts of information with the tools we actually use to do our jobs. It’s like having an assistant that can:

  1. Combine data across multiple sources: Pull information from different PDFs, websites, and spreadsheets together so you don't have to merge it by hand.
  2. Transform content between formats: Turn a text document into slides or a PDF into a spreadsheet, reorganizing the information along the way.
  3. Handle repetitive calculations or formulas: Spare you from building the same financial model structure or data analysis framework from scratch each time.
  4. Create multiple related documents: Build a report, presentation, and spreadsheet that all tell the same story with consistent data.
  5. Standardize inconsistent information: Clean up mismatched data formats, merge duplicate entries, or normalize naming conventions.
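
To make the last item concrete, here is a minimal sketch of the kind of cleanup involved. It is not Claude's actual code: the records, field names, date formats, company suffixes, and the "newest record wins" rule are all illustrative assumptions.

```python
import re
from datetime import datetime

# Assumption: hypothetical date formats and company suffixes found in the sources.
DATE_FORMATS = ("%Y-%m-%d", "%m/%d/%Y", "%d %b %Y")
SUFFIXES = {"inc", "llc", "ltd"}


def normalize_date(text):
    """Try each known format and return the date as YYYY-MM-DD."""
    for fmt in DATE_FORMATS:
        try:
            return datetime.strptime(text.strip(), fmt).date().isoformat()
        except ValueError:
            continue
    raise ValueError(f"Unrecognized date: {text!r}")


def name_key(name):
    """Strip punctuation, case, and legal suffixes so name variants match."""
    words = re.sub(r"[^\w\s]", "", name).lower().split()
    return " ".join(w for w in words if w not in SUFFIXES)


def merge_records(records):
    """Keep one record per company, preferring the most recent update."""
    merged = {}
    for rec in records:
        key = name_key(rec["name"])
        date = normalize_date(rec["updated"])
        # ISO dates sort correctly as strings, so a plain comparison works.
        if key not in merged or date > merged[key]["updated"]:
            merged[key] = {**rec, "updated": date}
    return merged


# Hypothetical sample rows with mismatched names and date formats.
records = [
    {"name": "TechCorp, Inc.", "updated": "03/15/2024", "seats": 40},
    {"name": "techcorp", "updated": "2024-06-01", "seats": 55},
    {"name": "Acme LLC", "updated": "2 Feb 2024", "seats": 12},
]
clean = merge_records(records)
print(clean)
```

Rules like "newest record wins" are judgment calls, so it helps to state yours in the prompt.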

See file creation at work

Check out the examples below for a better sense of how you might work with Claude to accelerate your document analysis and creation.

1) Creating a report from survey data

Claude reads complex datasets and produces multiple coordinated outputs that tell a consistent story. In this demo, a single CSV with hundreds of survey responses becomes three deliverables: a PowerPoint presentation with key findings and visualizations, a detailed PDF report with an executive summary and recommendations, and an Excel workbook with organized raw data and analysis tabs. Each file is professionally formatted and opens directly in Office or Google Workspace.
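
One plausible way to keep several deliverables consistent is to compute the numbers once and feed every output from that single summary. The sketch below assumes a tiny made-up survey with hypothetical columns and a 1 to 5 score, and it produces plain text and rows in place of real slides, PDFs, and workbooks.

```python
import csv
import io
from collections import defaultdict
from statistics import fmean

# Assumption: hypothetical survey data and column names.
SURVEY_CSV = """respondent,team,satisfaction
1,Sales,4
2,Sales,5
3,Support,2
4,Support,3
5,Engineering,4
"""


def summarize(csv_text):
    """Compute every figure once, so all outputs share one source of truth."""
    rows = list(csv.DictReader(io.StringIO(csv_text)))
    scores = defaultdict(list)
    for row in rows:
        scores[row["team"]].append(int(row["satisfaction"]))
    return {
        "responses": len(rows),
        "overall": round(fmean(int(r["satisfaction"]) for r in rows), 2),
        "by_team": {team: round(fmean(s), 2) for team, s in scores.items()},
    }


def slide_headline(summary):
    """Stand-in for the key finding on a slide."""
    return (f"Average satisfaction: {summary['overall']:.1f}/5 "
            f"across {summary['responses']} responses")


def report_finding(summary):
    """Stand-in for a sentence in the report's executive summary."""
    team = min(summary["by_team"], key=summary["by_team"].get)
    return (f"{team} scored lowest ({summary['by_team'][team]:.1f}) "
            f"against an average of {summary['overall']:.1f}.")


def analysis_tab(summary):
    """Stand-in for the rows of a workbook's analysis tab."""
    return [("Team", "Average")] + sorted(summary["by_team"].items())


summary = summarize(SURVEY_CSV)
print(slide_headline(summary))
print(report_finding(summary))
print(analysis_tab(summary))
```

Because no output recalculates anything on its own, the slide, report, and workbook cannot disagree about a figure.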

2) Batch editing across multiple file types

Claude understands context when making edits across different document formats. This demo shows an intelligent find-and-replace that keeps "Acme Inc." formal in legal sections while shortening it to "Acme" elsewhere, converts "Customer Success" to "Customer Experience" except in job titles, and converts euro prices to USD while leaving historical data unchanged. Your Word docs, PDFs, Excel sheets, and PowerPoints keep their original formatting and are updated in one pass.
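
The three rules from the demo can be approximated with hand-written patterns, which shows why context matters. This is a rough sketch rather than how Claude makes these edits: the section labels, job title words, and exchange rate are assumptions chosen for illustration.

```python
import re
from decimal import Decimal

# Assumption: placeholder exchange rate, not a real quote.
EUR_TO_USD = Decimal("1.10")

# Assumption: hypothetical patterns that signal a job title.
TEAM_NAME = re.compile(
    r"(?<!Head of )(?<!VP of )Customer Success(?! (?:Manager|Director|Lead))"
)
EURO_PRICE = re.compile(r"€(\d+(?:,\d{3})*(?:\.\d+)?)")


def to_usd(match):
    """Convert one matched euro amount to a formatted dollar amount."""
    amount = Decimal(match.group(1).replace(",", ""))
    return f"${amount * EUR_TO_USD:,.2f}"


def edit_block(text, section):
    """Apply each rule only where the (hypothetical) section label allows it."""
    if section != "legal":
        # Keep the period when the name ends the block; drop it otherwise.
        text = re.sub(r"Acme Inc\.(?=\s*$)", "Acme.", text)
        text = text.replace("Acme Inc.", "Acme")
    text = TEAM_NAME.sub("Customer Experience", text)
    if section != "historical":
        text = EURO_PRICE.sub(to_usd, text)
    return text


print(edit_block("Acme Inc. offers Customer Success plans from €1,200.", "body"))
print(edit_block("This agreement binds Acme Inc.", "legal"))
print(edit_block("Ask your Customer Success Manager.", "body"))
print(edit_block("In 2019 the plan cost €900.", "historical"))
```

Fixed patterns like these break on cases they don't anticipate, such as an unlisted job title or a sentence that ends in "Acme Inc." mid-paragraph, so spell out your exceptions and review the results.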

3) Building a dynamic financial model

Claude can look up real market data and build it directly into working spreadsheet models. In this demo, a property owner deciding whether to list a property as a short-term or long-term rental gets both the research and the analysis in one go. Claude finds current rental rates, occupancy trends, and local regulations online, then creates a multi-sheet model that uses these real numbers in its calculations. When you change any input, every dependent formula updates automatically. You get a financial tool and an analysis based on what's happening in the market right now.
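
The core arithmetic of such a comparison might look like the simplified sketch below. Every input name and number is a made-up placeholder rather than market data or the demo's actual model, and costs are assumed to be a flat share of revenue.

```python
from dataclasses import dataclass, replace


@dataclass(frozen=True)
class Inputs:
    # Assumption: all values are hypothetical placeholders.
    nightly_rate: float = 150.0
    occupancy: float = 0.60         # share of nights booked
    short_cost_share: float = 0.30  # cleaning, fees, utilities
    monthly_rent: float = 2000.0
    vacancy: float = 0.05           # share of the year without a tenant
    long_cost_share: float = 0.10   # management, maintenance


def short_term_net(i):
    """Annual short-term income after costs."""
    return i.nightly_rate * 365 * i.occupancy * (1 - i.short_cost_share)


def long_term_net(i):
    """Annual long-term income after costs."""
    return i.monthly_rent * 12 * (1 - i.vacancy) * (1 - i.long_cost_share)


def break_even_occupancy(i):
    """Occupancy at which both options earn the same net income."""
    return long_term_net(i) / (i.nightly_rate * 365 * (1 - i.short_cost_share))


base = Inputs()
slow_year = replace(base, occupancy=0.50)  # change one input, recompute the rest

for label, case in (("base", base), ("slow year", slow_year)):
    print(label, round(short_term_net(case)), round(long_term_net(case)))
print(f"Break-even occupancy: {break_even_occupancy(base):.1%}")
```

Keeping inputs separate from calculations is what makes a model dynamic. In a spreadsheet, the same idea means formulas that reference input cells instead of hardcoded values.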

4) Consolidating scattered inputs into spreadsheets

Claude combines information from different file types into native workbooks with live formulas and formatting. In this demo, meeting notes (a text file) and an existing tracker (a CSV) merge into a multi-sheet Excel file. Open the output directly in Excel and everything remains fully editable: change any value and watch dependent calculations update, add new data that automatically inherits formatting rules, or extend the analysis with your own additions.
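
A minimal sketch of this kind of merge, assuming a hypothetical "ACTION: task | owner | hours" line format in the notes and hypothetical tracker columns and sheet names. It uses the openpyxl library as one possible way to write the workbook, which may differ from what Claude uses.

```python
import csv
import io

# Assumption: hypothetical tracker and meeting notes.
TRACKER_CSV = """task,owner,hours
Draft brief,Ana,4
Review budget,Ben,2
"""
NOTES = """Weekly sync
ACTION: Review budget | Ben | 5
ACTION: Book venue | Ana | 1
"""


def merge_tasks(tracker_csv, notes):
    """Start from the tracker, then let the notes update or add tasks."""
    tasks = {
        row["task"]: (row["owner"], float(row["hours"]))
        for row in csv.DictReader(io.StringIO(tracker_csv))
    }
    for line in notes.splitlines():
        if line.startswith("ACTION:"):
            task, owner, hours = (p.strip() for p in line[len("ACTION:"):].split("|"))
            tasks[task] = (owner, float(hours))
    return tasks


def build_sheets(tasks):
    """Return rows per sheet; totals are formulas, not precomputed numbers."""
    task_rows = [["Task", "Owner", "Hours"]]
    task_rows += [[task, owner, hours] for task, (owner, hours) in tasks.items()]
    summary_rows = [["Owner", "Total hours"]]
    owners = sorted({owner for owner, _ in tasks.values()})
    for row_number, owner in enumerate(owners, start=2):
        # Whole-column ranges mean tasks added later are counted too.
        summary_rows.append([owner, f"=SUMIF(Tasks!B:B,A{row_number},Tasks!C:C)"])
    return {"Tasks": task_rows, "Summary": summary_rows}


def save_workbook(sheets, path):
    """Write the sheets to an .xlsx file (requires openpyxl)."""
    from openpyxl import Workbook

    workbook = Workbook()
    workbook.remove(workbook.active)  # drop the default empty sheet
    for title, rows in sheets.items():
        sheet = workbook.create_sheet(title)
        for row in rows:
            sheet.append(row)  # strings starting with "=" are stored as formulas
    workbook.save(path)


sheets = build_sheets(merge_tasks(TRACKER_CSV, NOTES))
print(sheets["Summary"])
```

Calling save_workbook(sheets, "tracker.xlsx") writes the file, and Excel calculates the totals when you open it.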

The power of Claude, working in your files

Simple file manipulation is just the beginning. The real power of file creation emerges when you combine Claude’s analytical and coding capabilities with the context of your work. This might look like:

  • Turn text into a PowerPoint: Claude can get your presentation started by summarizing your docs and turning them into slides. All you need to do is format them and add the finishing touches.
  • Redline or edit documents: Claude can leave suggestions and comments on documents, so you can work with it as you would a coworker, taking the feedback you want and skipping the rest.
  • Generate LaTeX files: Produce mathematical proofs or technical documentation with properly formatted equations.
  • Create interesting visualizations: Claude can create a GIF (like an animated graph of revenue growth based on your Excel file) and embed it in your presentations.
  • Watermark your materials: Claude can batch-add images to a range of file types, so you can upload your slides and get watermarked versions back to send to your clients.
  • Graph with matplotlib: Try asking for something like, "Plot monthly revenue for Q3 2024 using matplotlib. Add a trend line and highlight the highest month."
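
For a sense of what the matplotlib prompt could produce, here is one possible sketch. The revenue figures, colors, function names, and file name are placeholders, the trend line is assumed to be a least-squares fit, and Claude's actual output may look different.

```python
# Assumption: hypothetical Q3 2024 revenue, in thousands of dollars.
MONTHS = ["Jul", "Aug", "Sep"]
REVENUE = [120, 135, 159]


def trend_line(values):
    """Fit a least-squares line over positions 0..n-1 and return fitted values."""
    n = len(values)
    mean_x = (n - 1) / 2
    mean_y = sum(values) / n
    slope = sum((x - mean_x) * (y - mean_y) for x, y in enumerate(values)) / sum(
        (x - mean_x) ** 2 for x in range(n)
    )
    intercept = mean_y - slope * mean_x
    return [intercept + slope * x for x in range(n)]


def bar_colors(values):
    """Highlight the highest value and mute the others."""
    peak = values.index(max(values))
    return ["tab:orange" if i == peak else "tab:gray" for i in range(len(values))]


def plot_revenue(months, values, path):
    """Save a bar chart with a trend line (requires matplotlib)."""
    import matplotlib

    matplotlib.use("Agg")  # render to a file without opening a window
    import matplotlib.pyplot as plt

    fig, ax = plt.subplots()
    ax.bar(months, values, color=bar_colors(values))
    ax.plot(months, trend_line(values), color="black", linestyle="--", label="Trend")
    ax.set_title("Monthly revenue, Q3 2024")
    ax.set_ylabel("Revenue ($ thousands)")
    ax.legend()
    fig.savefig(path)
    plt.close(fig)


print(trend_line(REVENUE))  # [118.5, 138.0, 157.5]
```

Calling plot_revenue(MONTHS, REVENUE, "q3_revenue.png") saves a chart you can drop into a slide or report.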