Claude runs full tasks across your files and tools. Customizing it once means every task after that starts with your systems connected and your team's process already in place. For the quickstart, see Get started in three steps.
Level 1: Your context and tools
Connectors
Connectors plug Claude into the systems where your work already lives (Slack, Salesforce, Microsoft 365, Jira, your company's internal tools), giving it the context to understand a task and the ability to act on it. With a connector enabled, Claude can read your data and write back: update a ticket, draft a reply, post to a channel, save a file.
Add a connector for each tool you want Claude to use. Authorize it once; Claude can then use that tool in any conversation.
Instructions
Instructions are standing rules you write for how Claude should work, such as tone, formatting, which sources to check first, and conventions to follow. You set them at two levels, and your organization may add a third:
1. Instructions for Claude apply to every task you run. To edit them, open Settings and search for instructions. If a separate field named Global instructions is also listed, use that one for Cowork tasks.
2. Project instructions apply only inside that Project, on top of the ones above. Edit them on the Project's page, under Instructions.
3. Organization instructions are org-wide guidance that an owner of your organization may set on Team and Enterprise plans. They apply across your conversations, tasks, and Code, alongside your own instructions.
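One way to picture the three levels is as scopes that stack. Here is a minimal sketch of that idea, not how Claude actually combines them: the function `rules_in_scope` and all the sample rules are hypothetical, and the order of the list is an assumption that says nothing about which level wins in a conflict.

```python
from typing import Optional


def rules_in_scope(
    personal: list[str],
    projects: dict[str, list[str]],
    organization: list[str],
    project: Optional[str] = None,
) -> list[str]:
    """Hypothetical model: list the standing rules that cover one task."""
    # Assumption: this order is for display only and implies no precedence.
    rules = organization + personal
    # Project rules are added only when the task runs inside that Project.
    if project is not None:
        rules = rules + projects.get(project, [])
    return rules


# Hypothetical sample rules for each level.
ORG = ["Never paste customer data into public channels."]
PERSONAL = ["Keep replies short."]
PROJECTS = {"Launch": ["Check the launch tracker first."]}

outside = rules_in_scope(PERSONAL, PROJECTS, ORG)
inside = rules_in_scope(PERSONAL, PROJECTS, ORG, project="Launch")
print(len(outside), len(inside))  # prints 2 3
```

A task outside the Project gets the organization and personal rules; the same task inside it picks up the Project's rule as well.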
Instructions are background rules: Claude follows them on every task they cover, whatever you're working on. A Skill is for one specific kind of task, loads only when relevant, and can be shared with teammates. General rules go in Instructions; a repeatable process goes in a Skill.
Level 2: Capture your process
Skills
Skills are instruction files that tell Claude how to complete a specific task the same way each time. Use them to capture your own best practices and your team's expertise.
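To make "instruction file" concrete, here is a minimal sketch that writes one. It assumes a skill is a folder holding a SKILL.md file with `name` and `description` fields at the top, followed by the steps; check the current skills documentation for the exact format. The `write_skill` helper and the weekly-status skill are hypothetical.

```python
import json
import tempfile
from pathlib import Path


def write_skill(root: Path, name: str, description: str, steps: list[str]) -> Path:
    """Hypothetical helper: write <root>/<name>/SKILL.md and return its path."""
    folder = root / name
    folder.mkdir(parents=True, exist_ok=True)
    numbered = "\n".join(f"{i}. {step}" for i, step in enumerate(steps, start=1))
    # json.dumps quotes the description so a colon in it can't break the header.
    quoted = json.dumps(description, ensure_ascii=False)
    # Assumption: YAML frontmatter with name and description, then the steps.
    text = f"---\nname: {name}\ndescription: {quoted}\n---\n\n{numbered}\n"
    path = folder / "SKILL.md"
    path.write_text(text, encoding="utf-8")
    return path


# Write to a throwaway folder, then read the file back.
with tempfile.TemporaryDirectory() as tmp:
    skill_path = write_skill(
        Path(tmp),
        "weekly-status",  # hypothetical skill name
        "Write the weekly status update from this week's tickets.",
        ["Pull tickets closed this week.", "Group them by team.", "Draft the update."],
    )
    skill_text = skill_path.read_text(encoding="utf-8")

print(skill_text)
```

The description says what the skill is for, and the numbered steps hold the process you want repeated.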
To use a skill, name it directly (/skill-name) or describe the task in plain language. Claude can recognize when a skill applies and load it.
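The two routes can be sketched as a small lookup. This is only an illustration: it swaps in plain keyword overlap as a stand-in for Claude's own judgment about when a skill applies, and the skill names, descriptions, and `pick_skill` function are all hypothetical.

```python
import re
from typing import Optional

# Hypothetical skills, each mapped to a short description.
SKILLS = {
    "weekly-status": "write the weekly status update from tickets",
    "call-prep": "prepare a brief before a customer call",
}


def words(text: str) -> set[str]:
    """Return the lowercase words of four or more letters."""
    return set(re.findall(r"[a-z]{4,}", text.lower()))


def pick_skill(prompt: str) -> Optional[str]:
    """Hypothetical model: choose a skill by name or by description."""
    # Route 1: the prompt names the skill directly, as in /skill-name.
    if prompt.startswith("/"):
        name = prompt.split()[0][1:]
        return name if name in SKILLS else None
    # Route 2 (assumption): keyword overlap stands in for Claude's judgment.
    best = max(SKILLS, key=lambda name: len(words(prompt) & words(SKILLS[name])))
    # No shared words means no skill is loaded.
    return best if words(prompt) & words(SKILLS[best]) else None


print(pick_skill("/call-prep for Thursday"))        # prints call-prep
print(pick_skill("Draft my weekly status update"))  # prints weekly-status
print(pick_skill("Translate this paragraph"))       # prints None
```

In this model, naming a skill removes any guesswork, while the plain-language route works only as well as the skill's description.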
You can also create a skill by prompting Claude. Run through a workflow the way you normally would, and when the work is done, ask Claude to turn it into a skill.
The built-in skill-creator captures the steps, templates, and source locations so the next run is one prompt. Create your first skill.
Level 3: Bundle and share
Plugins
Plugins bundle skills and connectors so teammates have what they need to get started.
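A rough sketch of what such a bundle might hold on disk. The layout is an assumption: a manifest at .claude-plugin/plugin.json, skills under skills/, and connectors listed in .mcp.json. Confirm it against the plugin documentation before relying on it. The `build_plugin` helper, the plugin and skill names, and the example.com URL are hypothetical.

```python
import json
import tempfile
from pathlib import Path


def build_plugin(
    root: Path, name: str, skills: dict[str, str], connectors: dict[str, str]
) -> list[str]:
    """Hypothetical helper: write a plugin folder and list the files in it."""
    plugin = root / name
    # Assumption: the manifest lives in .claude-plugin/plugin.json.
    manifest = plugin / ".claude-plugin" / "plugin.json"
    manifest.parent.mkdir(parents=True)
    manifest.write_text(json.dumps({"name": name}, indent=2), encoding="utf-8")
    # Assumption: each skill gets its own folder containing a SKILL.md.
    for skill, text in skills.items():
        folder = plugin / "skills" / skill
        folder.mkdir(parents=True)
        (folder / "SKILL.md").write_text(text, encoding="utf-8")
    # Assumption: connectors are declared as remote servers in .mcp.json.
    servers = {key: {"type": "http", "url": url} for key, url in connectors.items()}
    config = json.dumps({"mcpServers": servers}, indent=2)
    (plugin / ".mcp.json").write_text(config, encoding="utf-8")
    return sorted(
        path.relative_to(plugin).as_posix()
        for path in plugin.rglob("*")
        if path.is_file()
    )


with tempfile.TemporaryDirectory() as tmp:
    files = build_plugin(
        Path(tmp),
        "team-status",  # hypothetical plugin name
        skills={"weekly-status": "Placeholder skill text.\n"},
        connectors={"tickets": "https://example.com/mcp"},  # placeholder URL
    )

print("\n".join(files))
```

Keeping the skill next to the connector it depends on is the point of the bundle: a teammate installs one thing and gets both.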
Example plugins
Anthropic publishes ready-made plugins for common roles, each pairing the connectors that role relies on with skills for its core workflows:
- Sales: HubSpot, Close, Clay, ZoomInfo, and Fireflies (plus Slack), with skills for account research, call prep, pipeline reviews, and competitive battle cards.
- Product: Atlassian (Jira and Confluence), Linear, Notion, and Slack, with skills for feedback clustering, PRD writing, sprint updates, and competitive teardowns.
- Legal: Box, Egnyte, DocuSign, Slack, and Atlassian, with skills for contract review, NDA triage, signature requests, and vendor checks.
- Operations: Jira, Asana, and Notion, with skills for vendor reviews, process documentation, change requests, and capacity planning.
Browse more plugins, ask Claude to find plugins for your role, or ask it to bundle your own connectors and skills into a custom plugin to share with your team.
Where to go from here
Most people start with connectors and Instructions, write a skill after running the same task a few times, and share it once a teammate asks how to set theirs up the same way. Plugins are how your admin distributes the org's standard set across roles.
Once you're set up, additional features can take you further:
- Scheduled tasks run a prompt at a set time, with access to everything you've connected, so a Skill you've written can run every weekday at 9am without you starting it. Ask Claude in any conversation to set one up. More on scheduled tasks.
- Artifacts are dashboards, trackers, and comparison views that stay in the sidebar between sessions. Open one any time and ask Claude to refresh it with current data from your connectors. More on artifacts.
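You don't need code to schedule a task, but a short sketch shows what "every weekday at 9am" works out to. The `next_run` function is hypothetical and not how Claude schedules tasks; it assumes weekdays mean Monday to Friday and ignores time zones and holidays.

```python
from datetime import datetime, time, timedelta


def next_run(now: datetime, at: time = time(9, 0)) -> datetime:
    """Hypothetical helper: return the next weekday run strictly after `now`."""
    candidate = datetime.combine(now.date(), at)
    # If today's slot has already arrived, start from tomorrow.
    if candidate <= now:
        candidate += timedelta(days=1)
    # Assumption: skip Saturday (5) and Sunday (6); holidays are ignored.
    while candidate.weekday() >= 5:
        candidate += timedelta(days=1)
    return candidate


# Friday at 10am: today's slot has passed, so the next run is Monday.
print(next_run(datetime(2024, 1, 5, 10, 0)))  # prints 2024-01-08 09:00:00
```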
For more on working with Claude:
- Building plugins from scratch: for when the ready-made plugins don't have what you need.