Delegating and scheduling tasks in Claude Cowork

Claude Cowork lets you delegate complete, multi-step work. You can work alongside Claude when you want to provide input, or let tasks run on a schedule while you focus on other priorities. This video shows how to prepare for a major call by pulling context from your calendar, Slack, email, and past meeting notes. It also demonstrates how to set up recurring tasks that run automatically on your preferred schedule.

4 min · Claude Cowork