Delegating your first task in Claude Cowork

Claude Cowork lets you hand off complete tasks to Claude, which works directly with the files on your computer, your connected tools, and your browser. This video walks through the basics: setting up folder access and connectors, delegating your first task, and reviewing Claude's plan before it makes changes on your machine.

4 min · Claude Cowork