Anthropic Education Report: How people check Claude's work

We asked 129 Claude Academy participants what discernment looks like when they work with Claude. Checking Claude's work usually means verifying it against something external, lack of domain expertise is the biggest barrier, and errors caught too late spur new discernment habits.

For many, learning to use AI starts with learning the tool itself. People often begin with questions like: How do I describe what I need to Claude? How do I safely give Claude the files and data it needs to do a good job? But as Claude is used for bigger and more complex tasks, a harder question surfaces: how do I know if Claude is right?

Discernment, or the ability to judge the accuracy and relevance of AI's outputs, is one of the most critical aspects of AI fluency. Yet it's hard to study directly because it can happen outside the AI tool itself.

And so, with the help of Anthropic Interviewer, we asked 129 Claude Academy participants: what does discernment look like when you’re working with Claude? People shared stories about recent work they did with Claude, including how they vetted the quality and accuracy of its output.[1]

We learned a lot, but three big themes emerged. First, "checking Claude’s work" most often meant verifying it against something external to the conversation: sources, documents, tests, other people, or another AI. Second, the biggest barrier to discernment was not time pressure but lack of domain expertise. Third, catching one of Claude’s errors too late often prompted people to adopt new and creative discernment behaviors.

These stories help us understand the habits that power users have developed so we can build our own discernment toolkits. Most respondents in this study use Claude daily for six months or longer.2 This is well above the general population, which is useful for cataloging good practice and a limitation for anything else. We make no prevalence claims beyond this sample.

Key insights

Across all of the interviews, we found three notable patterns:

  • Checking Claude’s outputs usually involves validation against external sources
  • Expertise is the biggest barrier to discernment
  • Errors that slip through the cracks can spur the adoption of creative new discernment behaviors

Checking Claude’s work against an external source of truth was the most commonly reported discernment practice

We expected "checking Claude’s work" to be described mostly as a read-through for obvious errors. However, 51% of the participants we interviewed described verifying Claude's output against something external: source documents, official docs, their own data, another person, or even another AI. Of those checkers, 10% went further and combined several independent checks. A read-through without any external validation was the minority practice, especially when the task was technical.

What "external source of truth" meant depended on the work. Coding tasks usually relied on tests. Research and analysis tasks leaned on cross-checks against sources and second opinions. Ten accounts described using a second AI to check the first one's work on nuanced knowledge-work tasks. Writing tasks leaned on domain knowledge and a peer's careful read for fit. Different work required different methods.
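
To make "checking against your own data" concrete, here is a minimal sketch of one way it could look for an analysis task: recompute each figure from the source file and list the ones that disagree with the draft. The CSV contents, the metric names, the function names, and the 1% tolerance are all hypothetical and do not come from the interviews.

```python
import csv
import io
import math

# Hypothetical source data standing in for "your own data".
SOURCE_CSV = """region,revenue
north,1200
south,800
west,500
"""


def recompute(source_csv):
    """Derive the figures directly from the source, independent of the draft."""
    rows = list(csv.DictReader(io.StringIO(source_csv)))
    total = sum(float(row["revenue"]) for row in rows)
    north = sum(float(row["revenue"]) for row in rows if row["region"] == "north")
    return {"total": total, "north_share_pct": 100 * north / total}


def mismatches(claimed, actual, rel_tol=0.01):
    """Return claimed figures that are absent from, or disagree with, the source.

    The 1% relative tolerance is an assumption that allows for rounding.
    """
    return [
        name
        for name, value in claimed.items()
        if name not in actual
        or not math.isclose(value, actual[name], rel_tol=rel_tol)
    ]


# Hypothetical figures copied out of an AI-written summary.
claimed = {"total": 2500, "north_share_pct": 52}
print(mismatches(claimed, recompute(SOURCE_CSV)))  # ['north_share_pct']
```

A share of 52% looks plausible on a read-through; only the recomputation (1200 / 2500 = 48%) exposes it.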

Expertise was the biggest barrier to discernment

AI empowers people to expand their capabilities, which means they're often doing work outside their direct area of expertise. That's where these participants found discernment challenging: it's difficult to judge an answer when you’re not sure what good looks like.

Sixty-two participants named a barrier to discernment, and lack of subject matter expertise topped the list. Some non-technical participants described Claude leading them through software development solutions where they couldn't tell good code or architecture decisions from bad ones. One learner even turned to online gardening videos to build up just enough domain knowledge to evaluate Claude's recommendations.

We had expected time pressure to top this list. For this group, though, the bottleneck was having enough subject matter expertise to evaluate the quality of the output.

Letting an error slip through changed how people work

Across all interviews, there were 18 meaningful accounts of missing an error Claude had made. Half of the people who shared such a story also told us it changed how they work today. Seeing the mistake taught them how to look for future ones.

Some of the new practices these participants adopted included:

  • Requiring Claude to quote its source text first, before offering a recommendation or analysis
  • Creating approval gates at each step of a multi-step task, rather than reviewing only at the end
  • Using multiple AI agents at once: one produces the work, others check different parts of it

These participants didn’t “check their work harder” or become experts in a new field overnight. Instead, they restructured their workflows and refined their discernment toolkits.
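
The approval-gate practice can be sketched in a few lines. The idea is that each step's output must be approved before the next step builds on it, so an error stops where it starts. The function names, the three toy steps, and the citation rule below are hypothetical; in real use the steps might be calls to Claude and the approver might be you.

```python
def run_with_gates(text, steps, approve):
    """Run steps in order, pausing for approval after each one.

    Returns (last approved text, name of the rejected step or None).
    """
    for name, step in steps:
        output = step(text)
        if not approve(name, output):
            return text, name  # stop here; later steps never see the rejected output
        text = output
    return text, None


# Hypothetical stand-ins for the stages of a multi-step task.
steps = [
    ("extract", lambda text: text + " [source: p. 4]"),
    ("shorten", lambda text: text.split(" [")[0]),  # silently drops the citation
    ("format", lambda text: text.capitalize()),
]


def has_citation(step_name, output):
    """Assumed approval rule: every intermediate output must keep its citation."""
    return "[source:" in output


result, stopped_at = run_with_gates("sales rose 8%", steps, has_citation)
print(result)      # sales rose 8% [source: p. 4]
print(stopped_at)  # shorten
```

An end-only review would show you a finished, uncited sentence. The gate tells you which step lost the citation.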

Building your discernment toolkit

The most confident discerners in this study had one thing in common: a good toolkit. As you start to use AI for more difficult and complex tasks, we highly recommend identifying a set of practices and workflows you can use to validate Claude’s work. Here are five tools to get you started.

  1. Build tests to validate the work products you create most often. If you're not a software developer, you probably don't have "tests" for each piece of work you do. But the idea transfers to any field. If you’re a content writer, create rubrics for voice, tone, and format. If you’re a lawyer, define policies and rules you can use to check generated contract language. Try this prompt to iterate with Claude and create your own validation “test” as a reusable skill that can be shared with colleagues:

I want to make a reusable check for one kind of work I produce, so I can catch problems before it goes out. Think of it as my own QA checklist.

Before you write anything, ask me four or five short questions in one round: what the work product is and who reads it; what a great version does that an okay one doesn't; how these usually go wrong, including feedback I've received or mistakes I caught late; and what I'd be most embarrassed to get wrong. If I give you an example of a good one, read it before drafting.

Then turn my answers into a check of five to eight questions I can ask of any future draft, whether I wrote it, you wrote it, or we wrote it together. Put the most important question first. Make every question specific to my work rather than general writing advice, and make sure the check helps me catch wrong facts or numbers, reasoning or claims I couldn't defend if challenged, context the reader needs that isn't on the page, and a tone that won't land with this audience. Don't add numbers, thresholds, or rules I didn't give you.

Deliver the check as a skill, not as text in the chat. The skill should accept a draft as pasted text, a file, or a doc link, run every question in order, and quote the exact lines in the draft that decide each one.

The skill's output should be a visual scorecard published as an artifact, not a text report: a verdict at the top naming the single most important fix, a one-row strip showing every question's status at a glance (pass, fail, flagged), and then one row per question with the status, the quoted line, and one concrete fix. The chat reply after a run should be two lines, the verdict and the counts. Show me the skill for review, then run it once on my example so I can see the scorecard.

  1. Let Claude help you identify opportunities for discernment before you leave the chat. Anthropic has published a discernment skill that detects complex tasks and prompts Claude to offer nudges for further validation. After testing this skill with a few enterprises, directional evidence suggests inserting pauses into your workflow increases discernment. Here's an example of what the skill put into chat after the user asked for a report on workers in the City of Philadelphia:

(An example of the discernment-nudge skill triggering after completing a report on workers in the City of Philadelphia)

You can install the discernment-nudge skill by asking Claude.

  1. Use adversarial review in Claude Code. Claude Code offers a built-in adversarial review step. This means that Claude is able to spin up a fresh subagent to review your code or work product from a new perspective. Using an agent that hasn’t been involved in constructing the output means it's more likely to catch errors or dangerous assumptions.

Use a subagent to review the rate limiter diff against PLAN.md. Check that every requirement is implemented, the listed edge cases have tests, and nothing outside the task's scope changed. Report gaps, not style preferences.

  1. Build a panel of experts. The biggest named barrier to discernment was lacking expertise in the subject at hand. Identifying people you can call for a secondary check expands your options. Knowing who you'd call for a second read in the domains outside your expertise, and reach out before you ship. Then, of course, return the favor. When a colleague brings you something in your area of expertise, your five minutes is what makes their discernment possible.

Try this prompt to work out with Claude who might help you evaluate your outputs, based on your recent email exchanges:

I want to set up a "phone a friend" check. Before I rely on a piece of work, you'll help me find the right people in my own network to judge it. Walk me through this one step at a time, and wait for my answer before moving on.

Step 1: Check whether my email is connected. If it isn't, give me step-by-step instructions to connect it, then wait until I tell you it's done. Don't guess at names.

Step 2: Ask me for the piece of work. I can upload it, paste the text, or paste a link to it. If I say it came from an earlier chat with you, search my past chats for it; if you can't, tell me how to turn on "Search and reference chats" in my settings, or ask me to paste it instead.

Step 3: Tell me in one line what it's about and what kind of expertise it would take to judge whether it's good.

Step 4: Search my email for people with that expertise: people I've gone back and forth with on this topic, people who get copied on it, people who've answered my questions about it, or who own the decision it feeds into.

Step 5: Suggest 2–4 people. For each, give a one-line reason based on what you found in my email, and a short message I could send asking them to look at it.

Prefer people who know the subject and will push back over people I simply email a lot. Don't contact anyone for me, and don't quote my emails in the suggested notes; I'll reach out myself.

  1. Ask Claude for source grounding. Checking Claude’s work against an external source was a go-to practice. You can have Claude make this work easier for you by having Claude cite the sources for each claim in the response. With those sources in hand, you can quickly check what holds up and what might require additional research on your part.

Try this prompt in your conversation after you’ve generated an output with Claude:

For each factual claim in your answer, tell me where it came from. Quote the exact passage from the source and include the link or page number. If a claim comes from your general knowledge, label it "unsourced" so I know what to check first.
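
Once each claim comes with a quote and a source, part of the follow-up can be automated: confirming that the quoted passage really appears in the named source. Here is a minimal sketch, assuming you have the sources as plain text and have copied the claims into a simple structure. The `Claim` fields, the status labels other than "unsourced", and the sample text are hypothetical.

```python
from dataclasses import dataclass


@dataclass
class Claim:
    """Hypothetical record for one claim in an AI response."""
    text: str
    quote: str = ""
    source: str = ""


def normalize(text):
    """Lowercase and collapse whitespace so line breaks don't block a match."""
    return " ".join(text.lower().split())


def triage(claim, sources):
    """Label a claim by whether its quote can be found in its named source."""
    quote = normalize(claim.quote)
    if not quote or not claim.source:
        return "unsourced"
    if claim.source not in sources:
        return "source missing"
    if quote in normalize(sources[claim.source]):
        return "quote found"
    return "quote not found"


# Hypothetical source text and claims.
sources = {"handbook": "Refunds are issued\nwithin 30 days of purchase."}
claims = [
    Claim("30-day refunds", "issued within 30 days", "handbook"),
    Claim("60-day refunds", "issued within 60 days", "handbook"),
    Claim("Most stores offer refunds"),
]
statuses = [triage(claim, sources) for claim in claims]
print(statuses)  # ['quote found', 'quote not found', 'unsourced']
```

A found quote only shows that the passage exists. Whether it actually supports the claim is still a judgment call for you.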
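
The first tool in this list, a reusable test for your own work products, can also be sketched as code for the questions that are mechanical enough to automate. This is an illustration of the idea rather than the skill the prompt produces: it runs each question in order, assigns pass, fail, or flagged, and quotes the deciding lines. The three questions, their patterns, the names, and the sample draft are assumptions.

```python
import re
from dataclasses import dataclass
from typing import Callable


@dataclass
class Check:
    """Hypothetical structure for one checklist question."""
    question: str
    violates: Callable[[str], bool]  # True when a line breaks the rule
    status: str                      # "fail" or "flagged" when any line does


def scorecard(draft, checks):
    """Return one (question, status, quoted lines) row per check, in order."""
    lines = [line.strip() for line in draft.splitlines() if line.strip()]
    rows = []
    for check in checks:
        hits = [line for line in lines if check.violates(line)]
        rows.append((check.question, check.status if hits else "pass", hits))
    return rows


# Assumed example rules, most important first.
checks = [
    Check("Does every number carry a citation?",
          lambda line: bool(re.search(r"\d", line)) and "[" not in line, "fail"),
    Check("Are there absolute claims I couldn't defend?",
          lambda line: bool(re.search(r"\b(always|never)\b", line, re.I)), "flagged"),
    Check("Are any placeholders left?",
          lambda line: "TODO" in line, "fail"),
]

draft = """Signups grew 12% in March.
Our onboarding never loses a customer.
Churn fell to 3% [Q1 report]."""

rows = scorecard(draft, checks)
for question, status, hits in rows:
    print(status, question, hits)
```

Questions about tone, reasoning, or missing context don't reduce to patterns like these, so they still need a reader, whether human or AI.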

Limitations

These insights come with important caveats:

  • Sample limitations: Academy registrants are self-selected, motivated participants who opted into getting better at working with AI; their practices likely sit above a general-population baseline. The sample (129 interviews, 94 complete) skews experienced and technical, so newer users' discernment challenges are underrepresented. These accounts should be understood as a catalog of practice in this population, not a universal benchmark, and we make no prevalence claims about AI users broadly.
  • Self-report: All data is self-reported. We prioritized the "walk me through it" accounts of real work and treated structured ratings as descriptive context. Recall of "a time something slipped through" is subject to availability bias: dramatic failures are likely overrepresented relative to more forgettable ones.
  • Coding limitations: Thematic coding was LLM-assisted. We mitigated this with exact per-theme transcript lists retained for audit, deterministic (rule-based) cross-validation of the structured module, a human review of at least 10% of every theme, and a full re-code of every affected dimension after rubric revision.
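
To illustrate what reviewing "at least 10% of every theme" involves, here is a sketch of one way such an audit sample could be drawn from per-theme transcript lists. It is not the procedure the study used: random selection, the fixed seed, the theme names, and the transcript IDs are all assumptions. Only the list sizes (18 missed-error accounts, 62 participants naming a barrier) echo figures from this report.

```python
import math
import random


def audit_sample(themes, percent=10, seed=0):
    """Pick at least `percent`% of the transcripts behind each theme.

    Random selection with a fixed seed is an assumption, chosen so the
    sample can be reproduced later.
    """
    rng = random.Random(seed)
    sample = {}
    for theme in sorted(themes):
        ids = sorted(set(themes[theme]))
        size = math.ceil(len(ids) * percent / 100)  # round up so the share never falls short
        sample[theme] = rng.sample(ids, size)
    return sample


# Hypothetical theme names and transcript IDs.
themes = {
    "missed_error": [f"T{i:03d}" for i in range(1, 19)],   # 18 transcripts
    "named_barrier": [f"T{i:03d}" for i in range(1, 63)],  # 62 transcripts
}
sample = audit_sample(themes)
print({theme: len(ids) for theme, ids in sample.items()})
# {'missed_error': 2, 'named_barrier': 7}
```

Sampling per theme, rather than across the whole corpus, guarantees that small themes also get a human look.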

Looking ahead

This study captured stories and themes from motivated power users about how they check Claude’s work. Our intent was to expand our understanding of how discernment develops and what tactics work well in practice.

In future work, we plan to run intervention studies that measure the impact of the discernment skill on organizations, and to grow the "tests for your field" idea into a shared, role-specific library of checks that everyone can adopt and contribute to.

We expect discernment to evolve as models produce increasingly polished output. With this and future studies, we aim to make that evolution visible and provide educational tools for everyone to use.

BibTeX

If you'd like to cite this post, you can use the following BibTeX entry:

@online{swanson2026aidiscernment,
author = {Kristen Swanson and Maggie Vo and Zoe Ludwig and Jeff Olson and Matt Gallivan and Erik Olesund and Rick Dakan and Joe Feller},
title = {Anthropic Education Report: How people check Claude's work},
date = {2026-09-10},
year = {2026},
url = {https://academy.claude.com/tutorials/discernment-toolkit},
}

Acknowledgements

Kristen Swanson designed the research, led the analysis, and wrote this report with feedback from Matt Gallivan, Jeff Olson, and Erik Olesund. Maggie Vo and Zoe Ludwig contributed to framework alignment, messaging, and review. The 4D Framework for AI Fluency was developed by Rick Dakan and Joe Feller in partnership with Anthropic. Mo Julapalli and Ankit Siva provided technical support. Ryan Donegan and Molly Vorwerck provided communications review and guidance.

Footnotes

  1. When researching how people describe their AI use, protecting participant privacy is paramount. Interviews were conducted by Anthropic Interviewer, a qualitative interviewer powered by Claude, under its standard consent flow; responses were not linked to a user’s Claude Academy account, course progress, or Claude.ai conversation data. No personally identifiable information appears in this analysis. Everyone who registered for an AI Fluency course in Claude Academy during the fielding window received a note in their registration email offering an optional research conversation. Participation was uncompensated and separate from course enrollment. Of the 129 participants who started an interview, 94 fully completed it, including the survey module. Open-ended accounts were analyzed from all 129 transcripts, since partial interviews frequently contained a meaningful work story, while survey figures are based on the subset who reached the survey (n=95–98 depending on item). Thematic coding ran as follows: an LLM coded the full corpus against the research questions, with the exact list of transcripts behind every theme retained for audit. The survey module was parsed deterministically. A human evaluator then reviewed at least 10% of every theme to identify coding inconsistencies. The coding rubric was edited based on that review, and every affected dimension was re-coded in full against the revised rubric. All newly coded data sets were again reviewed and analyzed by a human. This paper was fully written by a human and revised with the help of AI.
  2. From the survey module (n=95): 63 of 95 respondents reported daily use, and 62 of 95 reported six or more months of experience with AI tools. Respondents' self-rated confidence was highest for knowing when to verify (mean 3.9 on a 5-point scale) and lowest for judging completeness (3.5), with judging correctness in between (3.7). This is consistent with the findings about discernment barriers: participants broadly know when verification is called for, and the hard part is doing it outside their expertise.