Financial analysis workflows with Claude

Learn complete financial analysis workflows using a three-phase approach: retrieving data, analyzing information, and creating professional deliverables.

This article demonstrates how to use Claude for complete financial analysis workflows, from data retrieval through final deliverables. Each workflow follows a three-phase approach: retrieving data from integrated sources, analyzing the information to generate insights, and creating professional outputs for decision-making.

Understanding the Workflow Approach

The Three-Phase Process

Effective financial analysis with Claude follows the same sequence as a traditional analytical workflow: retrieve data from integrated sources, analyze it systematically, and create professional deliverables. Each phase feeds the next, so the sequence stays the same even when the analytical objective changes.

  1. Retrieve: Pull data from integrated sources such as Daloopa for SEC filings and fundamentals, S&P Global for market data, and FactSet for returns and analyst estimates. Each provider may require a separate subscription or API key. The retrieval phase establishes the factual foundation for your analysis.
  2. Analyze: Process and interpret the retrieved data to identify trends, calculate metrics, and generate insights. This phase turns raw figures into findings you can act on, such as growth rates, ratios, and peer comparisons.
  3. Create: Generate professional deliverables including investment memos, presentations, financial models, and interactive dashboards. The creation phase packages your analysis into formats suitable for decision-making and communication.

Setting Up Your Workspace

Before beginning your workflow, establish a proper workspace to maintain context and organization:

  • Create a project for your analysis
  • Upload any reference documents such as previous analyses or style guides

For detailed project setup instructions, see What are projects? The examples that follow assume you have the necessary integrations enabled and have created a project workspace.

Workflow 1: Single Company Investment Memo

Scenario Overview

This workflow demonstrates creating an investment memo for a potential equity investment using publicly available data. The example uses Microsoft as the target company, but the approach applies to any public company with sufficient data coverage. The final output is a concise investment memo suitable for investment committee review or initial screening documentation.

Phase 1: Retrieve

Begin by gathering comprehensive financial data from multiple sources. Start with fundamental data:

Using Daloopa, retrieve Microsoft's revenue, operating margins, and free cash flow for the last 12 quarters. Also pull segment revenue breakdowns for the same period.

This retrieval provides the core financial metrics needed to assess operational performance and cash generation. The segment data reveals which business units drive growth and profitability. After retrieving fundamental data, gather valuation perspectives:

Using S&P Global data, identify Microsoft's main competitors from SEC filings and retrieve their revenue growth and operating margins for comparison. Also pull Microsoft's key business relationships including major customers and strategic partners.

Combining sources provides both quantitative metrics and competitive context. Daloopa supplies the raw financial data, while S&P Global adds competitive positioning through peer comparisons and business relationship mapping.

Phase 2: Analyze

With data retrieved, move to analysis that transforms raw numbers into insights:

Analyze the trends in Microsoft's cloud segment growth versus overall company growth. Calculate the free cash flow conversion rate and compare margins to the prior year. Also compare Microsoft's revenue growth and margins against the competitors we identified to assess relative performance. Identify any notable changes in segment mix and flag any customer concentration risks from the business relationships data.

Claude processes the retrieved data to identify patterns and calculate key ratios. The analysis reveals whether cloud services are becoming a larger portion of the business, how efficiently the company converts earnings to cash, and whether profitability is improving or declining.
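
To spot-check the numbers that come back, the core calculations can be sketched as below. This is a minimal sketch, assuming free cash flow conversion means free cash flow divided by net income (one common definition; net income is not in the Phase 1 prompt, so you would request it separately) and that "prior year" means the same quarter one year earlier. The function names and all figures are hypothetical placeholders, not Microsoft data.

```python
def fcf_conversion(free_cash_flow: float, net_income: float) -> float:
    # Assumed definition: free cash flow divided by net income.
    if net_income <= 0:
        raise ValueError("conversion is not meaningful without positive net income")
    return free_cash_flow / net_income


def yoy_growth(quarterly: list[float]) -> float:
    # Latest quarter versus the same quarter a year earlier (four steps back).
    return quarterly[-1] / quarterly[-5] - 1


def yoy_margin_change_pp(margins: list[float]) -> float:
    # Margin change in percentage points, with margins given as fractions.
    return (margins[-1] - margins[-5]) * 100


def segment_share(segment: list[float], total: list[float]) -> list[float]:
    # Segment revenue as a fraction of total revenue, quarter by quarter.
    return [s / t for s, t in zip(segment, total)]


# Hypothetical placeholder figures, oldest quarter first.
cloud = [40.0, 42.0, 45.0, 47.0, 50.0]
total = [100.0, 103.0, 106.0, 108.0, 110.0]
op_margin = [0.40, 0.41, 0.41, 0.42, 0.43]

share = segment_share(cloud, total)
print(f"Cloud growth {yoy_growth(cloud):.1%} vs total {yoy_growth(total):.1%}")
print(f"Cloud share {share[0]:.1%} -> {share[-1]:.1%}")
print(f"Margin change {yoy_margin_change_pp(op_margin):+.1f} pp")
print(f"FCF conversion {fcf_conversion(30.0, 40.0):.1%}")
```

Comparing each quarter to the same quarter a year earlier keeps seasonal swings from being mistaken for a trend.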

Consider requesting additional analytical perspectives based on initial findings. If the cloud segment shows accelerating growth, you might ask Claude to analyze whether competitors are experiencing similar trends. If margins are expanding, request a comparison to peer margins to determine if this is company-specific or industry-wide.
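
One way to frame the company-specific versus industry-wide question is to compare the company's margin change to the peer median. The sketch below assumes margin changes are already expressed in percentage points; the function name, the 0.5-point tolerance, and the figures are hypothetical.

```python
from statistics import median


def attribute_margin_change(
    company_pp: float, peer_pp: list[float], tolerance_pp: float = 0.5
) -> tuple[float, str]:
    # Excess change is the part not shared with the typical peer.
    excess = company_pp - median(peer_pp)
    # The tolerance is an assumed cutoff; choose one that suits the sector.
    label = "industry-wide" if abs(excess) <= tolerance_pp else "company-specific"
    return excess, label


# Hypothetical peer margin changes, in percentage points.
peer_changes = [0.4, 0.8, 1.5]

for company_change in (3.0, 1.0):
    excess, label = attribute_margin_change(company_change, peer_changes)
    print(f"{company_change:+.1f} pp: {excess:+.1f} pp vs peers, {label}")
```

The median limits the influence of a single outlier, which matters when the peer set is small.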

Phase 3: Create

Transform your analysis into a professional investment memo:

Create a 2-page investment memo for Microsoft including: executive summary with investment recommendation, business overview with segment analysis, financial performance highlighting the trends we identified, valuation using fair value compared to current price, and key risks. Format as a Word document.

The resulting memo synthesizes all previous analysis into a structured document.
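
The valuation section compares fair value to the current price, and that gap can be quoted two ways. A minimal sketch, assuming you supply both inputs (the Phase 1 prompts request neither); the function names and prices are hypothetical.

```python
def upside(fair_value: float, price: float) -> float:
    # Gain if the price rises to fair value, measured against the price.
    return fair_value / price - 1


def discount_to_fair_value(fair_value: float, price: float) -> float:
    # The same gap, measured against fair value instead.
    return 1 - price / fair_value


# Hypothetical per-share values.
fair_value, price = 120.0, 100.0
print(f"Upside: {upside(fair_value, price):.1%}")  # Upside: 20.0%
print(f"Discount: {discount_to_fair_value(fair_value, price):.1%}")  # Discount: 16.7%
```

Because the two figures differ for the same inputs, it helps to state in the prompt which one the memo should report.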

This workflow produces a professional investment memo suitable for initial screening or committee review, created entirely from publicly available data through Claude's integrations.

Workflow 2: Competitive Analysis Presentation

Scenario Overview

This workflow creates a presentation comparing companies within a sector to identify the most attractive investment opportunity. The example analyzes SaaS companies, but the methodology applies to any sector where comparable metrics exist. The output is a presentation suitable for investment committee discussions or client meetings.

Phase 1: Retrieve

Start by gathering comparable metrics across your peer group:

Using S&P Global, retrieve market cap, P/E ratios, revenue growth, and EBITDA margins for these 3 SaaS companies: CRM, NOW, and DOCU for the last fiscal year.

This establishes the baseline comparison metrics. Market cap provides size context, P/E ratios show relative valuation, revenue growth indicates momentum, and EBITDA margins reveal operational efficiency. After establishing the snapshot view, gather trend data:

Also get their quarterly revenue for the last 8 quarters to analyze growth consistency.

The quarterly data reveals whether growth is accelerating, decelerating, or holding steady. This helps distinguish companies with sustainable growth from those experiencing temporary momentum.
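
Eight quarters of revenue yield four year-over-year growth rates, which is enough to read a direction. A minimal sketch, assuming the trend is judged by comparing the first and last of those rates; the function names, the one-point threshold, and the revenue figures are hypothetical.

```python
def yoy_series(revenue: list[float]) -> list[float]:
    # Each quarter from the fifth onward versus the same quarter a year earlier.
    return [revenue[i] / revenue[i - 4] - 1 for i in range(4, len(revenue))]


def growth_trend(revenue: list[float], threshold: float = 0.01) -> str:
    # Assumed rule: a move beyond the threshold counts as a change in direction.
    rates = yoy_series(revenue)
    change = rates[-1] - rates[0]
    if change > threshold:
        return "accelerating"
    if change < -threshold:
        return "decelerating"
    return "steady"


# Hypothetical quarterly revenue, oldest first.
revenue = [100.0, 105.0, 110.0, 120.0, 120.0, 124.0, 128.0, 136.0]
print([f"{r:.1%}" for r in yoy_series(revenue)])  # ['20.0%', '18.1%', '16.4%', '13.3%']
print(growth_trend(revenue))  # decelerating
```

In this placeholder series, revenue ends at its highest level while its growth rate falls every quarter, a pattern a single fiscal-year figure would hide.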

Phase 2: Analyze

Process the data to identify relative attractiveness:

Rank these companies by revenue growth and margin expansion. Calculate the PEG ratio for each. Identify which companies are gaining market share based on relative growth rates. Flag any companies with declining margins.
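
The calculations behind this prompt can be sketched as follows. PEG is conventionally P/E divided by the earnings growth rate in percent, and margin expansion needs a prior-period margin; the Phase 1 prompts request neither earnings growth nor prior margins, so the sketch assumes you retrieve them too. It also treats "market share" as share of the peer group's combined revenue, a simplification. The Peer class, company names, and figures are hypothetical.

```python
from dataclasses import dataclass
from typing import Optional


@dataclass
class Peer:
    # Hypothetical record holding one company's comparison inputs.
    name: str
    pe: float
    eps_growth_pct: float  # 20.0 means 20%
    revenue_prior: float
    revenue: float
    margin_prior: float
    margin: float

    @property
    def revenue_growth(self) -> float:
        return self.revenue / self.revenue_prior - 1

    @property
    def margin_change(self) -> float:
        return self.margin - self.margin_prior

    @property
    def peg(self) -> Optional[float]:
        # PEG is not meaningful when P/E or earnings growth is not positive.
        if self.pe <= 0 or self.eps_growth_pct <= 0:
            return None
        return self.pe / self.eps_growth_pct


def share_gainers(peers: list[Peer]) -> list[str]:
    # A company gains share of the group when it outgrows the group total.
    group_growth = (
        sum(p.revenue for p in peers) / sum(p.revenue_prior for p in peers) - 1
    )
    return [p.name for p in peers if p.revenue_growth > group_growth]


# Hypothetical placeholder figures.
peers = [
    Peer("A", 30.0, 20.0, 100.0, 110.0, 0.25, 0.27),
    Peer("B", 50.0, 25.0, 50.0, 62.0, 0.20, 0.24),
    Peer("C", 20.0, -5.0, 20.0, 21.0, 0.18, 0.15),
]

by_growth = [p.name for p in sorted(peers, key=lambda p: p.revenue_growth, reverse=True)]
declining = [p.name for p in peers if p.margin_change < 0]
print(by_growth)  # ['B', 'A', 'C']
print([p.peg for p in peers])  # [1.5, 2.0, None]
print(share_gainers(peers))  # ['B']
print(declining)  # ['C']
```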

Phase 3: Create

Transform the comparative analysis into a presentation:

Create a PowerPoint presentation with 6 slides: title slide, market overview with sector growth, comparative metrics table ranking all the companies, growth trajectory charts showing quarterly revenue trends, valuation comparison with P/E and PEG ratios, and investment recommendation slide highlighting the most attractive opportunity.

Workflow 3: Portfolio Performance Review

Scenario Overview

This workflow analyzes an existing portfolio to produce performance reporting for quarterly reviews. The example uses a concentrated technology portfolio, but the approach scales to any set of holdings for which data is available. The output is an interactive dashboard suitable for internal review or client reporting.

Phase 1: Retrieve

Gather performance and fundamental data for all holdings:

Using FactSet, retrieve the following for my technology holdings (MSFT, AAPL): total returns for 1-month, 3-month, YTD and 1-year periods, current price and 52-week high/low, latest quarterly revenue and earnings with year-over-year growth rates, forward P/E ratios and consensus analyst ratings, and any recent earnings surprises. These holdings represent 60% of my portfolio with initial investments made in Q1 2024.

This provides data spanning performance metrics, valuation multiples, fundamental growth indicators, and forward-looking analyst sentiment.
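
Two of these fields, total return and earnings surprise, are derived values. A minimal sketch of common definitions, assuming dividends are simply added rather than reinvested; a data provider may calculate these differently, and the function names and figures are hypothetical.

```python
def simple_total_return(start_price: float, end_price: float, dividends: float) -> float:
    # Assumption: dividends are held as cash, not reinvested.
    return (end_price - start_price + dividends) / start_price


def earnings_surprise(actual_eps: float, consensus_eps: float) -> float:
    # The absolute value keeps the sign correct when a loss was expected.
    if consensus_eps == 0:
        raise ValueError("percentage surprise is undefined for a zero consensus")
    return (actual_eps - consensus_eps) / abs(consensus_eps)


# Hypothetical per-share figures.
print(f"{simple_total_return(100.0, 108.0, 2.0):.1%}")  # 10.0%
print(f"{earnings_surprise(2.20, 2.00):+.1%}")  # +10.0%
print(f"{earnings_surprise(-0.45, -0.50):+.1%}")  # +10.0%
```

The last line shows a smaller-than-expected loss registering as a beat.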

Phase 2: Analyze

Perform portfolio-level and position-level analysis:

Calculate the weighted average portfolio return based on position sizes for each time period. Compare each holding's total return against the NASDAQ-100 index returns. Rank holdings by YTD performance and identify any laggards. Calculate which positions have beaten or missed earnings expectations in the last quarter. Assess relative valuation by comparing each stock's forward P/E to its 5-year average.

This analysis provides multiple perspectives: weighted returns show overall portfolio performance across different time horizons, benchmark comparison reveals alpha generation, earnings surprise analysis indicates execution quality, and valuation assessment identifies potential rebalancing candidates.
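
Because the holdings make up only 60% of the portfolio, their weights need rescaling before the result can be compared to a benchmark. A minimal sketch, assuming beginning-of-period weights and no trades during the period; the individual position sizes, returns, benchmark figure, P/E values, and function names are all hypothetical, and the real ones would come from you or your data provider.

```python
def weighted_return(weights: dict[str, float], returns: dict[str, float]) -> float:
    # Dividing by the total weight rescales the holdings to sum to 100%.
    total_weight = sum(weights.values())
    return sum(w * returns[name] for name, w in weights.items()) / total_weight


def pe_premium(forward_pe: float, average_pe: float) -> float:
    # Positive means the stock trades above its own historical average multiple.
    return forward_pe / average_pe - 1


# Hypothetical inputs: two holdings totaling 60% of the portfolio.
weights = {"Holding A": 0.35, "Holding B": 0.25}
ytd = {"Holding A": 0.12, "Holding B": 0.06}
benchmark_ytd = 0.08

combined = weighted_return(weights, ytd)
laggards = [name for name, r in ytd.items() if r < benchmark_ytd]
print(f"Weighted return {combined:.1%}")  # Weighted return 9.5%
print(f"Excess return {combined - benchmark_ytd:+.1%}")  # Excess return +1.5%
print(laggards)  # ['Holding B']
print(f"P/E premium {pe_premium(33.0, 30.0):+.1%}")  # P/E premium +10.0%
```

Without the rescaling, the same inputs give 5.7%, which is the holdings' contribution to the whole portfolio rather than their own return.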

Phase 3: Create

Generate an interactive dashboard for the portfolio review:

Create an interactive artifact showing: portfolio summary with weighted returns for each period and performance versus benchmark, individual position cards showing total return, consensus rating, forward P/E, and recent earnings surprise, a waterfall chart showing each position's contribution to total portfolio return, and a scatter plot comparing YTD returns against forward P/E ratios to identify value opportunities. Include drill-down capability for each holding to see detailed performance metrics.

Artifacts can be shared with other members of your organization. The interactive nature allows stakeholders to explore the data without requiring multiple static reports.
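
The waterfall chart in the dashboard rests on one calculation: each position contributes its weight times its return, and each bar starts where the previous one ended. A minimal sketch of the data behind such a chart, assuming a single period and beginning-of-period weights that sum to 100%; the function name and figures are hypothetical.

```python
def waterfall_bars(
    weights: dict[str, float], returns: dict[str, float]
) -> list[tuple[str, float, float]]:
    # Each bar is (label, start, end), stacked on the running total.
    bars = []
    running = 0.0
    for name, weight in weights.items():
        contribution = weight * returns[name]
        bars.append((name, running, running + contribution))
        running += contribution
    # The final bar runs from zero to the sum of all contributions.
    bars.append(("Total", 0.0, running))
    return bars


# Hypothetical weights and single-period returns.
bars = waterfall_bars(
    {"Holding A": 0.6, "Holding B": 0.4},
    {"Holding A": 0.10, "Holding B": -0.05},
)
for label, start, end in bars:
    print(f"{label}: {start:.1%} -> {end:.1%}")
# Holding A: 0.0% -> 6.0%
# Holding B: 6.0% -> 4.0%
# Total: 0.0% -> 4.0%
```

A quick check on the finished dashboard is that the final bar matches the weighted return in the portfolio summary.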

Next Steps

  • Review integration guides to understand data availability for your specific use cases.
  • See Prompting Strategies for Financial Analysis for techniques to optimize your workflows.
  • Test workflows with smaller datasets before scaling to full analyses.
  • Save successful prompt sequences as templates for recurring analyses.