Find funders and report on grants with Claude for Nonprofits

Create a voice guide and a map of where your records are kept, then follow a nonprofit as it finds funders and drafts a grant report. In each step, you ask Claude for research or a first draft based on your organization's documents, then review it before you use it.

10 min · Claude Cowork

The last few months of the year are a busy time for fundraising. You may have grant deadlines coming up, with your year-end appeal close behind. At many nonprofits, the person running the programs is also the one raising the money and writing every letter, proposal, and report. Claude can handle the first pass of that work:

  • Finding funders that give to your cause
  • Checking their eligibility requirements
  • Pulling figures from past proposals into a new draft
  • Choosing a story for your appeal
  • Comparing your outcomes and spending with your award letter

You describe the task and share your organization's documents. Claude prepares a draft, cites its sources, and tells you what's missing. Then you review the draft before you use it.

The tutorial below covers what to set up first, then breaks down two of the fundraising skills: finding funders who fit, and showing funders what their grant made possible. The example follows Kofi Mensah, the development director at Maple Hollow After-School Project, a fictional nonprofit with a reading program. All people, data, documents, and figures are fictional.

Set up once

Start by having Claude create a map of where your records are kept and a voice guide for your organization's writing style. Every other skill in the plugin uses both.

1. A map of where your data lives

Your records are probably kept in several places: donor and gift records in a donor database, grant files on a shared drive, budgets somewhere else. Claude creates a map that lists each kind of record and where you keep it, so it knows where to look in future tasks.

In this setup, Kofi asks Claude to map where Maple Hollow keeps its records, using the /where-things-live skill.

Here is what the skill is built to do:

  • Claude asks you where you keep each kind of record.
  • Claude saves the name of the tool or place where each record is kept, without saving any details from your records.
  • Claude shows you the whole map in the chat, then confirms it's saved to memory.
  • From then on, the other skills check the map before they ask you where a record is kept.

Now Kofi has a map of where Maple Hollow keeps each kind of record.
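
If it helps to picture what the map holds, here is a minimal sketch in Python. It pairs each kind of record with the name of a place, stores nothing from the records themselves, and falls back to a question when a location is unknown. The layout and the names record_map and where_is are hypothetical; the skill may store its map differently.

```python
# Assumption: this layout is illustrative, not the skill's actual format.
# Only the name of each place is stored, never details from the records.
record_map = {
    "donor and gift records": "donor database",
    "grant files": "shared drive",
    "budgets": None,  # location not known yet
}


def where_is(kind, records=record_map):
    """Hypothetical helper: return the saved location, or a question to ask."""
    location = records.get(kind)
    if location is None:
        return f"Where do you keep {kind}?"
    return location


print(where_is("grant files"))  # shared drive
print(where_is("budgets"))      # Where do you keep budgets?
```

Once you fill in a blank entry, the question for that record goes away.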

Before you act:

  • Review the entire map when Claude shows it to you, and correct any location that's wrong.
  • If you aren't sure where a record is kept, say so. Claude offers to look in your connected tools. You can come back and update the map once you find it.
  • Connect the tools on your map wherever a connector is available. The map tells Claude where a record is kept, and the connector lets Claude open it.

What you need:

  • Memory turned on, and a task that runs in the cloud. The skill also runs without memory, but the map isn't saved for later chats.
  • No documents required
  • A general sense of where your team keeps each kind of record

Try it:

I want to stop explaining where our records are in every chat. Can you ask me about each kind of record and put my answers in a map? Show me the map before you save it.

2. A voice guide

Your organization has a unique voice: its writing style and tone, what it calls the people it serves, and how it asks for support. A voice guide codifies that voice in writing so every draft sounds like your organization, whoever writes it.

In this setup, Kofi asks Claude to make a voice guide for Maple Hollow from three of its past letters, using the /org-voice-guide skill.

Here is what the skill is built to do:

  • Claude looks for an existing voice guide first. If there isn't one, Claude builds a guide from your organization's existing materials and asks you questions to fill in the rest.
  • Claude marks which guidelines are its own suggestions.
  • Claude writes a short sample in your organization's voice and saves the guide once you confirm the sample sounds right.
  • Claude offers to share the finished guide with your team and add it to your map, so the other skills can use your organization's voice for future drafts.

Now Kofi has a short voice guide for Maple Hollow that Claude can use in later drafts.

Before you act:

  • Read the sample out loud. If part of it doesn't sound like your organization, tell Claude which part and what to change before you approve the guide.
  • Check that your examples cover each audience you write to, such as donors, funders, and the people you serve. That's how Claude learns your organization's voice for each one.

What you need:

  • Your organization's voice or style guide, if it has one
  • Three to five examples of your organization's materials, like newsletters, website pages, grant applications, or donor letters. Claude can find them in your connected tools, or you can attach them to your message.

Try it:

Can you learn how we write, so your drafts sound like us? Use [the materials you chose]. Show me the guide and a sample so I can check it sounds right.

Find funders who fit

One of the most time-consuming parts of applying for grants is figuring out which funders to approach. You're looking for funders that give to your cause, in your area, to organizations your size. You also have to keep track of who already funds you.

In this section, Kofi asks Claude to find funders for one of Maple Hollow's programs, using the /funder-and-grant-research skill.

Here is what the skill is built to do:

  • Claude reviews your documents before it asks you any questions.
  • Claude finds foundations, companies, agencies, and individual donors that give to causes like yours.
  • Claude finds open grants you can apply for, and cites each funder's website for its eligibility requirements and deadline.
  • Claude tells you when it can't confirm a deadline or a grant amount.

Now Kofi has a short list of prospective funders for Maple Hollow's reading program, with the strongest fit first.
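
The reasoning behind a list like this can be sketched in a few lines: skip current funders, rank the rest by fit, and flag any deadline that isn't confirmed. This sketch assumes a simple score of one point each for cause, area, and organization size, which is not necessarily how Claude ranks funders. Funder A, Funder B, the field names, and the shortlist function are hypothetical.

```python
# Assumption: hypothetical prospects and a simple three-point fit score.
prospects = [
    {"name": "Funder A", "cause": True, "area": False, "size": True,
     "deadline_confirmed": True},
    {"name": "Maple County Community Foundation", "cause": True, "area": True,
     "size": True, "deadline_confirmed": True},
    {"name": "Funder B", "cause": True, "area": True, "size": True,
     "deadline_confirmed": False},
]
current_funders = ["Maple County Community Foundation"]


def shortlist(prospects, current_funders):
    """Hypothetical helper: return (name, fit, note) rows, strongest fit first."""
    current = {name.casefold() for name in current_funders}
    rows = []
    for p in prospects:
        if p["name"].casefold() in current:
            continue  # already funds us
        fit = sum(p[key] for key in ("cause", "area", "size"))
        note = "" if p["deadline_confirmed"] else "deadline not confirmed"
        rows.append((p["name"], fit, note))
    return sorted(rows, key=lambda row: row[1], reverse=True)


for row in shortlist(prospects, current_funders):
    print(row)
# ('Funder B', 3, 'deadline not confirmed')
# ('Funder A', 2, '')
```

In this example the strongest fit is also the one with an unconfirmed deadline, so a high rank doesn't replace checking the funder's website.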

Before you act:

  • Follow the source link for each funder and make sure Claude's summary matches the funder's website. Remove any funder that doesn't match.
  • Confirm each deadline on the funder's website before you plan around it, because deadlines and priorities change.
  • Review any details Claude couldn't confirm, and ask the funder about any that aren't on its website.

What you need:

  • A description of the program you're raising money for
  • The types of funders or funding opportunities you're looking for
  • Your list of current funders

Try it:

Can you find funders that fit [program name], and skip anyone who already funds us? I want a short list so I can decide who to approach first.

Show funders what their grant made possible

You've put a funder's grant to work in your programs. Now it's time to show the funder the results: how your outcomes and spending compare with the goals and budget in your award letter.

Maple Hollow has a report due to the Maple County Community Foundation, which funds its reading program. In this section, Kofi asks Claude to draft that report, using the /grant-reporting skill.

Here is what the skill is built to do:

  • Claude reports your outcomes against each goal in your award letter and your spending against each budget line.
  • Claude takes each figure from your documents, cites the source, and shows its work for any figure it calculated.
  • If the report needs a figure or an explanation that isn't in your documents, Claude adds a placeholder in brackets.
  • Claude asks you for what your documents can't explain, like why a result came in under the goal.

Now Kofi has a draft report that follows the Foundation's form, with a source for every figure. Next, Kofi will add the missing figure and the explanations, then submit the report.
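
The budget part of a report comes down to one subtraction per line: amount spent minus amount budgeted. Here is a minimal sketch of that comparison, with the arithmetic shown and a bracketed placeholder wherever a figure or an explanation is missing. The budget lines, the amounts, the placeholder wording, and the compare function are all hypothetical.

```python
# Assumption: made-up budget lines and whole-dollar amounts.
budget = {"Tutors": 12000, "Books": 3000, "Snacks": 1000}
spent = {"Tutors": 12600, "Books": 2800}  # no figure for Snacks yet


def compare(budget, spent):
    """Hypothetical helper: one report line per budget line, with work shown."""
    lines = []
    for item, planned in budget.items():
        actual = spent.get(item)
        if actual is None:
            # Mark the gap instead of guessing a number.
            lines.append(f"{item}: [missing figure] spent, ${planned:,} budgeted")
            continue
        diff = actual - planned
        line = f"{item}: ${actual:,} spent - ${planned:,} budgeted = {diff:+,}"
        if diff > 0:
            line += " [explain overage]"  # the reason has to come from you
        lines.append(line)
    return lines


for line in compare(budget, spent):
    print(line)
# Tutors: $12,600 spent - $12,000 budgeted = +600 [explain overage]
# Books: $2,800 spent - $3,000 budgeted = -200
# Snacks: [missing figure] spent, $1,000 budgeted
```

The same pattern works for outcomes: subtract each goal in the award letter from the result you reported.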

Before you act:

  • Make sure the figures in the draft match your program and financial records.
  • Wherever the draft has a placeholder, add the missing figure or write the explanation yourself.
  • If a result fell short or a budget line ran over, talk to your program officer before you submit the report.

What you need:

  • The funder's report form or template
  • Your award letter or grant agreement
  • Your outcomes for the reporting period
  • Your spending by budget line

Try it:

We owe [funder] a report on our grant. Can you draft it using their form, show the source of every figure, and leave a placeholder where a number is missing? I'll write the reason for any line where we spent more than we planned.

Work with Claude on other fundraising tasks

The fundraising skills also cover these tasks. To start one, describe the task and share your documents.

  • Check your fit for a grant (/funder-and-grant-research). Before you put time into an application, it helps to know whether your organization meets the funder's requirements. Share the request for proposals and documents that describe your organization, and Claude rates each requirement "Met", "Not met", or "Can't tell yet". For each requirement rated "Can't tell yet", share what's missing and ask Claude to check again.
  • Write a letter of inquiry or a proposal (/grant-proposal-writing). Share the funder's application guidelines, one or two past proposals, and your latest outcomes report, and Claude bases the draft on them. Make sure every figure matches the source Claude cites, because Claude can make mistakes.
  • Prepare for a funder call, then follow up (/donor-and-funder-relations). Tell Claude who the call is with and what you want from it, and Claude prepares a brief from your records and public sources. Ask Claude to tell you what it couldn't find, and track down those details before the call. After the call, share your notes, and Claude writes them up and drafts the thank-you note.
  • Thank your donors (/donor-and-funder-relations). Share this year's gift records, and Claude writes each thank-you letter with the amount, date, and purpose of the donor's gift, then lists the letters that need a closer look. Read those first.
  • Draft your year-end appeal (/donor-and-funder-relations). Share your gift records and one story from your program, with permission from the person in it, and Claude bases the appeal on them. Check the appeal for any figure or story you didn't give Claude. If Claude can't cite a source for it, cut it.
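
The grant fit check uses three ratings rather than two. A minimal sketch of that idea, assuming made-up requirements, made-up facts about the organization, and a hypothetical rate function:

```python
def rate(value, passes):
    """Hypothetical helper: rate one requirement from one known (or missing) fact."""
    if value is None:
        return "Can't tell yet"  # nothing in the documents answers this
    return "Met" if passes(value) else "Not met"


# Assumption: these requirements and facts are invented for illustration.
facts = {"years_operating": 6, "annual_budget": 800_000, "has_audit": None}
requirements = {
    "years_operating": lambda years: years >= 3,
    "annual_budget": lambda dollars: dollars <= 500_000,
    "has_audit": lambda done: done,
}

ratings = {key: rate(facts.get(key), test) for key, test in requirements.items()}
for key, rating in ratings.items():
    print(f"{key}: {rating}")
# years_operating: Met
# annual_budget: Not met
# has_audit: Can't tell yet
```

Supplying the missing fact and checking again turns "Can't tell yet" into one of the other two ratings.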

Keep the review habit

Claude can take a draft up to the point of sending. Before you send it, ask these three questions:

  • Is each claim sourced? Every figure and claim should have a source you can check.
  • Is each gap marked? Look for a bracketed placeholder wherever a figure, name, or date is missing.
  • Is any fact stated that you didn't provide? If so, ask Claude for the source.

Then decide whether to use the draft, revise it, or start over.

You can review a board update, a job posting, or any other draft the same way.
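
Part of that review is mechanical. This rough sketch lists the bracketed placeholders in a draft and any number that doesn't appear in your source text. It assumes plain-text files, only matches digits, and can't judge whether a claim is true, so it supports a careful read and doesn't replace one. The sample text and function names are hypothetical.

```python
import re

PLACEHOLDER = re.compile(r"\[[^\]]+\]")             # e.g. [missing figure]
NUMBER = re.compile(r"\d+(?:,\d{3})*(?:\.\d+)?")    # e.g. 140, 1,200, 3.5


def placeholders(draft):
    """Hypothetical helper: list every bracketed gap in the draft."""
    return PLACEHOLDER.findall(draft)


def unsourced_numbers(draft, source):
    """Hypothetical helper: list numbers in the draft that the source lacks."""
    known = set(NUMBER.findall(source))
    return [n for n in NUMBER.findall(draft) if n not in known]


# Assumption: invented sample text.
source = "Enrollment: 140 students"
draft = ("We served 140 students, and [missing figure] met the reading goal. "
         "Attendance rose 12%.")

print(placeholders(draft))               # ['[missing figure]']
print(unsourced_numbers(draft, source))  # ['12']
```

A flagged number may be a calculated figure rather than an error. Either way, ask Claude for the source.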
