Get reliable JSON output from Claude

Tell Claude exactly what JSON you need, and check that Claude finished writing it.

8 min · Claude Platform

When you ask for JSON in a prompt, Claude might use different field names from one reply to the next. But your app needs the same fields every time.

For example, a company that manages apartments has an app where tenants report problems. A tenant writes, "I'm in apartment 4B, and the pipe under my kitchen sink is leaking." The app asks Claude to turn the tenant's message into a repair ticket:

```json
{
  "unit": "4B",
  "trade": "plumbing",
  "urgent": true,
  "summary": "The pipe under the kitchen sink is leaking."
}
```

The app then reads the ticket and sends a plumber to apartment 4B. To help each tenant, the app needs these four fields in every ticket.
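
Here's a minimal sketch of what goes wrong when one field name changes. The missing_fields helper and the sample reply are hypothetical, made up for this example.

```python
import json

# The four fields that the repair app reads from every ticket.
REQUIRED_FIELDS = {"unit", "trade", "urgent", "summary"}


def missing_fields(reply):
    """Hypothetical helper: list the required fields that a JSON reply lacks."""
    return sorted(REQUIRED_FIELDS - set(json.loads(reply)))


# Made-up reply: valid JSON, but it says "apartment" instead of "unit".
reply = (
    '{"apartment": "4B", "trade": "plumbing", '
    '"urgent": true, "summary": "Leaking pipe."}'
)
print(missing_fields(reply))  # ['unit']
```

The reply is valid JSON, but an app that looks for unit can't tell where to send the plumber.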

To get the same fields every time, list the fields in a JSON schema, and send the schema with your request. Then check that Claude finished the reply.

Write a JSON schema

A JSON schema lists the fields that you want from Claude and the type of value that goes in each field, such as text or a number. Include only the fields that your app needs, because extra fields make Claude's replies slower and more expensive.

For example, the repair app needs four fields in each ticket:

  • unit: the apartment that needs a repair
  • trade: the kind of worker to send
  • urgent: whether the worker needs to come right away
  • summary: a short description of the problem

Here's the JSON schema for a repair ticket:

```python
TICKET_SCHEMA = {
    "type": "object",
    "properties": {
        "unit": {"type": "string"},
        "trade": {
            "type": "string",
            "enum": ["plumbing", "electrical", "heating", "other"],
        },
        "urgent": {"type": "boolean"},
        "summary": {"type": "string"},
    },
    "required": ["unit", "trade", "urgent", "summary"],
    "additionalProperties": False,
}
```

The schema has three main parts:

  • properties lists each field and its type. For example, urgent is a Boolean, so the value is always true or false. For trade, the enum list gives the values that Claude can choose from. Claude might change a value's capitalization, so your app should ignore capitalization when it reads the value.
  • required lists the fields that every ticket must include.
  • additionalProperties is set to False so that Claude doesn't add other fields. The API requires this setting.
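
One simple way to ignore capitalization is to lowercase the value before you compare it. This sketch assumes a hypothetical helper called read_trade and reuses the enum values from the schema.

```python
# The same values as the enum list in the schema.
TRADES = ["plumbing", "electrical", "heating", "other"]


def read_trade(ticket):
    """Hypothetical helper: return the ticket's trade in lowercase."""
    trade = ticket["trade"].lower()  # "Plumbing" becomes "plumbing"
    if trade not in TRADES:
        raise ValueError(f"Unknown trade: {ticket['trade']}")
    return trade


print(read_trade({"trade": "Plumbing"}))  # plumbing
```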

Send the schema with your request

To send your JSON schema to Claude, add the schema to output_config in your request. With Claude Opus 5, the finished reply then follows the schema. This feature of the Claude API is called structured outputs.

For example, here's how the repair app sends Claude a tenant's message and the schema:

```python
import anthropic

client = anthropic.Anthropic()  # reads your key from ANTHROPIC_API_KEY


def ask_claude(message, max_tokens):
    """Ask Claude to turn a tenant's message into a repair ticket."""
    return client.messages.create(
        model="claude-opus-5",
        max_tokens=max_tokens,
        messages=[{
            "role": "user",
            "content": f"Write a repair ticket for this message: {message}",
        }],
        output_config={  # send the schema
            "format": {"type": "json_schema", "schema": TICKET_SCHEMA}
        },
    )
```

The prompt doesn't need to list the fields, because the schema already does.

Quick check

A calendar app asks Claude to find the name and date of an event in an email. The app needs fields called name and date, but Claude sometimes calls the first field title. How can the app's developers get the same fields every time?
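
One way to answer: write a schema that requires name and date, and send it in output_config. Here's a minimal sketch. The names EVENT_SCHEMA and OUTPUT_CONFIG are hypothetical, and storing the date as text is an assumption.

```python
# Hypothetical schema for the calendar app.
EVENT_SCHEMA = {
    "type": "object",
    "properties": {
        "name": {"type": "string"},
        "date": {"type": "string"},  # assumption: the date is stored as text
    },
    "required": ["name", "date"],
    "additionalProperties": False,  # rules out extra fields such as "title"
}

# Pass this value as output_config in the request.
OUTPUT_CONFIG = {"format": {"type": "json_schema", "schema": EVENT_SCHEMA}}
```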

Check that Claude finished the reply

Even with a JSON schema, Claude might stop before the JSON is complete. And on models later than Claude 5.5, the reply might not follow the schema. Before your app uses the JSON, check stop_reason in the API response. The stop_reason value tells you why Claude stopped, so your app can catch both problems:

| stop_reason | What it means | What to do |
| --- | --- | --- |
| end_turn | Claude finished the reply | Use the JSON |
| max_tokens | Claude reached the max_tokens limit in your request | Try again with a higher limit |
| refusal | Claude declined to reply | Have a person handle the request |
| schema_enforcement_failed | Claude's reply didn't follow the schema | Try again once, or have a person handle the request |
| Any other value | Claude stopped for another reason | Don't use the JSON |
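
The table can be sketched as one small function. The stop_reason values are copied from the table, so check them against the API reference for your model. The next_step helper and its action names are hypothetical, and allowing only one retry is an assumption.

```python
def next_step(stop_reason, already_retried=False):
    """Hypothetical helper: choose what to do with a reply."""
    if stop_reason == "end_turn":
        return "use_json"
    # Assumption: the app retries once, then hands the request to a person.
    if stop_reason == "max_tokens" and not already_retried:
        return "retry_with_higher_limit"
    if stop_reason == "schema_enforcement_failed" and not already_retried:
        return "retry"
    # Refusals, failed retries, and unknown values all end up here.
    return "ask_a_person"


print(next_step("max_tokens"))  # retry_with_higher_limit
print(next_step("max_tokens", already_retried=True))  # ask_a_person
```

Only end_turn leads to using the JSON, so a value that your app has never seen is handled safely by default.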

The max_tokens value in your request limits how many tokens Claude can use to think and write. For example, if Claude reaches the limit in the middle of a repair ticket, the ticket gets cut off:

```plaintext
{
  "unit": "4B",
  "trade": "plumbing",
  "urgent": true,
  "summary": "The pipe under the
```

The API doesn't return an error when a reply gets cut off, so your app needs to check stop_reason every time. Here's how the repair app checks:

```python
import json


# send_worker and send_to_manager are the repair app's own functions.
def handle_message(message):
    """Send a worker for a finished ticket, or pass the message to a person."""
    response = ask_claude(message, max_tokens=4000)
    if response.stop_reason == "max_tokens":  # cut off, so try again
        response = ask_claude(message, max_tokens=16000)

    if response.stop_reason == "end_turn":  # finished, so use the JSON
        # The JSON is in the text block of the response.
        text = next(b.text for b in response.content if b.type == "text")
        send_worker(json.loads(text))
    else:  # anything else, so ask a person
        send_to_manager(message)
```

If Claude finished the ticket, the app sends a worker. If the ticket is cut off twice or Claude stops for any other reason, the app sends the tenant's message to the building's manager.
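
Without the stop_reason check, a cut-off ticket would go straight to json.loads. This small sketch shows what would happen, using a hypothetical helper called is_valid_json.

```python
import json


def is_valid_json(text):
    """Hypothetical helper: return True if the text parses as JSON."""
    try:
        json.loads(text)
    except json.JSONDecodeError:  # raised for incomplete or malformed JSON
        return False
    return True


# The cut-off ticket: the last string and the object are never closed.
cut_off = (
    '{"unit": "4B", "trade": "plumbing", '
    '"urgent": true, "summary": "The pipe under the'
)
print(is_valid_json(cut_off))  # False
```

A parse error only tells you that the JSON is broken. The stop_reason value tells you why, so your app knows whether a higher limit would help.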

The handle_message function doesn't handle API errors, such as a rate limit error. In your own app, handle those errors too, so that no message gets lost.
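
Here's one minimal way to do that: catch the error and pass the message to a fallback. All of the names in this sketch are hypothetical, and ApiError is a stand-in so that the example runs without the SDK.

```python
class ApiError(Exception):
    """Hypothetical stand-in for the SDK's API error class."""


def handle_safely(message, handle, fallback):
    """Hypothetical wrapper: return True if handle succeeded, else False."""
    try:
        handle(message)
    except ApiError:
        fallback(message)  # keep the message so that a person can see it
        return False
    return True


def rate_limited(message):
    """Fake handler that always fails, as if the API were rate limiting."""
    raise ApiError("rate limit")


manager_inbox = []
handle_safely("Leak in 4B", rate_limited, manager_inbox.append)
print(manager_inbox)  # ['Leak in 4B']
```

In the repair app, you would catch anthropic.APIError instead of the stand-in, and pass handle_message and send_to_manager as the two functions.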

A finished ticket can still have a wrong detail, such as the wrong apartment. So before the app sends a worker, it should check that the tenant lives in the apartment on the ticket.
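
That check might look like this sketch. It assumes that the app knows which tenant sent the message and keeps its own record of who lives where. The tenant IDs, TENANT_UNITS, and unit_matches are hypothetical.

```python
# Hypothetical records; a real app would likely look these up in a database.
TENANT_UNITS = {"tenant-1": "4B", "tenant-2": "2A"}


def unit_matches(tenant_id, ticket):
    """Hypothetical helper: check the ticket's unit against the records."""
    expected = TENANT_UNITS.get(tenant_id)
    if expected is None:  # unknown tenant, so don't trust the ticket
        return False
    # Ignore extra spaces and capitalization, so " 4b" matches "4B".
    return ticket["unit"].strip().upper() == expected.upper()


print(unit_matches("tenant-1", {"unit": "4b"}))  # True
print(unit_matches("tenant-2", {"unit": "4B"}))  # False
```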

Try it in your own app

Choose a request in your own app that needs JSON from Claude. Then follow these steps:

  1. Write a JSON schema with the fields that your app needs.
  2. Add the schema to output_config in your request.
  3. Check stop_reason before your app uses the JSON. If the reply was cut off, try again with a higher limit.
  4. Test your code by setting max_tokens to 20 in your first request. Claude's reply should get cut off, and then your app should try again.
  5. Change max_tokens back to its original value.
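
You can also rehearse step 4 without calling the API. This sketch swaps in fake responses that have only the fields the app reads. The names fake_response, fake_ask, and get_ticket are hypothetical, and so is the text of the fake replies.

```python
import json
from types import SimpleNamespace


def fake_response(stop_reason, text):
    """Hypothetical stand-in with only stop_reason and one text block."""
    block = SimpleNamespace(type="text", text=text)
    return SimpleNamespace(stop_reason=stop_reason, content=[block])


def get_ticket(message, ask):
    """Return the parsed ticket, or None if a person should step in."""
    response = ask(message, max_tokens=20)  # low on purpose, as in step 4
    if response.stop_reason == "max_tokens":
        response = ask(message, max_tokens=16000)
    if response.stop_reason != "end_turn":
        return None
    text = next(b.text for b in response.content if b.type == "text")
    return json.loads(text)


limits = []  # records the max_tokens value of each request


def fake_ask(message, max_tokens):
    """Fake request: cut off at a low limit, finished at a higher one."""
    limits.append(max_tokens)
    if max_tokens <= 20:
        return fake_response("max_tokens", '{"unit": "4B", "tr')
    ticket = {"unit": "4B", "trade": "plumbing", "urgent": True, "summary": message}
    return fake_response("end_turn", json.dumps(ticket))


ticket = get_ticket("Leaking pipe.", fake_ask)
print(limits)  # [20, 16000]
print(ticket["unit"])  # 4B
```

Fake responses test only your retry logic, so still run step 4 against the real API.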