Claude Cowork takes on whole tasks across your files and connected tools to deliver finished work. It reads from your folders and the services you connect, does the work over many steps, and saves the result where you can open it.
1. Open Claude
Open the Claude desktop app or claude.ai and sign in. If your home page has a Cowork tab, select it; otherwise, start a new conversation. Use the desktop app when the work involves files on your computer.
2. Run /setup-claude for a guided setup
In a new conversation, type /setup-claude and press Enter.
Claude walks you through setup in the conversation: pick your role, install a plugin matched to it, and connect the tools that plugin uses, such as Slack, Google Workspace or Microsoft 365, and any other systems your role depends on. New users will also see a Set up Cowork banner that starts the same flow, and you can run the /setup-claude skill again anytime you want to revisit setup.
A plugin packages the skills, connectors, and slash commands for a role, so finishing setup leaves you with a starting point for real work, not an empty session. You can browse all plugins in Cowork or add more connectors from Customize in the sidebar.
3. Give Claude Cowork a place to work
Select Work in a folder in the chat bar to pick the location where Claude reads context and saves finished work.
With a working location set, Cowork finds what's relevant on its own and writes the result there as a real file you can open, share, or keep editing. The location can be:
- A folder on your computer (in the desktop app): Cowork reads what's there and saves new files alongside it. Scope it to one piece of work, or point it at a broader directory that several tasks share.
- A Project: it keeps its own files, instructions, and memory across sessions. Create one from Projects in the sidebar.
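If you want a folder scoped to one piece of work, you can gather the relevant files into it before you select it. Here is a minimal sketch of one way to do that, assuming the inputs are PDFs and Markdown files. It uses only the Python standard library and is not part of Cowork; the make_work_folder helper, the file types, and all file and folder names are hypothetical.

```python
import shutil
import tempfile
from pathlib import Path


# Hypothetical helper, not a Cowork feature. The default suffixes are an assumption.
def make_work_folder(source, dest, suffixes=(".pdf", ".md")):
    """Copy matching top-level files from source into dest and return their names."""
    dest.mkdir(parents=True, exist_ok=True)
    copied = []
    for path in sorted(source.iterdir()):
        if path.is_file() and path.suffix.lower() in suffixes:
            shutil.copy2(path, dest / path.name)  # copy, so the originals stay in place
            copied.append(path.name)
    return copied


# Demo in a temporary directory with hypothetical file names.
with tempfile.TemporaryDirectory() as tmp:
    research = Path(tmp) / "research"
    research.mkdir()
    for name in ("interviews.md", "market.pdf", "photo.png"):
        (research / name).write_text("placeholder")

    copied = make_work_folder(research, Path(tmp) / "brief")
    print(copied)  # ['interviews.md', 'market.pdf']
```

With your own paths in place of the temporary ones, you would then pick the destination folder under Work in a folder. Copying rather than moving leaves your source files where they were.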
4. Try your first task
Start a new task with something from your to-do list that's spread across your tools, takes several steps, or needs real work on your computer. Set the working folder and describe the result you need. For example:
- Turn the research in this folder into a one-page brief.
- Write a status summary from last week's Slack and Linear activity.
- Update the forecast model with the figures from these PDFs.
Type / to see the slash commands your plugin installed, or browse Cowork use cases for more ideas by role.
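Because results land in your working folder as real files, you can check what a task produced by comparing the folder before and after. This is a minimal sketch, assuming a local folder small enough to hash in full. It uses only the Python standard library and is not part of Cowork; the snapshot and compare helpers and the file names are hypothetical, and the demo simulates the task by writing files itself.

```python
import hashlib
import tempfile
from pathlib import Path


# Hypothetical helpers, not Cowork features.
def snapshot(folder):
    """Map each file's relative path to the SHA-256 hash of its contents."""
    return {
        path.relative_to(folder).as_posix(): hashlib.sha256(path.read_bytes()).hexdigest()
        for path in folder.rglob("*")
        if path.is_file()
    }


def compare(before, after):
    """List the files that were added, removed, or changed between two snapshots."""
    return {
        "added": sorted(after.keys() - before.keys()),
        "removed": sorted(before.keys() - after.keys()),
        "changed": sorted(
            name for name in before.keys() & after.keys() if before[name] != after[name]
        ),
    }


# Demo in a temporary directory with hypothetical file names.
with tempfile.TemporaryDirectory() as tmp:
    folder = Path(tmp)
    (folder / "notes.md").write_text("research notes")
    (folder / "forecast.csv").write_text("q1,100")
    before = snapshot(folder)

    # Stand-in for the task: one new file and one edited file.
    (folder / "brief.md").write_text("one-page brief")
    (folder / "forecast.csv").write_text("q1,120")

    report = compare(before, snapshot(folder))
    print(report)  # {'added': ['brief.md'], 'removed': [], 'changed': ['forecast.csv']}
```

Hashing contents rather than checking timestamps means a file only counts as changed when its bytes actually differ.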
Learn more
- Customize Cowork: add the skills and plugins for your role.
- Use plugins in Claude: add and update plugins, and see what each one adds to a session.
- Use Cowork safely: learn what Cowork can access and how approvals work.