Getting good at Claude: A research-backed curriculum

What research shows about how people get better at working with Claude, and a curriculum model you can adapt for your organization.

When we launched the AI Fluency Index, we wanted to understand how people get better at working with Claude over time. The early data came from Chat, and it told a consistent story: fluency develops along two tracks that behave very differently. Some skills grow naturally with practice, and others require deliberate, repeated teaching. That finding shaped how we think about onboarding and in-product learning, and it gave organizations a starting point for building their own Claude training.

Since then, we've extended the Index to Claude Code and Claude Cowork, bringing the total to over 50,000 conversations measured against the 11 behavioral AI fluency indicators. Fluency has a shared structure across all three surfaces, but each product has its own entry point. What "getting good at Claude" looks like depends on which Claude you're using, and if you're responsible for helping a team build fluency, that distinction shapes what you teach first.

[Figure: Chat, Claude Code, and Cowork features ringed around the signature moves, from shaping one response to shaping every response.]

This piece walks through what we found and offers a simple curriculum model you can adapt for your organization.

Each product has a signature move

Each Claude surface rewards a different behavior at the start. We call this the signature move: the gateway behavior that, when present, lifts the other fluency indicators most reliably.

In Chat, the signature move is iterating. Users who refine through follow-up turns show stronger fluency on every other dimension we measure, and users who send one message and leave show almost no critical evaluation at all. Iteration creates the space where other skills develop.

In Claude Code and Claude Cowork, the signature move is clarifying the goal. Both agentic surfaces reward users who clearly state what they want before Claude starts working. Users who clarify the goal also specify format more often, set interaction style more deliberately, and break down tasks more effectively. On these surfaces, goal clarity clusters with the full range of Description behaviors (the ways you shape what Claude gives you) in a way that iteration doesn't.
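
One way to practice this is to write the request as a structured brief before handing it off. Here is a minimal sketch, assuming a brief with four fields that mirror the behaviors above: goal, format, interaction style, and task breakdown. The `Brief` class, its field names, and the sample task are hypothetical; they aren't part of any Claude product.

```python
from dataclasses import dataclass


@dataclass
class Brief:
    """Hypothetical template for a request to an agentic surface."""
    goal: str
    output_format: str
    interaction_style: str
    steps: list[str]

    def render(self) -> str:
        # Refuse to produce a prompt until the goal has been stated.
        if not self.goal.strip():
            raise ValueError("State the goal before handing off the task.")
        # Number the steps from 1 so the task breakdown is explicit.
        numbered = "\n".join(
            f"{i}. {step}" for i, step in enumerate(self.steps, start=1)
        )
        return (
            f"Goal: {self.goal}\n"
            f"Format: {self.output_format}\n"
            f"How to work with me: {self.interaction_style}\n"
            f"Steps:\n{numbered}"
        )


# Hypothetical task, for illustration only.
brief = Brief(
    goal="Make the signup form reject blank email addresses",
    output_format="A small diff plus one new test",
    interaction_style="Ask before changing any other file",
    steps=["Find the validation code", "Add the check", "Run the tests"],
)
print(brief.render())
```

The template itself matters less than the habit: the goal comes first, and once it's written down the other fields are easier to fill in.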

For anyone building Claude training for their organization, the implication is that onboarding should teach the signature move first. A Chat curriculum that doesn't establish iteration early will struggle to build anything on top of it. A Claude Code or Claude Cowork curriculum that doesn't establish goal clarity will produce users who hand off vague requests and then wonder why the output missed the mark.

The Description spectrum develops with practice

After the signature move, learners advance along what we call the Description spectrum: the range of options available for shaping what Claude gives you. The spectrum is organized by durability, or how long a feature keeps affecting your interactions with Claude. At the basic end, shaping happens in the moment and affects one response. You iterate, you add context, you upload a file. At the advanced end, shaping happens in configuration and affects every response that follows, with less ongoing effort from you. You set up a Project, you write a CLAUDE.md, you schedule a workflow.
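
The difference in durability can be pictured with a toy model. The sketch below assumes each request is assembled from lasting instructions plus whatever you add in the moment. `Workspace` and `context_for` are hypothetical names, and this is a simplification for teaching rather than a description of how Claude builds context.

```python
from dataclasses import dataclass, field


@dataclass
class Workspace:
    """Hypothetical toy model of durability; not a real Claude API."""
    # Configuration-level shaping, analogous to a Project or a CLAUDE.md.
    lasting: list[str] = field(default_factory=list)

    def context_for(self, message: str, one_off: tuple[str, ...] = ()) -> list[str]:
        # Lasting instructions ride along every time; one-off ones are not stored.
        return [*self.lasting, *one_off, message]


ws = Workspace()

# Basic end: the instruction shapes this request only.
first = ws.context_for("Summarize Q1", one_off=("Use bullet points",))
second = ws.context_for("Summarize Q2")  # the instruction is gone here

# Advanced end: set it once, and every later request includes it.
ws.lasting.append("Use bullet points")
third = ws.context_for("Summarize Q3")
fourth = ws.context_for("Summarize Q4")

for context in (first, second, third, fourth):
    print(context)
```

The same persistence cuts both ways: a poor lasting instruction also repeats in every request until someone notices and removes it.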

The encouraging finding here is that Description skills appear to grow organically, if non-linearly, with time and exposure. Longer-tenured users provide examples more often, set interaction style more deliberately, and communicate tone expectations more clearly. People who keep using Claude find their way to these skills on their own, so if your training time is limited, simply showing people the different kinds of Description they can practice with Claude should pay off.

The Discernment spiral has to be taught

Discernment, the set of behaviors around evaluating what Claude gives you back, develops very differently. It doesn't grow with tenure. It doesn't transfer from feature familiarity.

A shift in how verification happens explains part of this. When Claude edits a file or produces a report, users can see what it did. They review the diff, run the test, skim the output. This observational verification is real, and our indicators don't fully capture it, because you don't type "is this right?" when you can simply look. But observation only catches errors you can see. It misses wrong assumptions, missing context, and plausible-but-false claims. A diff that compiles can still encode the wrong approach, and a report that reads cleanly can still cite the wrong source.
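
A small illustration of an error that observation tends to miss, assuming a hypothetical request to compute the overall average handling time from per-team averages. The function names and numbers are made up. The first function looks reasonable, runs, and passes an obvious test, but it silently assumes every team handled the same number of tickets.

```python
# Each group is a hypothetical (average_minutes, ticket_count) pair.
Groups = list[tuple[float, int]]


def mean_of_means(groups: Groups) -> float:
    # Plausible but wrong in general: ignores ticket counts entirely.
    return sum(avg for avg, _ in groups) / len(groups)


def weighted_mean(groups: Groups) -> float:
    # Weights each team's average by how many tickets it handled.
    total = sum(count for _, count in groups)
    return sum(avg * count for avg, count in groups) / total


# The easy test: equal team sizes hide the bad assumption.
equal = [(10.0, 5), (20.0, 5)]
print(mean_of_means(equal), weighted_mean(equal))    # 15.0 15.0

# The discerning test: unequal sizes expose it.
skewed = [(10.0, 90), (20.0, 10)]
print(mean_of_means(skewed), weighted_mean(skewed))  # 15.0 11.0
```

Reading the diff or running the first test would show nothing amiss. The error surfaces only when someone asks what the code assumed and picks a case that breaks the assumption.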

And as Claude automates more of the tasks that early-career employees used to do, organizations will need deliberate programs to teach people "what good looks like."

If your training time is limited, Discernment is where to concentrate it.

A simple curriculum model

Put simply, the teaching sequence is:

  1. Teach the signature move first
  2. Advance along the Description spectrum
  3. Revisit Discernment at every step

Every product learning experience, whether it's a formal module or a quick team session, should reinforce the product's signature move, introduce learner-relevant features, and close with a Discernment check. Building in a "now question it" step is what keeps critical evaluation in the loop.
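
If you track training content in a structured form, that three-part rule is easy to check. This is a minimal sketch, assuming each session is recorded with a product, the move it reinforces, its features, and a closing check. The signature moves come from the findings above; `Module`, `missing_parts`, and the sample sessions are hypothetical.

```python
from dataclasses import dataclass

# Signature move for each product, as described in the research.
SIGNATURE_MOVES = {
    "Chat": "iterate",
    "Claude Code": "clarify the goal",
    "Claude Cowork": "clarify the goal",
}


@dataclass
class Module:
    """Hypothetical record of one module or team session."""
    product: str
    reinforces: str
    features: list[str]
    discernment_check: str = ""


def missing_parts(module: Module) -> list[str]:
    """Return whichever of the three required parts the module lacks."""
    gaps = []
    if module.reinforces != SIGNATURE_MOVES[module.product]:
        gaps.append("signature move")
    if not module.features:
        gaps.append("features")
    if not module.discernment_check.strip():
        gaps.append("discernment check")
    return gaps


# Hypothetical sessions: one complete, one that is only a feature tour.
complete = Module("Chat", "iterate", ["file uploads"], "Does it need another turn?")
tour = Module("Claude Code", "iterate", ["hooks", "subagents"])

print(missing_parts(complete))  # []
print(missing_parts(tour))      # ['signature move', 'discernment check']
```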

The tables below map this model to each product. Use them as a starting point for your own curriculum, adapting the features and checks to match what your team actually uses.

Chat

Signature move: iterate. Refining through follow-up turns.

| Durability level | Features | Teaching approach | Discernment check |
|---|---|---|---|
| Basic | Iteration, model selection, file uploads, web search | Show, then let people explore with their own tasks | Is this response actually usable, or does it need another turn? |
| Middle | Artifacts, thinking and effort, connectors | Pair creation with format specification; position higher effort as "when you want Claude to think harder" | Read the thinking. Does the reasoning hold, or did Claude just sound confident? |
| Lasting | Projects, custom instructions, memory | Show how a well-set-up Project changes every conversation in it | Is your Project feeding Claude the right context, or just more context? |

Claude Code

Signature move: clarify the goal. Stating what you want before Claude starts running.

| Durability level | Features | Teaching approach | Discernment check |
|---|---|---|---|
| Basic | Prompt clarity, file references, model selection | One clear goal, one agentic run, then review | Before you accept the diff, ask Claude what it assumed |
| Middle | Skills, slash commands, MCPs | Shape a repeatable capability | Test the capability on a case it might get wrong |
| Lasting | CLAUDE.md, hooks, subagents | Shape every session in the repo | Audit your configuration. Is Claude using it the way you expect? |

Claude Cowork

Signature move: clarify the goal. Writing a brief that names what you need before Claude executes.

| Durability level | Features | Teaching approach | Discernment check |
|---|---|---|---|
| Basic | The initial prompt, model selection, embedded questions, output review | Write a self-contained prompt; check what you got back | Before you use this, ask: what would make it wrong? |
| Middle | Connectors, plugins, skills | Shape a repeatable fetch-or-produce pattern | Did the connector pull what you actually needed, or just what was easy to find? |
| Lasting | Scheduled workflows, multi-step automations | Shape work that runs without you | When did you last verify this workflow still produces good work? |
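
The last check is easy to forget precisely because the work runs without you. One possible way to keep it on the calendar, assuming your team logs the date a person last reviewed each workflow's output: the `overdue` helper, the workflow names, the dates, and the 30-day window are all hypothetical.

```python
from datetime import date, timedelta
from typing import Optional


def overdue(
    last_verified: dict[str, Optional[date]],
    today: date,
    max_age: timedelta = timedelta(days=30),  # assumed review window
) -> list[str]:
    """Hypothetical helper: list workflows due for a human review."""
    return sorted(
        name
        for name, checked in last_verified.items()
        # A workflow nobody has ever verified counts as overdue.
        if checked is None or today - checked > max_age
    )


# Hypothetical review log.
log = {
    "weekly-report": date(2025, 2, 20),
    "inbox-triage": date(2024, 12, 15),
    "vendor-digest": None,
}

print(overdue(log, today=date(2025, 3, 1)))  # ['inbox-triage', 'vendor-digest']
```

The helper only schedules the review; judging whether the output is still good remains a person's job.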

Where to go from here

The AI Fluency Index continues to track these patterns monthly, and we'll keep publishing what we learn as the products evolve and the dataset grows. If you're building Claude training for your organization and want to ground it in this research, the AI Fluency framework and courseware are freely available, and you can sign up for the AI Fluency newsletter to hear about new research.

We're particularly interested in hearing from teams experimenting with Discernment instruction on agentic surfaces, since the data suggests that's where the gap between what users do naturally and what good practice requires is widest. If you're running something along those lines, we'd love to learn from it.