Claude is an AI assistant made by Anthropic. It can read your documents, draft and edit, work across your tools, and reason through hard problems with you. Here's what to know on your first day, and where to go once it clicks.
Your first prompt
Just write to Claude in plain language. If you're not sure your request is clear, tell Claude to ask you questions before it starts. You can also attach documents to give it more to go on.
Your first prompt doesn't have to be perfect. If the answer isn't quite right, say so and Claude will adjust. A little further down you'll set up a task of your own, with your files and tools connected.
What a Claude response can look like
Claude answers in whatever form the task calls for, and the range of formats keeps growing. Ask for the thing you actually need: a plain answer, a chart drawn inline, a deck, design or doc made in the conversation, a spreadsheet for Excel, or a recipe you can cook from. Claude makes it, and you steer it.
Plain text
The default is a useful answer in the chat.
Inline visuals
Diagrams, charts, and interactive explainers drawn inside the response. Ask "show me how this works" or "chart this data" and the visual appears alongside the words. More on custom visuals.
Artifacts
The work product itself, made in the conversation and opened beside the chat. Several kinds have their own editors, and anything else becomes an interactive artifact.
- Claude Design: screens, flows and visuals laid out as artboards you can edit by hand, in your design system.
- Claude Slides: a deck you can present in Claude, download as PowerPoint or PDF, or export to Google Slides.
- Claude Docs: a document your team reads, comments on and edits in place with Claude.
- Claude Sheets: a spreadsheet with formulas that you, your team and Claude edit together. In beta on paid plans.
- Claude Whiteboards: a shared board where you, your team and Claude map out ideas together. In beta on paid plans.
- Claude Data: a dashboard of your data, where each chart shows when its data was last refreshed. Available on paid plans.
- Claude Motion: an animated explainer, chart or product walkthrough you can download as an MP4 file. In beta on Team and Enterprise plans.
- Interactive artifacts: ask for a planner, a calculator or a small tool and Claude builds it to use right there.
Ask Claude to change any of them, or edit a design, deck, doc, sheet, board or dashboard directly. You can share them with your team, and you'll find them again in the Artifacts tab in the sidebar. On an Enterprise plan, an organization Owner chooses which of these are on. More on artifacts.
Files
When you need a specific file format, such as a spreadsheet for Excel, a PDF to send on or a deck to open in PowerPoint, Claude creates the file for you to download, open in Google Drive, or open in its native app. More on file creation.
Cards
Ready-made answers for everyday asks, such as the weather, a recipe with a step-by-step cooking mode, places on a map, or a draft you can send from your email, plus cards from the apps you connect. More on visual and interactive content.
Set up your first task
You've seen what Claude can give back. Now set up your first task. The walkthrough below covers what to give Claude, which controls to set, and how to ask for what you need.
The + menu has a few more options for when a task needs them:
- Connectors: let Claude read and act in the apps you already use, such as your email, calendar, drive, chat and CRM. Turn one on once and every conversation can search it, quote from it and, where you allow it, write back. Browse the directory.
- Web search: on by default for Free, Pro, Max, and Ultra plans. On Team and Enterprise plans it's off by default, and an admin can turn it on. When the answer should come only from your documents, turn it off. If your + menu has no web search toggle, tell Claude in your prompt not to search.
- Research: runs many searches and returns one cited brief. It takes minutes, so save it for the big questions. Available on paid plans.
- Skills: saved instructions for work you do the same way every time, including a tone or format you want on demand. On most paid plans, you can also record yourself doing a task once in the Claude desktop app and keep it as a skill.
- Add folder (desktop app): hand Claude a whole folder on your computer to read from and save into, instead of uploading files one at a time. Available on paid plans.
See when to use Web search, Extended thinking, and Research.
What Claude remembers
Once you've explained your project, your team, or how you like to work, you shouldn't have to explain it again. A few features carry the important things forward so each conversation starts where the last one left off:
- Projects: a place for one ongoing piece of work. Add the files Claude should always have on hand, write a few lines of instruction (the brand voice, the format, the things to never forget), and every conversation inside starts already knowing them. Make one when you keep re-uploading the same files or re-explaining the same rules.
- Instructions for Claude: a short note in Settings that Claude keeps in mind in every conversation, such as who you are, what to assume and how to talk to you. Set it once and it applies everywhere.
- Memory: what Claude remembers about you across conversations, such as your team, your projects and how you like to work. It fills in as you go, and you can read or edit it any time. If it isn't on yet, turn it on in Settings.
Beyond the chat window
Chat is where most people start. The same Claude shows up in a few other places, shaped for different kinds of work.
- The desktop app brings the same chat onto your computer and adds quick entry from anywhere. On Mac, quick entry also lets you send screenshots and dictate.
- Claude Code is Claude in the terminal and editor, for engineers and developers.
- Claude Design now starts from a conversation, from your list of artifacts, or from Design in the sidebar if you have it. It lays out screens, flows and prototypes as artboards you can edit by hand, in your design system.
- Claude Tag brings Claude into your team's Slack workspace. Tag Claude in a channel or thread and it carries out the task there, working from the conversation and the tools your admin has connected.
- Claude also runs inside the apps where you already work: Excel, Word, PowerPoint, Outlook, Chrome, and on mobile.
Asking Claude about Claude
When you're not sure what a button does or why an answer fell flat, Claude can help you troubleshoot:
- Ask how a feature works: "What does Research do, and when would I use it instead of web search?"
- Get a sharper prompt to improve your output: "Ask me questions about what I'm trying to do, then write me a better prompt."
- Screenshot what you don't recognize: Claude reads images. Drop in a screenshot of any Claude screen and ask what something does.