Getting started with Claude for finance

What Claude can do for finance teams, how to set it up with your data and templates, and how to try a first task with your team.

15 min · Claude

Finance teams spend much of their time gathering numbers, explaining them, and getting them reviewed. A lot of that work comes back on a regular schedule.

Claude can help with each of those steps. It can work from your own data and templates, draft the explanation, and point to its sources so a reviewer can check them. With your sources connected, you can finish the work with your team and set up the parts that repeat.

What Claude can do in your finance work

Once Claude has access to your finance tools and files, it can help you create:

  • Reports and commentary from your own numbers: for example, variance commentary, a board update, or a budget summary, delivered as a doc, slides, or a dashboard.

  • Drafts your team can finish together: a reviewer can edit the work directly or leave a comment asking Claude to make the change.

  • Work that follows your templates and rules: a project can hold your files and instructions, such as a reporting template or an account mapping.

  • Recurring work, ready on time: for example, a flash report after close or a weekly cash summary, saved as a skill or run on a schedule.

1. Get set up once

After setup, chats in your finance project start from your ledger exports and templates, without you pasting anything in.

Connect your ledger and your files

A connector gives Claude access to a tool your team already uses, such as your ledger. Claude can then look up the numbers it needs, so you don’t have to export and upload them first.

  • Add connectors: connect your ledger first, then the place where your workbooks and templates are stored.
  • Permissions: in each connected tool, Claude works through your account, so it has the same access you do.
  • Approvals: depending on your permission setting, Claude asks for your approval before an action such as changing a record. Scheduled tasks have their own approval mode, and a new one may be set to act without asking. After you create one, open it and check its mode.

Connectors and what they provide:

  • NetSuite: GL detail, balances, and budget lines for close and variance questions.
  • Ramp: your Ramp spend data, for a closer look at a variance.
  • Microsoft 365: workbooks, templates, and past commentary in SharePoint or OneDrive.
  • Snowflake: actuals and budget tables, if finance reports from a data warehouse.

If your books are in QuickBooks, Xero, or another system, browse all finance connectors.

Add the Finance plugin

The Finance plugin gives Claude a method for variance analysis, reconciliation, journal entries, and other close tasks before you’ve written any instructions. Each method is a skill, a written procedure Claude follows for one task. Once you’ve added it, you can use these skills in any chat by typing / and the skill’s name. You can also customize the plugin so its skills follow your team’s process.

Finance: Streamline finance and accounting workflows, from journal entries and reconciliation to financial statements and variance analysis. Speed up audit prep, month-end close, and keeping your books clean.

  • /variance-analysis: Decompose financial variances into drivers with narrative explanations and waterfall analysis.
  • /reconciliation: Reconcile accounts by comparing GL balances to subledgers, bank statements, or third-party data.
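
To give a feel for the arithmetic behind these two tasks, here is a minimal sketch. The variance split follows the two-way price/volume formula in the plugin’s variance-analysis skill, with the rate as the price. The reconciliation is a simple account-by-account comparison of GL and subledger balances. The function names, account numbers, and figures are hypothetical.

```python
from decimal import Decimal


def split_variance(budget_qty, budget_rate, actual_qty, actual_rate):
    """Split (actual - budget) into a volume driver and a rate driver.

    Volume is priced at the budget rate and rate is applied to
    the actual quantity, so the two drivers sum to the total variance.
    """
    volume = (actual_qty - budget_qty) * budget_rate
    rate = (actual_rate - budget_rate) * actual_qty
    return volume, rate


def reconcile(gl, subledger):
    """Return GL minus subledger for each account where the two disagree."""
    differences = {}
    for account in sorted(gl.keys() | subledger.keys()):
        # An account missing on one side is treated as a zero balance.
        diff = gl.get(account, Decimal("0")) - subledger.get(account, Decimal("0"))
        if diff != 0:
            differences[account] = diff
    return differences


# Hypothetical contractor spend: 400 hours at $90 budgeted, 450 at $96 actual.
volume, rate = split_variance(Decimal("400"), Decimal("90"), Decimal("450"), Decimal("96"))
print(volume, rate)  # 4500 2700

# Hypothetical balances keyed by account number.
gl = {"1200": Decimal("52000.00"), "2000": Decimal("18500.00")}
subledger = {"1200": Decimal("51250.00"), "2000": Decimal("18500.00")}
print(reconcile(gl, subledger))  # {'1200': Decimal('750.00')}
```

The two drivers add up to the full $7,200 variance ($43,200 actual less $36,000 budget), which is what lets a waterfall tie out.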

Create a Variance review project

A project keeps the files and instructions you reuse in one place, and each chat you start there uses them. The example below is a project for monthly variance commentary. You could also make one for board reporting or the annual budget.

  1. Open Projects and click New project.
  2. Name the project. If you see a Project coordinator switch, make sure it’s off so you can share the project with your team. Then click Create project.
  3. Add your own versions of the files shown below, or the closest files you have. Last month’s approved commentary is there as an example of your format.
  4. Copy the instructions below into your project’s instructions, and change the details to match your team.
  5. After each close, add that month’s budget-vs-actuals export, with its transaction detail.
  6. From now on, start new chats about variance commentary in this project.

Share the project with financial planning and analysis (FP&A) so analysts work from the same template, mapping, and threshold. Sharing needs a Team or Enterprise plan. Give Can edit to whoever owns those files and Can view to everyone else, because editors can also change who has access. Everyone you share it with can open its files, so leave out payroll detail and anything else they shouldn’t see.

Variance review

Instructions

Use only numbers from the files in this project or from our connected ledger, and give the export row or account for each figure. A variance is material when it is over 10% or $10,000. A positive variance on an expense line is unfavorable. Follow the order in commentary-template.docx.

If something you need isn’t available, say so instead of estimating. Do not post anything to the ledger, and do not give tax or audit advice.

Files (4)

  • commentary-template.docx
  • account-mapping.xlsx
  • february-commentary-approved.docx
  • march-budget-vs-actuals.xlsx
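
The materiality and sign rules in these instructions can be sketched in a few lines, which is a quick way to see which lines the rule would flag. This sketch assumes variance is actual minus budget, that the 10% is measured against budget, and that both thresholds apply in either direction. The function name and figures are hypothetical.

```python
from decimal import Decimal

PCT_THRESHOLD = Decimal("0.10")      # 10%, assumed to be a share of budget
AMOUNT_THRESHOLD = Decimal("10000")  # $10,000


def classify_expense_variance(budget, actual):
    """Return (variance, material, direction) for one expense line."""
    variance = actual - budget  # assumption: actual minus budget
    # Crossing either threshold is enough. Multiplying instead of dividing
    # means a zero budget needs no special case.
    material = (abs(variance) > AMOUNT_THRESHOLD
                or abs(variance) > PCT_THRESHOLD * abs(budget))
    if variance > 0:
        direction = "unfavorable"  # spent more than budgeted
    elif variance < 0:
        direction = "favorable"
    else:
        direction = "on budget"
    return variance, material, direction


# Hypothetical expense lines: (name, budget, actual).
lines = [
    ("Software", Decimal("200000"), Decimal("212000")),  # 6%, but over $10,000
    ("Travel", Decimal("8000"), Decimal("7000")),        # $1,000, but 12.5%
    ("Rent", Decimal("50000"), Decimal("53000")),        # under both thresholds
]
for name, budget, actual in lines:
    variance, material, direction = classify_expense_variance(budget, actual)
    print(f"{name}: {variance:+,} material={material} {direction}")
# Software: +12,000 material=True unfavorable
# Travel: -1,000 material=True favorable
# Rent: +3,000 material=False unfavorable
```

Because the rule says “or,” a small line with a large percentage swing is flagged just like a large line with a small one. If your team requires both, say so in the instructions.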

2. Try it on a real task

In your Variance review project, with your ledger connected and your templates added, Claude has the context it needs to work on your finance tasks.

A good first task draws on these sources and is easy to check. For instance, after a month closes, you may need to explain the variances for a cost center. Try it on a month you’ve already closed, where you know the reason for each variance. Leave that month’s approved commentary out of the project for this test.

Open a chat in the project and send a message like this one. Change the month, cost center, and threshold to match yours.

Who it’s for, in what form

Draft the March variance commentary for Commercial operations, cost center 410. Our controller reviews it before Thursday’s staff meeting. Make it a doc I can share with the controller to edit.

Sources to use and cite

Build it from the budget-vs-actuals export in this project, in the order of our commentary template. Explain every variance over 10% or $10,000, and cite the export row for each figure.

Assumptions and gaps

Where the data doesn’t explain a variance, or the budget owner still has to confirm something, mark it “To confirm” instead of filling it in. List the assumptions you made at the end.

Send this message in your Variance review project.
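
The rules in this message (one cost center, material variances only, a row citation for each figure, and “To confirm” for gaps) can be sketched as code to show the shape of the result you are asking for. This is an illustration, not how Claude builds the draft. The CSV layout, column names, and figures are hypothetical, and the 10% is assumed to be measured against budget.

```python
import csv
import io
from decimal import Decimal

# Hypothetical export; your own columns and values will differ.
EXPORT = """cost_center,account,budget,actual,note
410,Software,200000,212000,Annual renewal billed in March
410,Travel,8000,7000,
410,Rent,50000,50000,
520,Software,30000,45000,
"""


def draft_lines(export_text, cost_center):
    """Return one cited line per material variance in the cost center."""
    lines = []
    reader = csv.DictReader(io.StringIO(export_text))
    # Start at 2 so numbers match spreadsheet rows (row 1 is the header).
    for row_number, row in enumerate(reader, start=2):
        if row["cost_center"] != cost_center:
            continue
        budget, actual = Decimal(row["budget"]), Decimal(row["actual"])
        variance = actual - budget
        # Assumption: 10% of budget or $10,000, in either direction.
        if abs(variance) > 10000 or abs(variance) > Decimal("0.10") * abs(budget):
            # No explanation in the data means flag it rather than guess.
            reason = row["note"] or "To confirm"
            lines.append(f"{row['account']}: {variance:+,} (row {row_number}). {reason}")
    return lines


for line in draft_lines(EXPORT, "410"):
    print(line)
# Software: +12,000 (row 2). Annual renewal billed in March
# Travel: -1,000 (row 3). To confirm
```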

To get the same numbers as slides or a dashboard, change the sentence that asks for a doc. For a dashboard, also name your ledger as the source in place of the export.

  • Doc: choose a doc when a reviewer, such as your controller, will read the explanation closely and edit it.
  • Slides: choose slides when you will present the numbers.
  • Dashboard: choose a dashboard when the team checks the numbers through the close.

Read and evaluate the commentary

Once Claude gives you a result, read and evaluate it before you use or share it. Ask Claude to cite its sources, so you can trace each point. Ask it to state its assumptions, so you can see where context may be missing. The message above asks for both.

Check the result in this order:

  1. Match the total to the export before you read any explanation. If the two differ, ask Claude which rows it added up.
  2. Compare each figure with the row it cites.
  3. Compare each explanation with the reason you already know.

When something is wrong, tell Claude in the same chat and ask it to correct the commentary.
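
The first two checks are mechanical, so they can be sketched as code; the third needs someone who knows the reasons. This minimal sketch assumes you have the export’s variances keyed by row number, plus the total and cited figures copied from the draft. The function name and figures are hypothetical.

```python
from decimal import Decimal


def check_draft(export_rows, draft_total, cited_figures):
    """Return a list of problems; an empty list means checks 1 and 2 pass."""
    # Check 1: tie out the total first, and stop if it doesn't match.
    export_total = sum(export_rows.values())
    if draft_total != export_total:
        return [f"Total: draft shows {draft_total}, export sums to {export_total}"]

    # Check 2: compare each figure with the row it cites.
    problems = []
    for row, figure in sorted(cited_figures.items()):
        if row not in export_rows:
            problems.append(f"Row {row}: cited but not in the export")
        elif figure != export_rows[row]:
            problems.append(f"Row {row}: draft cites {figure}, export has {export_rows[row]}")
    return problems


# Hypothetical variances by export row, and what the draft says about them.
export_rows = {2: Decimal("12000"), 3: Decimal("-1000"), 4: Decimal("0")}
cited_figures = {2: Decimal("12000"), 3: Decimal("-1100")}
print(check_draft(export_rows, Decimal("11000"), cited_figures))
# ['Row 3: draft cites -1100, export has -1000']
```

Here the total ties out and one cited figure is still wrong, so a matching total doesn’t replace the row-by-row check.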

Anthropic’s AI Fluency course calls this kind of evaluation discernment. You and your reviewer, such as your controller, sign off on the commentary.

Share the commentary with your team

Using Claude Docs, you can share and edit the commentary with your team directly in Claude. Other people can’t open the doc until you share it.

Once the figures match, click Share and give edit access to a reviewer, such as your controller. They can rewrite a line, or leave a comment for Claude with Send to Claude checked.

You share slides or a dashboard the same way. By default, a shared dashboard loads its data through each person’s own connections, so they need the ledger connected too.

If your organization allows live sharing (beta) and you turn it on, everyone who can open the dashboard sees results from your connection, even without access to the ledger. That includes people who get access later. They can see everything a shared query returns, including data that isn’t on the page. They can also change a query’s parameters, and it still runs with your access. Check each chart’s query before you turn on live sharing.
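
A small sketch shows what to look for in a query. It uses an in-memory SQLite table as a stand-in for a ledger, and it is not how dashboards run their queries. The table, columns, cost center 900, and figures are all hypothetical.

```python
import sqlite3

# Hypothetical stand-in for a connected ledger.
conn = sqlite3.connect(":memory:")
conn.execute("CREATE TABLE gl_detail (cost_center TEXT, account TEXT, amount INTEGER, memo TEXT)")
conn.executemany(
    "INSERT INTO gl_detail VALUES (?, ?, ?, ?)",
    [("410", "Software", 212000, "Renewal"), ("900", "Payroll", 95000, "Bonus accrual")],
)

CHART_COLUMNS = {"account", "amount"}  # assumption: what the chart displays


def hidden_columns(query, params=()):
    """Return columns the query returns but the chart doesn't show."""
    cursor = conn.execute(query, params)
    returned = [column[0] for column in cursor.description]
    return [name for name in returned if name not in CHART_COLUMNS]


# A broad query returns more columns than the chart displays.
broad = "SELECT * FROM gl_detail WHERE cost_center = ?"
print(hidden_columns(broad, ("410",)))  # ['cost_center', 'memo']

# Changing its parameter reaches another cost center through the same connection.
print(conn.execute(broad, ("900",)).fetchall())
# [('900', 'Payroll', 95000, 'Bonus accrual')]

# A narrow query returns only charted columns and has no parameter to change.
narrow = ("SELECT account, SUM(amount) AS amount FROM gl_detail "
          "WHERE cost_center = '410' GROUP BY account")
print(hidden_columns(narrow))  # []
```

For each chart, ask two questions: which fields does the query return beyond what is drawn, and what could someone reach by changing its parameters?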

The examples on this page use fictional companies, people, and figures.

3. Keep what worked for next time

Save the request as a skill, then put it on a schedule so a draft is ready after each close.

Turn the request into a skill

A skill lets you run the same request for any cost center.

  1. In the same chat, send a message like this one. It turns your conversation into a repeatable skill called variance-commentary.
  2. Save the skill when Claude finishes. If skills are off for you, keep your first message and reuse it instead.
  3. Test it once. In a new chat in the project, type /variance-commentary with the same cost center and month, and compare the two drafts.
  4. After the next close, add the new export and run the skill again.

Save this request as a skill called variance-commentary. It should ask which cost center, month, and export to use, and keep the rest of this request as it is. It should not send or post anything.

Send this message in the same chat. The saved skill follows these steps:

/variance-commentary
  1. Ask which cost center, month, and export to use.
  2. Explain every variance over 10% or $10,000, and cite the export row for each figure.
  3. Mark open items “To confirm,” and list assumptions at the end.
  4. Do not send or post anything.
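
When you test the skill, the wording of the two drafts may differ, but the figures and the rows they cite should not. The sketch below compares only those. It assumes each draft writes a citation as a signed whole amount followed by “(row N)”; that format, the function names, and the sample text are hypothetical.

```python
import re

# Assumed citation format, for example "+12,000 (row 2)".
CITATION = re.compile(r"([+-][\d,]+) \(row (\d+)\)")


def cited_figures(draft):
    """Map each cited row number to the amount written before it."""
    return {int(row): int(amount.replace(",", ""))
            for amount, row in CITATION.findall(draft)}


def compare_drafts(first, second):
    """Return rows where the drafts disagree; None means the row isn't cited."""
    a, b = cited_figures(first), cited_figures(second)
    return {row: (a.get(row), b.get(row))
            for row in sorted(a.keys() | b.keys())
            if a.get(row) != b.get(row)}


# Hypothetical drafts: the original chat and the skill's test run.
original = "Software was +12,000 (row 2) on a renewal. Travel was -1,000 (row 3). To confirm."
from_skill = "Software ran over by +12,000 (row 2) because of a renewal."
print(compare_drafts(original, from_skill))  # {3: (-1000, None)}
```

In this sample, the skill’s draft left out row 3, which is worth fixing before you reuse the skill.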

Run the skill on a schedule

Claude can run recurring work, such as variance commentary or a flash report, as a scheduled task. This one checks on weekdays and runs the variance-commentary skill from the last step when it finds a new export. Check each draft against its export before you share it.

Scheduled tasks run when no one is watching, and our safety guidance says not to schedule tasks that access sensitive files. Use this one only if your team doesn’t treat this export as sensitive. Otherwise, run /variance-commentary yourself after close.

To set it up, describe the task and how often it should run. Review what Claude proposes, then click Schedule. If Claude doesn’t propose a schedule, open Scheduled, click New task, then click Create with Claude. If a connector tool needs your approval during a run, the run may wait for your answer or finish without that tool. Change the folder and file names in the example to ones Claude can open through your connectors.

Post-close variance commentary

If a budget-vs-actuals export was added to the Close folder in SharePoint since 8:00 AM on the previous weekday, run /variance-commentary for cost center 410 and the month it covers, using that export. Make the draft a doc, in the order of commentary-template.docx. Do not send or post anything.

Active · Weekdays at 8:00 AM
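
The phrase “since 8:00 AM on the previous weekday” is what lets Monday’s run pick up an export added over the weekend. A minimal sketch of that window follows; it is not how scheduled tasks are implemented. It assumes one time zone and ignores holidays, and the function names, dates, and February file name are hypothetical.

```python
from datetime import datetime, time, timedelta


def window_start(run_time):
    """Return 8:00 AM on the weekday before the run."""
    day = run_time.date() - timedelta(days=1)
    while day.weekday() >= 5:  # 5 is Saturday, 6 is Sunday
        day -= timedelta(days=1)
    return datetime.combine(day, time(8, 0))


def new_exports(files, run_time):
    """Return files added from the window start up to, but not at, the run time."""
    start = window_start(run_time)
    return [name for name, added in files.items() if start <= added < run_time]


# Hypothetical Close folder: file name mapped to the time it was added.
files = {
    "february-budget-vs-actuals.xlsx": datetime(2025, 3, 6, 10, 0),
    "march-budget-vs-actuals.xlsx": datetime(2025, 4, 5, 14, 30),  # a Saturday
}
monday_run = datetime(2025, 4, 7, 8, 0)
print(window_start(monday_run))        # 2025-04-04 08:00:00
print(new_exports(files, monday_run))  # ['march-budget-vs-actuals.xlsx']
```

If every run starts on time, each window begins where the previous one ended, so an export is picked up once.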

Share the skill with FP&A

A skill packages your process, so others can run it on their own cost centers and get commentary in the same format.

  • To share it: on Team and Enterprise plans, you can share the skill unless sharing is off for your organization.
  • What colleagues can do: they can turn on and run a shared skill but can’t change it.

4. Where to go next