Getting Started with Claude for Financial Services

An introduction to Claude for Financial Services, which uses AI to connect professionals to key data sources for market analysis and investment research.

Claude for Financial Services transforms how financial professionals analyze markets, conduct research, and make investment decisions by providing direct access to essential data sources through a unified interface.

What is Claude for Financial Services?

Claude for Financial Services is a comprehensive solution that combines Claude Enterprise with specialized capabilities for financial analysis. It connects Claude to the data sources and tools you use daily, so you no longer need to juggle multiple browser tabs. It also makes sources easier to verify, which reduces the risk of errors from manual data gathering.

Financial data provider connectors

Claude connects directly to leading financial data providers through Model Context Protocol (MCP) connectors, so you can query data in natural language and receive responses with source citations.

Daloopa: Supplies high-quality fundamentals and KPIs from SEC filings.

S&P Global: Provides access to Capital IQ Financials, earnings call transcripts, and more, covering essentially your entire research workflow.
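
You don't need to write any code to use these connectors, but it can help to see roughly what travels over one. The minimal sketch below builds an MCP "tools/call" request (MCP messages use JSON-RPC 2.0) and reads a result in which each figure carries its source. The tool name get_fundamentals, its arguments, the ticker EXMPL, the record fields (metric, value, source), and the numbers are all hypothetical placeholders, not the actual Daloopa or S&P Global interface.

```python
import json


def build_tool_call(request_id, tool, arguments):
    """Build a JSON-RPC 2.0 request for the MCP tools/call method."""
    return {
        "jsonrpc": "2.0",
        "id": request_id,
        "method": "tools/call",
        "params": {"name": tool, "arguments": arguments},
    }


def extract_cited_values(response):
    """Return (metric, value, source) tuples from a tool result's text blocks."""
    result = response["result"]
    if result.get("isError"):
        raise RuntimeError("tool call failed")
    rows = []
    for block in result["content"]:
        if block["type"] != "text":
            continue  # skip non-text blocks such as images
        # Assumption: the provider encodes each record as JSON with these fields.
        record = json.loads(block["text"])
        rows.append((record["metric"], record["value"], record["source"]))
    return rows


# Hypothetical tool name and arguments; real providers define their own.
request = build_tool_call(
    1, "get_fundamentals", {"ticker": "EXMPL", "metric": "revenue"}
)

# Placeholder response standing in for a provider's reply (not real data).
response = {
    "jsonrpc": "2.0",
    "id": 1,
    "result": {
        "content": [
            {
                "type": "text",
                "text": json.dumps(
                    {"metric": "revenue", "value": 100, "source": "placeholder 10-K"}
                ),
            }
        ],
        "isError": False,
    },
}

cited = extract_cited_values(response)
for metric, value, source in cited:
    print(f"{metric}: {value} [{source}]")
```

Keeping the source attached to each value is what lets a reader trace a figure in the final answer back to the filing or transcript it came from.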

Getting started

To access these connectors, you'll need:

  1. Claude for Financial Services - Contact our Sales team or visit the AWS Marketplace for pricing and implementation details.
  2. Valid licenses to connect to your preferred data providers.

Your dedicated implementation team will help you connect to the data sources most relevant to your workflows and provide training on how to maximize the value of these integrations.

Common use cases

  • Due diligence and research: Synthesize data from multiple sources to shorten deal analysis from weeks to days.

  • Benchmarking: Compare performance and valuation metrics across competitors using data from multiple providers.

  • Financial modeling: Generate and update models with real-time data while maintaining full audit trails.

  • Portfolio management: Monitor positions across portfolios and track performance against benchmarks.

  • Investment memo creation: Create comprehensive investment materials with data-driven insights and professional formatting.
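
To make the benchmarking and portfolio use cases concrete, here is a minimal sketch of the kind of arithmetic involved. It assumes EV/EBITDA as the valuation metric, compared against the peer median, and active return (portfolio return minus benchmark return) as the performance measure; both are illustrative choices rather than how Claude necessarily performs the analysis. The company names, provider labels, and figures are hypothetical placeholders.

```python
from dataclasses import dataclass
from statistics import median


@dataclass(frozen=True)
class Figure:
    """A value paired with where it came from, so results stay traceable."""
    value: float
    source: str


def ev_to_ebitda(ev, ebitda):
    """Return the multiple along with the sources of both inputs."""
    return ev.value / ebitda.value, [ev.source, ebitda.source]


def active_return(positions, benchmark_return):
    """Weighted portfolio return minus the benchmark return for one period."""
    # Assumes weights are start-of-period weights that sum to 1.
    portfolio_return = sum(weight * ret for weight, ret in positions)
    return portfolio_return - benchmark_return


# Hypothetical peers as (enterprise value, EBITDA); not real data.
peers = {
    "PeerA": (Figure(1200, "provider 1"), Figure(100, "provider 2")),
    "PeerB": (Figure(900, "provider 1"), Figure(90, "provider 2")),
    "PeerC": (Figure(1400, "provider 1"), Figure(100, "provider 2")),
}
peer_median = median(ev_to_ebitda(ev, eb)[0] for ev, eb in peers.values())

# Hypothetical target company, compared against the peer median.
target_multiple, target_sources = ev_to_ebitda(
    Figure(1500, "provider 1"), Figure(100, "provider 2")
)
premium = target_multiple / peer_median - 1

# Hypothetical positions as (weight, period return) and a benchmark return.
excess = active_return([(0.6, 0.08), (0.4, 0.02)], benchmark_return=0.04)

print(f"Premium to peers: {premium:.0%}, sources: {target_sources}")
print(f"Active return: {excess:.2%}")
```

The median is used instead of the mean so that a single outlier peer does not skew the comparison, and returning the sources alongside each multiple is one simple way to preserve an audit trail.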

Support and training

Claude for Financial Services includes specialized training and support designed for financial professionals:

  • Six-week implementation program with training specific to the financial services industry (FSI).

  • Technical setup assistance for MCP server configuration.

  • Best practices guidance for financial analysis workflows.

  • Ongoing support for integration management and optimization.

For questions about Claude for Financial Services, contact our Sales team.

Note: Claude for Financial Services is built for research and analysis, not investment advice.