Getting started with Claude for HR

What Claude can do for HR teams, how to set it up with your policies and tools, and how to try a first task with your team.

10 min · Claude

HR work applies the same policies and processes to many different people, and much of it is written work that has to be consistent from one person to the next. Claude can work from your own sources and follow the way your team does each task.

  • Get set up once: connectors to the apps you use, a project for your handbook and templates, and a set of HR skills.
  • Try a real task: a document you draft with Claude and finish with your team.
  • Keep what worked for next time: a skill your team can run again.

Decisions about people stay with you.

What Claude can do in your HR work

Once Claude has access to your HR tools and files, it can help you create:

  • Documents and decks from your own templates: an onboarding plan, a policy update, or a leadership readout, for example.

  • Drafts you can finish with the people involved: a manager can edit the doc directly or leave a comment asking Claude to make the change.

  • Work that follows your policies and templates: a project can hold your files and instructions, such as your handbook and onboarding template.

  • Routine requests, saved for next time: a plan for each new hire or a quarterly survey readout can become a skill your team runs again.

1. Get set up once

Setup takes a few minutes. Afterward, chats in your HR project start from your handbook and templates.

Connect Google Drive or Microsoft 365

A connector gives Claude access to a tool your team already uses, such as Google Drive. Claude can then search and read your policies and templates there, with the same permissions you have, so you don’t have to upload each file. Depending on your permission setting, Claude asks for your approval before an action such as changing a record. You can also browse all HR connectors.

  • Google Drive: the handbook, its addenda, and your onboarding template in Drive.
  • Microsoft 365: the same, if your policy library is in SharePoint or OneDrive.
  • Gusto: headcount and people data for reports.
  • BambooHR: employee records, time off, and reports.

Create a People team project

A project keeps the files and instructions you reuse in one place, and each chat you start there uses them. The example below is a project for your employee handbook. You could also make one for onboarding, a review cycle, or benefits enrollment.

  1. Open Projects and click New project.
  2. Name the project. If you see a Project coordinator switch, make sure it’s off so you can share the project with your team. Then click Create project.
  3. Add your own versions of the files shown below, or the closest files you have. Copy the instructions below into your project’s instructions, and change the details to match your team.
  4. From now on, start new chats about HR work in this project.

On Team and Enterprise plans you can share the project with your People partners, so everyone works from the same handbook and the same rules. Other members can’t see your chats in the project unless you share them. They can open its files, so leave out pay, health, and performance details about a person.

People team handbook

Instructions

Answer only from the documents in this project. Quote the section you used, with its heading. Say which employee group and location each answer applies to, and say plainly when the documents don’t cover something.

Keep the policy’s own wording on entitlements (“may,” “up to”). Do not recommend a decision about a person.

Files (4)

  • employee-handbook-2026.pdf
  • uk-and-california-leave-addenda.pdf
  • onboarding-plan-template.docx
  • hiring-manager-notes.docx
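Because other members can open a shared project’s files, a quick keyword screen before you upload can help catch pay, health, or performance details. This is a minimal sketch, assuming you have already copied a file’s text out as plain text. The keyword lists, the flag_sensitive function, and the sample notes are hypothetical, and you would adjust them to your own vocabulary.

```python
import re

# Assumption: hypothetical keywords for each category to keep out of shared files.
SENSITIVE_TERMS = {
    "pay": ["salary", "bonus", "base pay"],
    "health": ["diagnosis", "sick note", "medical condition"],
    "performance": ["performance rating", "improvement plan"],
}


def flag_sensitive(text):
    """Return (line number, category, term) for each whole-word match, ignoring case."""
    hits = []
    for number, line in enumerate(text.splitlines(), start=1):
        for category, terms in SENSITIVE_TERMS.items():
            for term in terms:
                if re.search(rf"\b{re.escape(term)}\b", line, re.IGNORECASE):
                    hits.append((number, category, term))
    return hits


# Hypothetical text from a hiring manager's notes.
notes = "Starts in London on Monday 21 September.\nAgreed salary is in the offer letter."
print(flag_sensitive(notes))  # [(2, 'pay', 'salary')]
```

A keyword match only points you to a line to read. A handbook may mention salary in general terms without naming anyone, and a note can reveal something personal without using any listed word, so read each file yourself before you share the project.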

Add the Human Resources plugin

A skill is a saved set of instructions for one task, such as your onboarding checklist. The Human Resources plugin adds a set of HR skills at once. Once you’ve added it, you can use these skills in any chat by typing / and the skill’s name. You can also customize the plugin so its skills follow your team’s process.

Human Resources: Streamline people operations, including recruiting, onboarding, performance reviews, compensation analysis, and policy guidance.

  • /policy-lookup: Find and explain company policies in plain language.
  • /onboarding: Generate an onboarding checklist and first-week plan for a new hire.

2. Try it on a real task

A good first task is one you’ve done several times before, so you know what a good result looks like. For instance, when someone joins, you may need to build a first-week plan from your onboarding template and the hiring manager’s notes. The hiring manager will work from the plan, so ask for it as a doc.

Open a chat in the project and send a message like this one. Change the role, location, and date to match your next hire or a recent one.

Message to send in your People team project, labeled by what each part covers:

  • Who it’s for, in what form: “Draft the first-week plan for our new Senior Data Engineer, who starts in London on Monday 21 September. Make it a doc I can share with the hiring manager to edit.”

  • Sources to use and cite: “Build it from our onboarding template and the hiring manager’s notes in this project, and use the leave addendum for London. Only name systems and people that appear in those files, and cite the files you used.”

  • Assumptions and gaps: “List any assumptions you made at the end. Where something is missing or the hiring manager still has to confirm it, say so in the plan instead of filling it in.”

The plan opens beside the chat as a doc you can edit.

Read and evaluate the plan

Once Claude gives you a result, read and evaluate it before you use or share it. Ask Claude to cite its sources, so you can trace each point. Ask it to state its assumptions, so you can see where context may be missing. The message above asks for both.

Check the result in this order:

  1. Open each file the plan cites, and confirm that the dates, names, and systems match.
  2. Check that the plan uses the leave addendum for the hire’s location.
  3. Compare it with a plan you wrote for an earlier hire.
  4. Ask the hiring manager about each item marked “to confirm.”

When something is wrong, tell Claude in the same chat and ask it to correct the plan.
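Parts of these checks are mechanical, and a short script can show what they look for. This is a minimal sketch, assuming the plan is copied out as plain text, cites files by their exact names, and writes the start date as “Monday 21 September.” The review_plan function, the sample plan, the file it-setup-guide.pdf, and the year 2026 are assumptions for illustration.

```python
import re
from datetime import date

LEAVE_ADDENDA = "uk-and-california-leave-addenda.pdf"
PROJECT_FILES = {
    "employee-handbook-2026.pdf",
    LEAVE_ADDENDA,
    "onboarding-plan-template.docx",
    "hiring-manager-notes.docx",
}


def review_plan(plan, start):
    """Hypothetical helper: collect the points a reviewer should look at first."""
    # Assumption: citations appear as exact .pdf or .docx file names.
    cited = set(re.findall(r"[\w-]+\.(?:pdf|docx)", plan))
    # Build the date text from the calendar, so a wrong weekday fails to match.
    start_text = f"{start:%A} {start.day} {start:%B}"
    return {
        "unknown_files": sorted(cited - PROJECT_FILES),
        "cites_leave_addenda": LEAVE_ADDENDA in cited,
        "start_date_found": start_text in plan,
        "to_confirm": [
            line.strip() for line in plan.splitlines() if "to confirm" in line.lower()
        ],
    }


# Hypothetical plan text; it-setup-guide.pdf is deliberately not in the project.
sample_plan = """Start: Monday 21 September
Laptop pickup: to confirm
Sources: onboarding-plan-template.docx, it-setup-guide.pdf"""

report = review_plan(sample_plan, date(2026, 9, 21))  # Assumption: the year is 2026.
print(report)
```

For this sample, the report flags a cited file that isn’t in the project, a missing citation for the leave addenda, and one item to raise with the hiring manager. It can’t tell whether the plan used the UK section of the addenda correctly or how it compares with an earlier plan, so those checks still need your reading.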

Anthropic’s AI Fluency course calls this kind of evaluation discernment. It helps you keep a high standard for work that affects people, and understand the plan well enough to explain it. Claude can prepare what a decision needs, and decisions about people stay with you.

Share the plan with your team

With Claude Docs, you can share the plan and edit it with your team directly in Claude. Other people can’t open the plan until you share it.

Click Share, add people such as the hiring manager, and give them edit access. They can edit the plan or leave a comment. To ask Claude for a change, reply to a comment with Send to Claude checked. Claude can then make the edit in the doc.

The examples on this page use fictional companies, people, and figures.

3. Keep what worked for next time

The next hire needs the same plan with different details, so save the request as a skill.

Save the request as a skill

  1. In the same chat, send a message like the one below. It turns your conversation into a repeatable skill called first-week-plan.
  2. Save the skill when Claude finishes. If skills are off for you, keep your first message and reuse it instead.
  3. Test it once. In a new chat in the project, type /first-week-plan with the same details, and compare the two plans.
  4. For the next hire, replace the manager’s notes in the project, then type /first-week-plan and the details.

Message to send in the same chat:

“Turn this request into a skill called first-week-plan. It should ask for the new hire’s name, role, location, and start date, build the plan from our onboarding template, the hiring manager’s notes, and the leave addendum for that location, mark anything still to confirm, cite the files it used, and list assumptions at the end. It should not send invitations or messages.”

/first-week-plan: Draft a new hire’s first-week plan from the team template.
  1. Ask for the new hire’s name, role, location, and start date.
  2. Build the plan from the onboarding template, the hiring manager’s notes, and the leave addendum for that location.
  3. Mark anything still to confirm, cite the files used, and list assumptions at the end.
  4. Create the plan as a doc. Do not send invitations or messages.
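The skill itself is a saved set of instructions, but the order of its steps can be sketched in code: ask first, build from the sources, and mark gaps instead of filling them. This is an illustration of that logic, not how Claude runs a skill. The first_week_plan function, the template items, the notes, the sample hire, and the mapping from London to the UK addendum are all assumptions.

```python
REQUIRED_DETAILS = ("name", "role", "location", "start_date")
# Assumption: hypothetical mapping from a hire's location to a leave addendum.
ADDENDUM_BY_LOCATION = {"London": "UK"}


def first_week_plan(hire, template_items, manager_notes):
    """Hypothetical model of the skill's steps; it drafts content and sends nothing."""
    # Step 1: ask for any missing detail before drafting.
    missing = [field for field in REQUIRED_DETAILS if not hire.get(field)]
    if missing:
        return {"ask_for": missing}

    # Steps 2 and 3: fill template items from the notes and mark the gaps.
    items = [f"{item}: {manager_notes.get(item, 'to confirm')}" for item in template_items]
    sources = ["onboarding-plan-template.docx", "hiring-manager-notes.docx"]
    assumptions = []
    region = ADDENDUM_BY_LOCATION.get(hire["location"])
    if region:
        sources.append("uk-and-california-leave-addenda.pdf")
        assumptions.append(f"{hire['location']} uses the {region} leave addendum")
    else:
        items.append("Leave addendum: to confirm")

    # Step 4: return the content that would go into the doc.
    return {"items": items, "sources": sources, "assumptions": assumptions}


# Hypothetical inputs.
hire = {
    "name": "New hire",
    "role": "Senior Data Engineer",
    "location": "London",
    "start_date": "Monday 21 September",
}
plan = first_week_plan(hire, ["Buddy", "Laptop pickup"], {"Buddy": "assigned"})
print(plan["items"])  # ['Buddy: assigned', 'Laptop pickup: to confirm']
```

The design choice to notice is the default: when the notes or addenda don’t cover something, the plan says “to confirm” rather than guessing.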

Share the skill with your team

On Team and Enterprise plans, unless skill sharing is off for your organization, you can share a skill with others, such as your People partners, or publish it to your organization if your admin allows it. Once partners turn the skill on, they can produce the plan the same way.

4. Where to go next