Getting started with Claude for legal

What Claude can do for legal teams, how to set it up with your playbook and tools, and how to try a first task with your team.

15 min · Claude

Legal work depends on close reading and consistent positions, and the decision belongs to a lawyer. A large share of what reaches a legal team is routine, and it still takes time to read carefully.

Claude can do the first read. Working from your own playbook and documents, it can quote the text behind each finding and say when it finds nothing on a point, so more of your time can go to the questions that need judgment. With your playbook in place, you can run a review with your team and give the other reviewers the same process.

Once Claude has access to your legal tools and documents, it can help you create:

  • First reviews against your own positions: a review of an NDA, a vendor agreement, or a policy draft, with each clause quoted.
  • Reviews your team can question and correct: the deal owner can ask a question in a comment, and you can have Claude make the change.
  • Work that follows your playbook: a project can hold your files and instructions, such as standard positions and fallback clauses.
  • Routine reviews, saved for next time: a first review of an NDA or a vendor agreement, saved as a skill your team can run.

1. Get set up once

After setup, chats in your legal project start from your playbook, without you pasting anything in.

Connect Microsoft 365, iManage, or Ironclad

A connector gives Claude access to a tool your team already uses, such as your document system. Claude can then find and read the agreements it needs, so you don’t have to download and upload them first.

  • Add connectors: connect your document system first, then the place where your signed agreements are stored.
  • Permissions: in each connected tool, Claude works through your account, so it has the same access you do.
  • Approvals: depending on your permission setting, Claude asks for your approval before an action such as sending a document for signature.

Connectors to start with:

  • Microsoft 365: agreements and memos in SharePoint or OneDrive.
  • iManage: the same documents, if your team files them by matter in iManage.
  • Ironclad: signed agreements, so Claude can find the NDA you already have with a company.
  • Docusign: agreements your team has sent or signed in Docusign.

The Claude for legal collection lists more connectors, including NetDocuments.

Put your playbook in a project

A project keeps the files and instructions you reuse in one place, and each chat you start there uses them. The example below is a project for your NDA playbook. You could also make one for another agreement type, a single matter, or a policy area such as privacy.

  1. Open Projects and click New project.
  2. Name the project. If you see a Project coordinator switch, make sure it’s off so you can share the project with your team. Then click Create project.
  3. Add your own versions of the files shown below, or the closest files you have. Copy the instructions below into your project’s instructions, and change the details to match your team.
  4. From now on, start new chats about NDA reviews in this project.

On Team and Enterprise plans, share the project with the other reviewers so the team works from the same files. Reserve Can edit for the people who maintain the playbook, because editors can also change who has access. Everyone you share the project with can open its files, so keep counterparty drafts out of the project files and attach each draft to a chat instead. Under Anthropic’s commercial terms, customer content on those plans is not used to train its models by default.

NDA playbook

Instructions

We sign as the receiving party unless I say otherwise. Review only against the positions in nda-playbook-v3.docx, and read the whole agreement, schedules included, before you report anything.

If the agreement refers to a document you can’t open, name it. Do not state a legal conclusion the playbook doesn’t support.

Files (3)

  • nda-playbook-v3.docx
  • form-nda.docx
  • fallback-clauses.docx

NDA triage and contract review are already written as skills in the Legal plugin. A skill teaches Claude to do one task your team’s way. Once you’ve added the plugin, you can use its skills in any chat by typing / and the skill’s name. You can also customize the plugin so its skills follow your team’s process.

Legal: Speed up contract review, NDA triage, and compliance workflows for in-house legal teams. Draft legal briefs, organize precedent research, and manage institutional knowledge.

  • /triage-nda: Rapidly triage an incoming NDA and classify it as GREEN (likely standard), YELLOW (counsel review), or RED (full legal review).
  • /review-contract: Review a contract against your organization’s negotiation playbook: flag deviations, generate redlines, provide business impact analysis.

Add Claude for Word

Your edits go back to the counterparty as tracked changes in a Word file. Claude for Word works in the open document. In tracked changes mode, each edit is a revision you can accept or reject in Word’s native review pane.
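
If you want a plain list of the revisions before the file goes back, here is a minimal sketch in Python. A .docx file is a zip archive, and tracked insertions and deletions appear in word/document.xml as w:ins and w:del elements. The function name and the sample text are hypothetical, and the script is not part of Claude for Word.

```python
import io
import xml.etree.ElementTree as ET
import zipfile

NS = "http://schemas.openxmlformats.org/wordprocessingml/2006/main"
W = "{" + NS + "}"


def tracked_changes(docx):
    """Hypothetical helper: return (kind, author, text) for each revision."""
    with zipfile.ZipFile(docx) as archive:
        root = ET.fromstring(archive.read("word/document.xml"))
    changes = []
    for element in root.iter():
        if element.tag == W + "ins":
            kind, text_tag = "insert", W + "t"
        elif element.tag == W + "del":
            kind, text_tag = "delete", W + "delText"
        else:
            continue
        text = "".join(node.text or "" for node in element.iter(text_tag))
        if text:  # skip revisions with no text, such as paragraph marks
            changes.append((kind, element.get(W + "author"), text))
    return changes


# Assumption: a made-up clause with one deletion and one insertion.
SAMPLE = (
    f'<w:document xmlns:w="{NS}"><w:body><w:p>'
    '<w:r><w:t>The term is </w:t></w:r>'
    '<w:del w:author="Reviewer"><w:r><w:delText>five</w:delText></w:r></w:del>'
    '<w:ins w:author="Reviewer"><w:r><w:t>two</w:t></w:r></w:ins>'
    '<w:r><w:t> years.</w:t></w:r>'
    '</w:p></w:body></w:document>'
)

# Build an in-memory archive that stands in for a real .docx file.
buffer = io.BytesIO()
with zipfile.ZipFile(buffer, "w") as sample_archive:
    sample_archive.writestr("word/document.xml", SAMPLE)

print(tracked_changes(buffer))
# [('delete', 'Reviewer', 'five'), ('insert', 'Reviewer', 'two')]
```

To run it on a real draft, pass the file path instead of the buffer. The sketch reads only the document body, so it skips headers, footers, footnotes, moved text, and formatting changes. Word’s review pane is still the place to accept or reject each edit.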

2. Try it on a real task

With your tools connected and your playbook added to the project, Claude has the context it needs to work on your legal tasks.

A good first task draws on these sources and is easy to check. For instance, when a counterparty sends an NDA, you may need to review it against your positions and send back a redline. Choose an NDA you negotiated recently, so you can compare the result with your own redline. Try asking for:

  • A review doc: teammates, such as the deal owner, read the recommendation and ask questions in comments.
  • A redline in Word: once you agree with the findings, open the counterparty’s draft in Word and ask for the edits there.

In the project, start a chat, attach the counterparty’s draft, and send a message like this one.

Review doc

The form, and the recommendation first

Review the attached counterparty NDA against the playbook in this project. Write the review as a doc the deal owner can ask questions in. Start it with a recommendation: sign as is, sign with changes, or escalate.

A quote and a section number to check

For each playbook position, cite the clause by quoting it with its section number, say whether the draft meets our position, and rate the risk high, medium, or low. Where it deviates, give our fallback wording and one plain-English line on what the clause means for the deal team.

What Claude could not find or decide

Where no clause addresses a position, write “no clause found” and name the sections you read. List what needs a lawyer’s decision. End with your sources and the assumptions you made.
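
The message above sets a fixed shape for each finding. As a minimal sketch of that shape, the Python below lists what a finding is still missing. The Finding class, its field names, and the sample clause are hypothetical. They assume you copy findings out of the review by hand, and they are not a format Claude outputs.

```python
from dataclasses import dataclass, field

RISKS = {"high", "medium", "low"}
NO_CLAUSE = "no clause found"


@dataclass
class Finding:
    """Hypothetical record of one playbook position in the review."""
    position: str
    quote: str
    section: str = ""
    meets: bool = False
    risk: str = ""
    fallback: str = ""
    plain_english: str = ""
    sections_read: list = field(default_factory=list)


def missing_parts(finding):
    """Return the parts the message asks for that this finding lacks."""
    if finding.quote == NO_CLAUSE:
        # A gap must name the sections that were read.
        return [] if finding.sections_read else ["sections read"]
    missing = []
    if not finding.quote:
        missing.append("quote")
    if not finding.section:
        missing.append("section number")
    if finding.risk not in RISKS:
        missing.append("risk rating")
    if not finding.meets:
        # A deviation also needs fallback wording and a line for the deal team.
        if not finding.fallback:
            missing.append("fallback wording")
        if not finding.plain_english:
            missing.append("plain-English line")
    return missing


# Assumption: a made-up deviation with a quote, a section, and a rating only.
term = Finding("Term", "five (5) years", section="4", risk="medium")
print(missing_parts(term))  # ['fallback wording', 'plain-English line']
```

This checks only that each part is present. Whether the rating and the fallback are right is still your call.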

Read and evaluate the review

Once Claude gives you a result, read and evaluate it before you use or share it. Ask Claude to cite its sources, so you can trace each point. Ask it to state its assumptions, so you can see where context may be missing. The message above asks for both.

Check the result in this order:

  1. Find each quoted clause in the draft, and confirm the wording and the section number.
  2. Where the review says “no clause found,” search the draft yourself.
  3. Compare the findings with your own redline from that negotiation.
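
The first two checks are mostly text search, so a short script can help with a long draft. This is a minimal sketch, assuming you have the draft as plain text split by section number. The function names, the sample clauses, and the keywords are hypothetical.

```python
import re

# Map curly quotes to straight quotes so typography doesn't cause a miss.
QUOTES = str.maketrans("\u201c\u201d\u2018\u2019", "\"\"''")


def normalize(text):
    """Straighten quotes and collapse runs of whitespace."""
    return re.sub(r"\s+", " ", text.translate(QUOTES)).strip()


def check_quote(sections, section, quote):
    """Check 1: confirm the wording and the cited section number."""
    needle = normalize(quote)
    hits = [num for num, body in sections.items() if needle in normalize(body)]
    if section in hits:
        return "ok"
    if hits:
        return "wrong section, found in " + ", ".join(hits)
    return "wording not found"


def search_draft(sections, keywords):
    """Check 2: list sections that mention any keyword, ignoring case."""
    return [
        num for num, body in sections.items()
        if any(word.lower() in normalize(body).lower() for word in keywords)
    ]


# Assumption: a made-up draft, keyed by section number.
draft = {
    "4": "This Agreement continues for five (5)\nyears.",
    "7": "Recipient shall not solicit employees of Discloser.",
}

print(check_quote(draft, "4", "five (5) years"))  # ok
print(check_quote(draft, "3", "five (5) years"))  # wrong section, found in 4
print(search_draft(draft, ["solicit", "hire"]))   # ['7']
```

An empty keyword search doesn’t prove the clause is absent, because the draft may use different words. Read the likely sections as well.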

When something is wrong, tell Claude in the same chat and ask it to correct the review.

Anthropic’s AI Fluency course calls this kind of evaluation discernment. Where the playbook is silent, the position is yours to set.

Share the review with your team

Using Claude Docs, you can share the review and edit it with your team directly in Claude. Other people can’t open the doc until you share it.

Click Share and give edit access to the people who need it, such as the deal owner. To ask about a situation the review didn’t cover, they can select the text, click Comment, uncheck Send to Claude, and post a question for you. When the review needs a change, reply in the thread with Send to Claude checked and say what to change. Claude can then make the edit in the doc.

The examples on this page use fictional companies, people, and figures.

3. Keep what worked for next time

Save the review as a skill, then share it with your team.

Save the review as a skill

A skill records a workflow so you can run similar tasks the same way later. Say you’ve reviewed an NDA against your playbook and followed up with Claude until the review met your standards. You can save that process as a skill, so Claude can apply the same steps to the next NDA.

The plugin’s /triage-nda sorts an NDA by how much review it needs. Your own skill runs your playbook’s steps.

  1. In the same chat, send a message like the one after these steps. It turns your conversation into a repeatable skill called nda-first-review.
  2. Save the skill when Claude finishes. If skills are off for you, keep your first message and reuse it instead.
  3. Test it once. In a new chat in the project, attach the same NDA, type /nda-first-review, and compare the two reviews.
  4. For the next NDA, start a new chat in the project, attach the new draft, and type /nda-first-review.

Save the way you did this review as a skill named nda-first-review, so any reviewer on my team can run it on a new NDA. Keep every step and its order. The skill must never send, sign, or forward anything.

/nda-first-review: Review an inbound NDA against the team playbook.
  1. Read the whole agreement, schedules included, as the receiving party.
  2. For each playbook position, quote the clause with its section number, say whether it meets the position, and rate the risk.
  3. For a deviation, give the fallback wording and one plain-English line for the deal team. For a gap, write “no clause found” and name the sections read.
  4. Start with a recommendation, list what needs a lawyer’s decision, and end with sources and assumptions.
  5. Create the review as a doc. Do not send, sign, or forward anything.
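
Testing the skill means comparing two reviews of the same NDA. The wording will likely differ between runs, so it can help to compare only the section, the verdict, and the risk for each position. Here is a minimal sketch, assuming you copy those values out of each review by hand. The function name and the sample values are hypothetical.

```python
def compare_reviews(first, second):
    """Hypothetical helper: map each differing position to both findings.

    None means that review has no entry for the position.
    """
    differences = {}
    for position in sorted(first.keys() | second.keys()):
        before, after = first.get(position), second.get(position)
        if before != after:
            differences[position] = (before, after)
    return differences


# Assumption: made-up findings as (section, meets position, risk).
corrected_review = {
    "Term": ("4", False, "medium"),
    "Governing law": ("9", True, "low"),
    "Non-solicit": ("7", False, "high"),
}
skill_review = {
    "Term": ("4", False, "low"),
    "Governing law": ("9", True, "low"),
}

for name, (before, after) in compare_reviews(corrected_review, skill_review).items():
    print(name, before, after)
# Non-solicit ('7', False, 'high') None
# Term ('4', False, 'medium') ('4', False, 'low')
```

A missing position or a changed rating may mean the skill dropped a step or one of your corrections, so check it before you share the skill.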

Share the skill with your team

A skill packages your process, so others can run it on their own NDAs and get reviews in the same format. On Team and Enterprise plans, share the skill with the other reviewers, unless skill sharing is off for your organization. Shared skills are view-only, so each reviewer who turns the skill on and types /nda-first-review runs the steps you wrote.

4. Where to go next