What is Claude for Life Sciences?
Claude for Life Sciences adds specialized capabilities to Claude for life sciences researchers and organizations. It connects Claude to the data sources, tools, and systems that teams use daily across R&D, clinical operations, and regulatory affairs, eliminating the need to toggle between platforms and enabling insights that span your entire product lifecycle. The result: shorter timelines from discovery through approval, with the rigor and traceability these workflows demand.
How do I access life sciences tools and features?
Individuals can access Claude for Life Sciences features and tools from a Claude Pro(opens in new tab), Claude Max(opens in new tab), or Claude Ultra(opens in new tab) account, and teams can access through Claude for Work(opens in new tab). For questions about Claude for Life Sciences for enterprise contact our Sales team(opens in new tab).
Connectors for the life sciences development cycle
Through Model Context Protocol (MCP) connectors and desktop extensions, Claude connects directly to leading platforms and databases, so you can query data in natural language and receive responses with source citations.
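MCP messages use JSON-RPC 2.0, so a natural-language question can reach a connector as a structured `tools/call` request. The minimal sketch below builds such a request and reads the text out of a reply. The tool name `search_articles`, its `query` argument, the helper functions, and the reply text are hypothetical; each connector defines its own tools.

```python
import json


def build_tool_call(request_id: int, tool: str, arguments: dict) -> str:
    """Hypothetical helper: serialize an MCP tools/call request as JSON-RPC 2.0."""
    return json.dumps({
        "jsonrpc": "2.0",
        "id": request_id,
        "method": "tools/call",
        "params": {"name": tool, "arguments": arguments},
    })


def extract_text(response: str) -> list[str]:
    """Hypothetical helper: collect the text items from a tools/call result."""
    content = json.loads(response)["result"]["content"]
    return [item["text"] for item in content if item["type"] == "text"]


# Assumption: the tool name and its argument are invented for illustration.
request = build_tool_call(1, "search_articles", {"query": "CRISPR off-target effects"})

# Assumption: placeholder reply, not output from a real connector.
reply = json.dumps({
    "jsonrpc": "2.0",
    "id": 1,
    "result": {"content": [{"type": "text", "text": "Placeholder summary [source: record-1]"}]},
})

print(request)
print(extract_text(reply))
```

You do not write these messages yourself when using a connector; the sketch only shows what the exchange can look like.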
Scientific research & discovery
- Benchling connects Claude to Benchling R&D platform data, so scientists can ask questions and receive clear summaries with links back to source experiments, notebooks, and structured records, all while maintaining existing access permissions.
- 10x Genomics* turns single-cell and spatial analysis into a simple, conversational workflow. Biologists can analyze their own sequencing data, while core labs can quickly run batch processing.
- PubMed provides access to millions of biomedical research articles and clinical studies, allowing Claude to read abstracts and full papers to clarify experimental approaches, identify key findings, determine novelty and applicability, and surface specific papers for deeper exploration.
- Synapse.org allows researchers to discover biomedical data across all of Synapse and see the structure of projects, and lets authorized users retrieve information on their data assets.
- BioRender searches BioRender's extensive collection of scientific figure templates and icons for relevant content so you can create figures faster.
- Scholar Gateway by Wiley provides authenticated access to the most relevant snippets of scientific research papers for use within Claude.
- bioRxiv / medRxiv gives Claude access to the bioRxiv and medRxiv preprint servers, enabling researchers to search, retrieve, and analyze non-peer-reviewed manuscripts in the biological and health sciences before formal journal publication.
- ChEMBL gives Claude access to a manually curated repository of bioactive molecules with drug-like properties, their biological targets, and quantitative activity measurements.
- ToolUniverse* gives Claude access to a library of 600+ vetted scientific tools to explore large hypothesis spaces, compare competing hypotheses, and iterate through fast-to-slow cycles of analysis.
- Owkin powers Pathology Explorer, an Owkin AI agent that transforms H&E pathology slides into queryable insights for drug discovery, drug development, and clinical research.
- Open Targets gives Claude access to the Open Targets Platform for identifying and prioritizing therapeutic drug targets based on disease associations.
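To show how a literature search can lead back to citable sources, here is a minimal sketch using NCBI's public E-utilities search endpoint for PubMed. Using E-utilities is an assumption for illustration, not a description of how the PubMed connector is built. The helper names are hypothetical, the response is a placeholder, and no network call is made.

```python
import json
from urllib.parse import urlencode

# Assumption: the public NCBI endpoint stands in for whatever the connector uses.
ESEARCH_URL = "https://eutils.ncbi.nlm.nih.gov/entrez/eutils/esearch.fcgi"


def build_search_url(term: str, max_results: int = 5) -> str:
    """Hypothetical helper: build a PubMed search URL that requests JSON."""
    params = {"db": "pubmed", "term": term, "retmode": "json", "retmax": max_results}
    return f"{ESEARCH_URL}?{urlencode(params)}"


def citation_links(body: str) -> list[str]:
    """Hypothetical helper: turn the returned PubMed IDs into article links."""
    ids = json.loads(body)["esearchresult"]["idlist"]
    return [f"https://pubmed.ncbi.nlm.nih.gov/{pmid}/" for pmid in ids]


url = build_search_url("single cell AND quality control")

# Assumption: placeholder IDs, not results for the query above.
sample_body = json.dumps({"esearchresult": {"idlist": ["1", "2"]}})

print(url)
print(citation_links(sample_body))
```

Keeping the record IDs next to a summary is what lets a reader trace each statement to its source.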
Clinical operations & regulatory
- Medidata, a leader in clinical trial solutions, lets customers connect Claude to their Medidata platform data.
- ClinicalTrials.gov gives Claude access to the NIH/NLM registry of 500,000+ clinical studies to search trials, analyze endpoints, and support research operations.
*Available as desktop extensions in the Claude Desktop app.
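Searching trials and analyzing endpoints can be sketched against the public ClinicalTrials.gov API (v2), which is the API the connector queries. The helper names are hypothetical, the study record is a placeholder, and no network call is made.

```python
from urllib.parse import urlencode

# ClinicalTrials.gov's RESTful API v2, which the connector queries.
STUDIES_URL = "https://clinicaltrials.gov/api/v2/studies"


def build_trial_query(condition: str, status: str, page_size: int = 10) -> str:
    """Hypothetical helper: search by condition and overall status."""
    params = {
        "query.cond": condition,
        "filter.overallStatus": status,
        "pageSize": page_size,
    }
    return f"{STUDIES_URL}?{urlencode(params)}"


def primary_endpoints(page: dict) -> dict[str, list[str]]:
    """Hypothetical helper: map each NCT ID to its primary outcome measures."""
    endpoints = {}
    for study in page.get("studies", []):
        protocol = study["protocolSection"]
        nct_id = protocol["identificationModule"]["nctId"]
        # Fall back to an empty list when a record has no outcomes section.
        outcomes = protocol.get("outcomesModule", {}).get("primaryOutcomes", [])
        endpoints[nct_id] = [outcome["measure"] for outcome in outcomes]
    return endpoints


query = build_trial_query("melanoma", "RECRUITING")

# Assumption: placeholder record, not a real trial.
sample_page = {"studies": [{"protocolSection": {
    "identificationModule": {"nctId": "NCT00000000"},
    "outcomesModule": {"primaryOutcomes": [{"measure": "Placeholder endpoint"}]},
}}]}

print(query)
print(primary_endpoints(sample_page))
```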
Claude also includes connectors to other workplace and productivity platforms, such as Microsoft 365, Gmail, Google Drive, Box, Databricks, and Slack. Explore all available Claude connectors.
You can also add custom connectors to link Claude directly to the tools and data sources that matter most to your workflows. Learn more about setting up custom connectors.
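A minimal sketch of the core logic in a custom connector, assuming it is an MCP server: it advertises a tool through `tools/list` and answers `tools/call`. The tool `get_sample_status`, the `SAMPLES` table, and the `handle` function are hypothetical. The sketch leaves out initialization, transport, and authentication, which a working connector would need.

```python
# Assumption: an in-memory table stands in for an internal lab system.
SAMPLES = {"S-001": "sequenced", "S-002": "awaiting QC"}

# Hypothetical tool definition; inputSchema is a JSON Schema for the arguments.
TOOL = {
    "name": "get_sample_status",
    "description": "Look up the processing status of a sample by ID.",
    "inputSchema": {
        "type": "object",
        "properties": {"sample_id": {"type": "string"}},
        "required": ["sample_id"],
    },
}


def handle(request: dict) -> dict:
    """Hypothetical dispatcher for two MCP methods, using JSON-RPC 2.0 replies."""
    reply = {"jsonrpc": "2.0", "id": request["id"]}
    method = request["method"]
    if method == "tools/list":
        reply["result"] = {"tools": [TOOL]}
    elif method == "tools/call":
        params = request["params"]
        if params["name"] != TOOL["name"]:
            reply["error"] = {"code": -32602, "message": "Unknown tool"}
        else:
            status = SAMPLES.get(params["arguments"]["sample_id"])
            # A failed lookup is reported in the result so the model can see it.
            reply["result"] = {
                "content": [{"type": "text", "text": status or "Sample not found"}],
                "isError": status is None,
            }
    else:
        reply["error"] = {"code": -32601, "message": "Method not found"}
    return reply


response = handle({
    "jsonrpc": "2.0",
    "id": 1,
    "method": "tools/call",
    "params": {"name": "get_sample_status", "arguments": {"sample_id": "S-001"}},
})
print(response["result"]["content"][0]["text"])  # prints "sequenced"
```

The tool description and input schema matter because the model relies on them to decide when to call the tool and with which arguments.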
Common research & discovery use cases
- Advanced data analysis and hypothesis generation: Synthesize multi-source data to accelerate discovery cycles from weeks to hours.
- Literature synthesis with citations: Access abstracts and full papers to clarify experimental approaches, identify key findings, determine novelty and applicability, and surface specific papers for deeper exploration.
- Protocol optimization: Generate optimized protocols by synthesizing literature, successful existing protocols, and experimental best practices.
- Single-cell data processing: Condense days of bioinformatics and computational analysis into minutes with automated cell population identification. Check out the single-cell-rna-qc skill, which lets Claude perform quality control on single-cell RNA-seq data using scverse best practices.
- Experimental design automation: Generate experimental designs informed by the literature.
- Figure interpretation and analysis: Accelerate figure creation and analysis with automated visualization.
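To make the single-cell quality control use case concrete, here is a minimal sketch of one common filtering technique: dropping cells whose metrics fall too many median absolute deviations (MADs) from the median. It is not the single-cell-rna-qc skill's implementation. The helper names, the thresholds (5 and 3 MADs), and the toy values are assumptions.

```python
import math
from statistics import median


def mad_bounds(values: list[float], n_mads: float) -> tuple[float, float]:
    """Hypothetical helper: return median -/+ n_mads * MAD."""
    center = median(values)
    mad = median(abs(v - center) for v in values)
    return center - n_mads * mad, center + n_mads * mad


def cells_to_keep(total_counts: list[int], pct_mito: list[float]) -> list[int]:
    """Hypothetical helper: return indices of cells that pass both filters."""
    # Log-transform counts so the bounds reflect relative differences.
    log_counts = [math.log1p(c) for c in total_counts]
    low, high = mad_bounds(log_counts, 5)    # assumption: 5 MADs, both sides
    _, mito_high = mad_bounds(pct_mito, 3)   # assumption: 3 MADs, upper side only
    return [
        i for i, (count, mito) in enumerate(zip(log_counts, pct_mito))
        if low <= count <= high and mito <= mito_high
    ]


# Assumption: toy values for six cells, not real measurements.
total_counts = [5000, 5200, 4800, 5100, 300, 4900]
pct_mito = [3.0, 4.0, 3.5, 25.0, 4.5, 3.0]

print(cells_to_keep(total_counts, pct_mito))  # prints [0, 1, 2, 5]
```

Cell 3 is dropped for its high mitochondrial percentage and cell 4 for its low total count. The median and MAD are less sensitive to extreme cells than the mean and standard deviation, so the outliers have little effect on the cutoffs meant to catch them.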