Getting started with Claude for marketing

What Claude can do for marketing teams, how to set it up with your brand and channel tools, and how to try a first task with your team.

15 min · Claude

Marketing work mixes writing, design, and data. A launch needs copy, graphics, and a readout of the results.

Claude can help with each of these. With your brand guidelines and approved wording, it can draft on-brand copy and lay out on-brand designs. With your channel tools connected, it can build the readout. Once that setup is in place, you can finish a launch task with your team and reuse what worked.

What Claude can do in your marketing work

After you give Claude access to your marketing tools and files, it can help you create:

  • On-brand work in the format you need: for example, launch graphics, a campaign brief, or a results deck, made to your brand guidelines.

  • Pieces your team can review in one place: others can edit the design directly or leave a comment asking Claude to make the change.

  • Work that follows your brand and approved wording: a project can hold your files and instructions, such as guidelines and approved claims.

  • Recurring reports, ready on time: for example, a weekly channel readout or a monthly campaign report, saved as a skill or run on a schedule.

1. Get set up once

After setup, chats in your brand project include your brand guidelines and approved lines, so you don’t have to paste them in.

Connect HubSpot, Amplitude, and Google Drive

A connector gives Claude access to a tool your team already uses, such as HubSpot. Claude can then look up your channel numbers, so you don’t have to export and upload them first.

  • Add connectors: connect HubSpot and Amplitude first, then Google Drive.
  • Permissions: in each connected tool, Claude works through your account, so it has the same access you do.
  • Approvals: depending on your permission setting, Claude asks for your approval before an action such as saving a draft or changing a record. Scheduled tasks have their own approval mode, and a new one may be set to act without asking. After you create one, open it and check its mode.

What each connector brings in:

  • HubSpot: email results and campaign data for the launch readout.
  • Amplitude: sign-ups and product numbers for the Monday readout.
  • Canva: designs and templates your team keeps in Canva.
  • Google Drive: past launch decks, published posts, and your metric definitions.

If your team uses other tools, browse all marketing connectors.
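
The permission and approval rules above can be sketched as a small decision function. This is a rough model, not Claude’s actual logic: the mode labels, operation names, and the `outcome` helper are hypothetical, and it covers actions such as saving a draft or changing a record.

```python
# Hypothetical labels for illustration, not Claude's real setting names.
ASK, AUTO = "ask", "auto"


def outcome(my_access, tool, operation, chat_mode, task_mode=None):
    """Return what would happen to one action under this simplified model."""
    # Claude works through your account, so it can't exceed your access.
    if operation not in my_access.get(tool, set()):
        return "blocked"
    # A scheduled task uses its own mode instead of the chat setting.
    mode = task_mode if task_mode is not None else chat_mode
    # Depending on the mode, Claude asks before an action such as changing a record.
    if mode == ASK:
        return "asks first"
    return "runs"


# Made-up access: read and edit in HubSpot, read-only in Amplitude.
access = {"HubSpot": {"read", "edit"}, "Amplitude": {"read"}}

print(outcome(access, "HubSpot", "edit", ASK))                  # asks first
print(outcome(access, "HubSpot", "edit", ASK, task_mode=AUTO))  # runs
print(outcome(access, "Amplitude", "edit", AUTO))               # blocked
```

The second call shows why a new scheduled task needs a check: the same edit that prompts you in a chat can run without asking when the task’s own mode allows it.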

Create a brand project

A project keeps the files and instructions you reuse in one place, and each chat you start there uses them. The example below is a project for your brand. You could also make one for a single launch or a long-running campaign.

  1. Open Projects and click New project.
  2. Name the project. If you see a Project coordinator switch, make sure it’s off so you can share the project with your team. Then click Create project.
  3. Add your own versions of the files shown below, or the closest files you have. Mark the approved quote and numbers in the customer story. Copy the instructions below into your project’s instructions, and change the details to match your team.
  4. From now on, start new chats about launch work in this project.

On Team and Enterprise plans, you can share the project with your team, such as the channel leads, so they write from the same files. Everyone you share it with can open those files, so leave out anything embargoed that they shouldn’t see yet.

Example project: Brand voice

Instructions

Treat the brand guidelines as rules and use approved lines word for word. Take quotes, figures, and customer names only from the files in this project, and tell me when they don’t have what a piece needs.

Anything in a file marked DRAFT or EMBARGOED stays out of copy until I say it is public. Do not post or send anything.

Files (3)

  • approved-lines.md
  • brand-guidelines.pdf
  • q2-customer-story.docx
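
Before you add files to a shared project, you could screen them for the DRAFT and EMBARGOED markers named in the instructions above. This is a minimal sketch, assuming the files sit in one local folder. The `screen_folder` helper, the fall-pricing.md file, and the file contents are made up for illustration.

```python
import re
import tempfile
from pathlib import Path

# Match the markers only when they aren't part of a longer uppercase word.
MARKERS = re.compile(r"(?<![A-Z])(DRAFT|EMBARGOED)(?![A-Z])")
TEXT_SUFFIXES = {".md", ".txt"}  # Assumption: only these are read as text.


def screen_folder(folder):
    """Hypothetical helper: map each file name to a sharing verdict."""
    report = {}
    for path in sorted(Path(folder).iterdir()):
        if not path.is_file():
            continue
        # Uppercase the name so launch-draft.md is caught too.
        text = path.name.upper()
        readable = path.suffix.lower() in TEXT_SUFFIXES
        if readable:
            text += "\n" + path.read_text(encoding="utf-8")
        found = sorted(set(MARKERS.findall(text)))
        if found:
            report[path.name] = "hold: " + ", ".join(found)
        else:
            report[path.name] = "ok" if readable else "check by hand"
    return report


# Build a throwaway folder with placeholder files.
with tempfile.TemporaryDirectory() as tmp:
    folder = Path(tmp)
    (folder / "approved-lines.md").write_text("Example line.", encoding="utf-8")
    (folder / "fall-pricing.md").write_text("EMBARGOED for now", encoding="utf-8")
    (folder / "brand-guidelines.pdf").write_bytes(b"")
    report = screen_folder(folder)

for name, verdict in report.items():
    print(f"{name}: {verdict}")
```

The sketch doesn’t open PDF or Word files, so unless the file name carries a marker, it flags them for a manual check instead of passing them.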

Add the Marketing plugin

A brand review or a performance report follows the same steps each time. A skill is those steps written down for Claude. The Marketing plugin adds a set of marketing skills at once. Once you’ve added it, you can use these skills in any chat by typing / and the skill’s name. You can also customize the plugin so its skills follow your team’s process.

Marketing plugin: create content, plan campaigns, and analyze performance across marketing channels. Maintain brand voice consistency, track competitors, and report on what’s working.

  • /brand-review: review content against your brand voice, style guide, and messaging pillars.
  • /performance-report: build a marketing performance report with key metrics, trend analysis, wins and misses, and prioritized recommendations.
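
To make “steps written down” concrete, this sketch renders a short review process as skill text. It assumes a layout with a name and description at the top, followed by numbered steps. The layout, the naming rule, the `render_skill` helper, and the team-brand-review steps are assumptions, not the contents of the plugin’s skills.

```python
import json
import re


def render_skill(name, description, steps):
    """Hypothetical helper: format a process as skill text."""
    # Assumption: names use lowercase letters and digits joined by hyphens.
    if not re.fullmatch(r"[a-z0-9]+(-[a-z0-9]+)*", name):
        raise ValueError(f"unexpected skill name: {name!r}")
    numbered = "\n".join(f"{i}. {s}" for i, s in enumerate(steps, start=1))
    # Assumed layout: a YAML header, then the steps.
    # json.dumps quotes the description so a colon can't break the header.
    header = f"---\nname: {name}\ndescription: {json.dumps(description)}\n---"
    return f"{header}\n\n{numbered}\n"


skill_text = render_skill(
    "team-brand-review",  # Hypothetical name.
    "Review content against our brand rules.",
    [
        "Check the tone against the brand voice.",
        "Check spelling and formatting against the style guide.",
        "Check each claim against the messaging pillars.",
    ],
)
print(skill_text)
```

Customizing a skill for your team mostly means changing steps like these until they match your process.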

2. Try it on a real task

In your brand project, with your tools connected and your files added, Claude has the context it needs to work on your marketing tasks.

A good first task draws on your project files and is easy to check. For instance, try sending a message like the one below. It asks for a few designs for an upcoming launch, built from your brand guidelines, customer quotes, and messaging. Change the formats and file names to match your launch.

You can use Claude Design in any chat with Claude. With this message, the design opens beside the chat as three artboards on one canvas.

Name each artboard you need

Lay out the launch graphics for our fall release as one design that follows our brand guidelines, with three artboards: a LinkedIn square, a LinkedIn wide image, and a US Letter one-pager for sales. I’ll share it with the brand lead and the growth lead for comments.

Say which wording is approved

Use the quote and numbers marked approved in q2-customer-story.docx, with the customer’s name and title, and the product line from approved-lines.md word for word. In your reply, cite the paragraph or line each one came from.

Ask which words are Claude’s own

List any assumptions you made, including any wording that is yours. Where an artboard needs something those files don’t have, say so on the artboard and leave the space empty.

Send all three parts as one message in your Brand voice project.
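
The three parts of the message keep the same shape from launch to launch, so you could fill them from a template. This is a minimal sketch: the function and parameter names are hypothetical, and the wording is adapted from the example message.

```python
def join_items(items):
    """Join items as prose: 'a', 'a and b', or 'a, b, and c'."""
    if len(items) <= 2:
        return " and ".join(items)
    return ", ".join(items[:-1]) + ", and " + items[-1]


def build_message(launch, artboards, reviewers, story_file, lines_file):
    """Hypothetical helper: return the three-part launch design message."""
    parts = [
        # Part 1: name each artboard you need.
        f"Lay out the launch graphics for our {launch} as one design that "
        f"follows our brand guidelines, with these artboards: "
        f"{join_items(artboards)}. I'll share it with "
        f"{join_items(reviewers)} for comments.",
        # Part 2: say which wording is approved.
        f"Use the quote and numbers marked approved in {story_file}, with the "
        f"customer's name and title, and the product line from {lines_file} "
        f"word for word. In your reply, cite the paragraph or line each one "
        f"came from.",
        # Part 3: ask which words are Claude's own.
        "List any assumptions you made, including any wording that is yours. "
        "Where an artboard needs something those files don't have, say so on "
        "the artboard and leave the space empty.",
    ]
    return "\n\n".join(parts)


message = build_message(
    "fall release",
    ["a LinkedIn square", "a LinkedIn wide image", "a US Letter one-pager for sales"],
    ["the brand lead", "the growth lead"],
    "q2-customer-story.docx",
    "approved-lines.md",
)
print(message)
```

Only the launch, formats, reviewers, and file names change, so the requests for citations and assumptions stay in every message.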

Read and evaluate the design

Once Claude gives you a result, read and evaluate it before you use or share it. Ask Claude to cite its sources, so you can trace each point. Ask it to state its assumptions, so you can see where context may be missing. The message above asks for both.

Check the result in this order:

  1. Compare each quote, number, and line with the file it came from, word for word.
  2. Read Claude’s list of its own wording, and get those words approved or replace them.
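
The word-for-word comparison in step 1 can be sketched as an exact match against a list of approved entries. This assumes you have copied the approved text and the design’s text into plain lists. The `trace_copy` helper and all sample wording and figures are made up.

```python
# Treat curly and straight quotes as the same character.
QUOTES = str.maketrans({"\u2018": "'", "\u2019": "'", "\u201c": '"', "\u201d": '"'})


def normalize(text):
    """Unify quote marks and collapse spacing; leave the words untouched."""
    return " ".join(text.translate(QUOTES).split())


def trace_copy(design_lines, approved):
    """Hypothetical helper: map each design line to (file, entry number) or None."""
    index = {}
    for filename, entries in approved.items():
        for number, entry in enumerate(entries, start=1):
            index.setdefault(normalize(entry), (filename, number))
    return {line: index.get(normalize(line)) for line in design_lines}


# Placeholder approved entries, not real claims.
approved = {
    "approved-lines.md": ["Plan launches in one place."],
    "q2-customer-story.docx": [
        "\u201cWe cut review time in half.\u201d",
        "Review time down 50%",
    ],
}
design = [
    "Plan launches in one place.",
    '"We cut review time in half."',
    "Launch faster than ever.",  # Not in any approved file.
]

results = trace_copy(design, approved)
for line, source in results.items():
    print(line, "->", source or "NOT APPROVED")
```

Matching whole entries, rather than searching for a substring, means a shortened quote or a changed number fails the check. Any line without a source goes on the list for step 2.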

When something is wrong, tell Claude in the same chat and ask it to correct the design. In this example, the headline isn’t an approved line, and the brand lead catches it during review.

Anthropic’s AI Fluency course calls this kind of evaluation discernment. A posted graphic is hard to correct, so check the design before you export. Your team decides what the company claims in public.

Share the design with your team

Using Claude Design, you can share a design and work on it with your team directly in Claude. Other people can’t open a design until you share it.

  1. Click Share, add others, such as your brand lead and growth lead, and give them edit access.
  2. To leave a comment for Claude, click Comment, click the part of the design you mean, and write what you want changed.
  3. Make sure Send to Claude is checked and post the comment.

If Claude doesn’t respond to a comment, paste it into the chat where you made the design.

The examples on this page use fictional companies, people, and figures.

3. Keep what worked for next time

Save the process as a skill, share it with your team, then put Monday’s channel readout on a schedule.

Save your launch design process as a skill

Say you’ve built a launch design from your sources and worked with Claude to review and refine it until it met your standards. You can save that process as a skill, so Claude can apply the same steps to your next launch design.

  1. In the same chat where you made the design, ask Claude to create a skill from the process, with a message like the one below. Claude can turn your conversation into a repeatable skill, named something like launch-design-process.
  2. Save the skill when Claude finishes. If skills are off for you, keep your first message and reuse it instead.
  3. Test it once. In a new chat in the project, name the same launch, type /launch-design-process, and compare the two designs.
  4. For your next launch, name it in a new chat in the project and type /launch-design-process. Claude can apply the same process to the new launch.

Turn the process we followed for this design into a skill called launch-design-process. For any launch I name, it should lay out the artboards I ask for to our brand guidelines, and use the approved quotes, numbers, and product lines word for word. It should cite where each one came from, apply the corrections I gave you in this chat, and list any wording that is its own.

Send this in the same chat. The resulting /launch-design-process skill might list steps like these:

  1. Lay out the requested artboards to the brand guidelines.
  2. Use the approved quotes, numbers, and product lines word for word.
  3. Cite where each one came from.
  4. Apply the corrections from the first launch design.
  5. List any wording that is Claude’s own.
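
When you test the skill on the same launch, the wording in the two designs should line up. One way to compare them is a line-by-line diff of each artboard’s text. This sketch assumes you copy that text out by hand. The `compare_designs` helper and the sample copy are made up.

```python
import difflib


def compare_designs(first, second):
    """Hypothetical helper: list text that differs, per artboard."""
    changes = {}
    # Cover artboards that appear in only one of the two designs.
    for board in sorted(set(first) | set(second)):
        diff = difflib.ndiff(first.get(board, []), second.get(board, []))
        # Keep removed ("- ") and added ("+ ") lines only.
        changed = [line for line in diff if line.startswith(("- ", "+ "))]
        if changed:
            changes[board] = changed
    return changes


# Placeholder copy from the original design and the skill's test run.
original = {
    "LinkedIn square": ["Plan launches in one place."],
    "One-pager": ["Plan launches in one place.", "Review time down 50%"],
}
test_run = {
    "LinkedIn square": ["Plan launches in one place."],
    "One-pager": ["Plan launches in one place.", "Review time cut by half"],
}

changes = compare_designs(original, test_run)
print(changes)
```

A difference in approved wording suggests the skill missed a rule or a correction. The diff covers text only, so compare the layouts by eye.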

Share the skill with your team

A skill packages your process, so others can run it on their own launch work and get results in the same format. A shared skill is view-only, so teammates such as the channel leads run the process as you wrote it. On Team and Enterprise plans, unless skill sharing is off for your organization, you can share the skill with specific people, or publish it to the organization if your admin allows it. Each person you share it with must turn it on before first use.

Put Monday’s channel readout on a schedule

You can have Claude run recurring work, such as a weekly channel readout or a monthly campaign report, as a scheduled task. Check the numbers against the source reports before you present them.

To set up a scheduled task, describe the task and how often it should run. Review what Claude proposes, then click Schedule. If Claude doesn’t propose a schedule, open Scheduled, click New task, then click Create with Claude. If a connector tool needs your approval during a run, the run may wait for your answer or finish without that tool. Change the folder and file names in the example to ones Claude can open through your connectors.

Example scheduled task: Monday channel readout

Compare last week’s email, paid, and organic numbers in HubSpot and Amplitude with the week before, using metric-definitions.md in the Marketing folder in Drive. Make slides for the growth meeting, label each number with the report it came from, and say what the data can’t explain. Do not post or send anything.

Active · Every Monday at 8:00 AM
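
To check a readout slide, you could recompute the week-over-week change from the source reports. This is a minimal sketch, assuming weeks run Monday to Sunday (your metric-definitions.md may say otherwise). The helper names, report names, and numbers are made up.

```python
from datetime import date, timedelta


def week_windows(run_day):
    """Return (last week, week before) as inclusive (start, end) date pairs."""
    # Assumption: weeks run Monday to Sunday; weekday() is 0 on Monday.
    this_monday = run_day - timedelta(days=run_day.weekday())
    last_start = this_monday - timedelta(days=7)
    prior_start = this_monday - timedelta(days=14)
    span = timedelta(days=6)
    return (last_start, last_start + span), (prior_start, prior_start + span)


def readout_line(metric, source, last, prior):
    """Hypothetical helper: format one metric with its change and source."""
    # A percent change from zero is undefined, so report it as n/a.
    change = "n/a" if prior == 0 else f"{(last - prior) / prior:+.1%}"
    return f"{metric}: {last} vs {prior} ({change}) [source: {source}]"


last_week, week_before = week_windows(date(2024, 1, 15))  # A Monday.
print(last_week, week_before)

# Placeholder numbers and report names.
print(readout_line("Email clicks", "HubSpot email report", 550, 500))
# Email clicks: 550 vs 500 (+10.0%) [source: HubSpot email report]
print(readout_line("Sign-ups", "Amplitude sign-ups chart", 180, 200))
# Sign-ups: 180 vs 200 (-10.0%) [source: Amplitude sign-ups chart]
```

If your result doesn’t match the slide, check the date range first, since two tools may not start the week on the same day.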

4. Where to go next