Claude for nonprofits gives mission-driven organizations specialized capabilities. It connects to donor management platforms, foundation research databases, and collaboration tools while maintaining transparency and accountability. Learn more on the nonprofit solutions page.
How to access nonprofit tools and features
Claude for nonprofits is available on the Team and Enterprise plans at nonprofit pricing. See current prices on the nonprofit solutions page.
Both plans include the same models as our standard Team and Enterprise plans. Teams under 150 have a minimum of 2 seats.
To get started, verify your nonprofit status through our partner Goodstack by completing this short form. Verification takes 2–3 minutes for Team plans. For Enterprise pricing, contact our sales team.
Nonprofit operations and fundraising connectors
Claude connects to nonprofit platforms through the Model Context Protocol (MCP). Nonprofit connectors include:
- Benevity: Access a database of validated nonprofits for cause discovery and research
- Blackbaud: Connect to Raiser's Edge NXT for donor records, gift history, events, and personalized communications
- Candid: Search nonprofits and foundations with detailed profiles, financials, and grant data
Additional connectors include Microsoft 365, Gmail, Google Drive, Asana, Slack, and HubSpot. Browse all available connectors in the connector directory.
AI fluency for nonprofits
The AI fluency for nonprofits course covers responsible AI adoption, practical examples, and guidance on implementing AI in your organization. It includes a shareable completion badge.
Common nonprofit use cases
Explore the use case library for inspiration on topics including:
- Program design and evaluation
- AI policy templates for your organization
- Data visualization and reporting
- Grant planning and donor communications
- Research and landscape analysis
Frequently asked questions
Who is eligible?
501(c)(3) organizations and their international equivalents, K–12 schools, and qualifying healthcare organizations.
Who is not eligible?
Government agencies, political campaigns, higher education institutions, and healthcare systems.
How does verification work?
We partner with Goodstack for nonprofit verification. Team plan verification takes 2–3 minutes. If you have issues with verification, contact Goodstack.
Does my approval expire?
It can. If you don't yet have a Claude account with the email address you used for verification, create one within 30 days of your approval, or you'll need to apply again. Teams already on nonprofit pricing aren't affected.
How long does the discount last?
The nonprofit discount remains active as long as your organization maintains its nonprofit status.
What if I already have a full-priced account?
Approval alone doesn't lower your price. On a Team plan, an owner also needs to apply nonprofit pricing while signed in with the email address used for verification. If the person who verified isn't an owner, make them one first. For an Enterprise plan, or if you need help, reach out to our support team.
Is my data used for training?
By default, Anthropic does not use data from Team or Enterprise accounts to train models. Learn more at our Privacy Center and Trust Center.
Can I get a tax exemption?
Submit your tax exemption certificate through support to receive a refund and apply the exemption to future invoices.
What about organizations with fewer than five employees?
The Team plan at nonprofit pricing has a minimum of 2 seats, so small organizations can use it too. Individual users can access Claude Pro at $20/month. Explore the AI fluency for nonprofits course and the use case library to get started.
What support and training are available?
Visit the use case library and help center for resources and guidance.
Troubleshooting
- Discount link not working: Once you're approved, apply nonprofit pricing while signed in with the email address used for verification. If that doesn't work, clear your browser cache and try again in an incognito window, or contact support.
- Team plan option greyed out: Make sure you're signed in to the correct account and have admin permissions.
- Email domain questions: Team members don't all need the same email domain. Learn about allowed email domains.
- Connecting tools: Learn how to browse and connect tools from the directory.