In a sales week, time with customers is limited. Preparation, follow-up, and reporting take up much of the rest, and the information for them is spread across your calendar, email, and CRM.
Claude can connect to all three, so it can prepare that work for you and name the thread or record each point came from. It can also turn the same facts into decks and documents you finish with your team. With your tools connected, you can try it on a real task, then put the routine work on a schedule.
What Claude can do in your sales work
Once Claude has access to your sales tools and files, it can help you create:
- Decks and documents built from your CRM: for example, a territory review, an account plan, or a customer one-pager.
- Work you can finish with your team: your manager or sales engineer can edit a slide or leave a comment asking Claude to make a change.
- Work that uses your account history: a project can hold your files and instructions, such as stage definitions and past decks.
- Prep that’s ready before your day starts: for example, a brief for each call or a weekly pipeline summary, saved as a skill or run on a schedule.
1. Get set up once
Setup takes a few minutes. Afterward, chats in the territory project you create here start from your past decks.
Connect your calendar, email, and CRM
A connector gives Claude access to a tool your team already uses, such as your calendar, email, or CRM. Claude can then search those apps and take actions in them for you, so you don’t have to copy details from one to another.
- Add connectors: connect your calendar and email first, then your CRM.
- Permissions: in each connected tool, Claude works through your account, so it has the same access you do.
- Approvals: depending on your permission setting, Claude asks for your approval before an action such as saving a draft or changing a record. Scheduled tasks have their own approval mode, and a new one may be set to act without asking. After you create one, open it and check its mode.
If your team uses Outlook, connect Microsoft 365 for email and calendar. You can also browse all sales connectors.
Add the Sales plugin
The Sales plugin adds ready-made skills for call prep, call summaries, pipeline reviews, and forecasts. A skill is a saved set of instructions for one task. Once you’ve added the plugin, you can use its skills in any chat by typing / and the skill’s name. You can also customize the plugin so its skills follow your team’s process.
- /call-prep: a pre-call brief for an upcoming meeting, with attendees, account history, prior call context from transcripts, open opportunity status, and suggested discovery questions.
- /call-summary: turns a call transcript or call notes into a customer follow-up email draft, an internal chat summary, and proposed CRM updates.
Create a project
A project brings together the files you use repeatedly and the instructions you want Claude to follow each time. Each chat you start in the project uses them, so you don’t have to attach or explain them again.
Set up a project for any sales work that relies on the same files and instructions. The example below is a territory project, and the same steps work for a key account, a product line, or renewals.
- Open Projects and click New project.
- Name the project. If you see a Project coordinator switch, make sure it’s off so you can share the project with your team. Then click Create project.
- Add your own versions of the files shown below, or the closest files you have. Copy the instructions below into your project’s instructions, and change the details to match your team.
- From now on, start new chats about your territory in this project.
On Team and Enterprise plans, you can share the territory project with your team. Everyone works from the same stage definitions, so a stage means the same thing in each deck your manager reviews. Sharing the project doesn’t share your chats in it. Your team can open its files, so leave out any customer file they shouldn’t see.
Example project: Enterprise West FY27
Instructions
State a fact or figure about an account only if it is in a project file, my email, or the CRM, and put the source and its date beside it. Mark anything else as unconfirmed.
Keep internal numbers such as pipeline coverage, deal size, forecast category, and discount limits out of anything a customer could read. Don’t send or update anything without asking me first.
Files (3)
- stage-definitions-fy27.pdf
- q2-fy27-territory-review.pptx
- northfell-pilot-report.pdf
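The first instruction in this project works as a simple rule: a fact keeps its source and date, or it is marked unconfirmed. Here is a minimal sketch of that rule, not how Claude applies it. The Fact class, its fields, the render function, and the sample facts and date are all hypothetical.

```python
from dataclasses import dataclass
from datetime import date
from typing import Optional

# The three source types the project instructions allow (labels are assumed).
ALLOWED_SOURCES = {"project file", "email", "crm"}


@dataclass
class Fact:
    """Hypothetical record of one claim about an account."""
    text: str
    source_type: Optional[str] = None
    source_name: Optional[str] = None
    source_date: Optional[date] = None


def render(fact: Fact) -> str:
    """Put the source and its date beside a fact, or mark it unconfirmed."""
    if fact.source_type in ALLOWED_SOURCES and fact.source_name and fact.source_date:
        return f"{fact.text} ({fact.source_name}, {fact.source_date.isoformat()})"
    return f"{fact.text} (unconfirmed)"


# Made-up facts and date, for illustration only.
sourced = Fact("Pilot is complete", "project file",
               "northfell-pilot-report.pdf", date(2026, 9, 30))
hearsay = Fact("Budget is approved")

print(render(sourced))  # Pilot is complete (northfell-pilot-report.pdf, 2026-09-30)
print(render(hearsay))  # Budget is approved (unconfirmed)
```

In this sketch, a fact with a source but no date also counts as unconfirmed, because you can’t tell whether it is still current.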
2. Try it on a real task
A good first task is one you’ve done several times before, so you know what a good result looks like. For instance, at the end of a quarter, you may need to gather the facts and complete the analysis for a territory review. Try asking for:
- A review deck: others, such as your manager, can comment on each slide before the meeting.
- A customer one-pager: the customer gets a designed page made from the same account facts, with the internal numbers left out.
In your territory project, send a message like one of the two below. Change the quarter, CRM, report names, and customer details to match yours.
Review deck
Prepare my Q3 territory review for Wednesday’s meeting with my manager and sales leadership. Make it a nine-slide deck my manager can edit, with no more than one chart per slide and a title that states the slide’s point.
Build it from the open-pipeline, closed-won, and closed-lost reports in Salesforce, and from last quarter’s deck and the stage definitions in this project. Take the Q4 plan from last quarter’s deck. Cite the report and its pull date in every footer.
On the Q4 coverage slide, show open pipeline against plan, and list the largest deals with stage, amount, next step, and a risk flag.
Put your assumptions on the last slide. Where a figure is missing or a deal has changed forecast category since last quarter, say so on the slide.
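To check the coverage slide yourself, it helps to see the arithmetic behind it. This is a minimal sketch, assuming coverage means open pipeline divided by plan; your team may define it differently. The Deal class, the function names, and every deal, category, and amount are hypothetical.

```python
from dataclasses import dataclass
from typing import Optional


@dataclass
class Deal:
    """Hypothetical row from an open-pipeline report."""
    name: str
    amount: Optional[float]  # None when the figure is missing
    category: str            # current forecast category


def coverage(deals: list[Deal], plan: float) -> float:
    """Assumed definition: open pipeline divided by plan, skipping missing amounts."""
    return sum(d.amount for d in deals if d.amount is not None) / plan


def slide_notes(deals: list[Deal], last_quarter: dict[str, str]) -> list[str]:
    """List missing amounts and forecast categories that changed since last quarter."""
    notes = []
    for d in deals:
        if d.amount is None:
            notes.append(f"{d.name}: amount missing")
        previous = last_quarter.get(d.name)  # None for a deal that is new
        if previous is not None and previous != d.category:
            notes.append(f"{d.name}: moved from {previous} to {d.category}")
    return notes


# Made-up data, for illustration only.
deals = [
    Deal("Deal A", 400_000, "Commit"),
    Deal("Deal B", 350_000, "Best case"),
    Deal("Deal C", None, "Pipeline"),
]
last_quarter = {"Deal A": "Commit", "Deal B": "Commit"}

print(coverage(deals, plan=300_000))  # 2.5
print(slide_notes(deals, last_quarter))
```

A deal with no amount adds nothing to the total, so coverage can look lower than it is. That is one reason to have missing figures called out on the slide.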
Customer one-pager
Northfell’s controller is taking our pilot to their CFO before the results review on October 13. Make a one-page design the controller can forward as a PDF, written for a CFO who has not been in our meetings.
Put the outcome in the headline. Then show three results with their numbers, the plan with dates and owners, the next step, and my contact details.
Take the results from the Northfell pilot report in this project, and the dates from my latest email thread with the controller. Name both at the foot of the page.
Leave out pipeline coverage, deal size, forecast category, discount limits, and other customers’ names. Leave out price as well. In your reply, tell me what I should confirm before I send it.
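The leave-out list in this message can double as a first-pass check on the finished page. Here is a minimal keyword-scan sketch, assuming you’ve copied the page’s text into a string. The exact term list, the find_leaks function, the draft text, and the name Example Corp are hypothetical.

```python
import re

# Assumed term list, adapted from the leave-out list in the message.
INTERNAL_TERMS = [
    "pipeline coverage", "deal size", "forecast category",
    "discount", "price", "pricing",
]


def find_leaks(text: str, other_customers: list[str]) -> list[str]:
    """Return each internal term or other customer's name found in the text."""
    found = []
    for term in INTERNAL_TERMS + other_customers:
        # Anchor only the start of the word, so "discounts" matches "discount".
        if re.search(rf"\b{re.escape(term)}", text, re.IGNORECASE):
            found.append(term)
    return found


# Made-up draft, for illustration only.
draft = "Pilot results are in. Pricing follows the discount agreed with Example Corp."
print(find_leaks(draft, ["Example Corp"]))  # ['discount', 'pricing', 'Example Corp']
```

A scan like this finds words, not meaning. It would miss a deal amount printed without a label, so still read the page before you send it.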
Read and evaluate the deck
Once Claude gives you a result, read and evaluate it before you use or share it. Ask Claude to cite its sources, so you can trace each point. Ask it to state its assumptions, so you can see where context may be missing. The review deck message above asks for both.
Check the result in this order:
- Pipeline numbers change from day to day, so start with the pull date in each footer. Ask Claude to pull the report again if deals have changed since that date.
- Compare the totals, stages, and risk flags with your CRM and your own view of each deal.
- Before anything reaches a customer, read it for internal numbers such as pipeline coverage or deal size, and remove any you find.
When something is wrong, tell Claude in the same chat and ask it to correct the deck.
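The first two checks can be sketched as comparisons between the deck and your CRM. This is a minimal sketch, assuming you’ve copied both into dictionaries keyed by deal name. The field names (stage, amount, modified), the functions, and all the values are hypothetical, not Salesforce fields.

```python
from datetime import date


def changed_since(pull_date: date, crm: dict) -> list[str]:
    """Check 1: deals edited on or after the pull date, so same-day edits count."""
    return sorted(name for name, row in crm.items() if row["modified"] >= pull_date)


def mismatches(deck: dict, crm: dict) -> list[tuple[str, str]]:
    """Check 2: (deal, field) pairs where the deck and the CRM disagree."""
    found = []
    for name in sorted(deck.keys() | crm.keys()):
        if name not in deck or name not in crm:
            found.append((name, "missing"))  # present on one side only
            continue
        for field in ("stage", "amount"):
            if deck[name][field] != crm[name][field]:
                found.append((name, field))
    return found


# Made-up data, for illustration only.
deck = {
    "Deal A": {"stage": "Proposal", "amount": 400_000},
    "Deal B": {"stage": "Discovery", "amount": 350_000},
}
crm = {
    "Deal A": {"stage": "Proposal", "amount": 400_000, "modified": date(2026, 10, 1)},
    "Deal B": {"stage": "Proposal", "amount": 300_000, "modified": date(2026, 10, 6)},
}

print(changed_since(date(2026, 10, 2), crm))  # ['Deal B']
print(mismatches(deck, crm))  # [('Deal B', 'stage'), ('Deal B', 'amount')]
```

The order matters: if a deal changed after the pull, a mismatch may only mean the report is stale, and a fresh pull fixes it. Risk flags depend on your own view of each deal, so the sketch leaves them out.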
Anthropic’s AI Fluency course calls this kind of evaluation discernment. Any price or commitment you give a customer is your decision.
Share the deck with your team
Using Claude Slides, you can share and edit a deck with your team directly in Claude. Other people can’t open a new deck until you share it.
Click Share, add others, such as your manager and your sales engineer, and give them edit access. Each of them can change a slide themselves or leave a comment asking Claude to make a change. If Claude doesn’t respond to a comment, paste it into the chat where you built the deck.
Send the one-pager to the customer
A PDF works for any customer. Export the one-pager as a PDF and attach the file to your email. Your organization’s settings decide whether decks and designs can be shared with people outside it. Anyone you invite by email also needs a Claude account.
The examples on this page use fictional companies, people, and figures.
3. Keep what worked for next time
Save the review request as a skill, then put call briefs on a schedule.
Save the review request as a skill
Saved as a skill, the request that built this deck can build next quarter’s deck too.
- In the chat where you built the deck, send a message like the one below these steps. It turns your conversation into a repeatable skill called territory-review.
- Save the skill when Claude finishes. If skills are off for you, keep your first message and reuse it instead.
- Test it once. In a new chat in the project, type /territory-review, name the same quarter, and compare the two decks.
- Next quarter, type /territory-review in the project and name the quarter.
Save the way we built this deck as a skill named territory-review. It should ask which quarter to cover, use the same Salesforce reports and stage definitions, cite the report and its pull date in every footer, and end with a slide of assumptions.
The message asks for a skill with four steps:
- Ask which quarter to cover.
- Use the same Salesforce reports and stage definitions.
- Cite the report and its pull date in every footer.
- End with a slide of assumptions.
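When you test the skill, two of these requirements are easy to check slide by slide: the footer citation and the closing assumptions slide. Here is a minimal sketch, assuming each slide is a title and a footer. The footer wording, the check_deck function, and the sample slides are hypothetical.

```python
import re

# Assumed footer format, such as "Source: open-pipeline, pulled 2026-10-02".
FOOTER = re.compile(r"Source: .+, pulled \d{4}-\d{2}-\d{2}")


def check_deck(slides: list[dict]) -> list[str]:
    """Return a note for each footer or closing-slide requirement the deck misses."""
    problems = []
    for number, slide in enumerate(slides, start=1):
        if not FOOTER.search(slide["footer"]):
            problems.append(f"slide {number}: footer lacks report or pull date")
    if not slides or "assumption" not in slides[-1]["title"].lower():
        problems.append("last slide is not the assumptions slide")
    return problems


# Made-up slides, for illustration only.
slides = [
    {"title": "Q4 coverage", "footer": "Source: open-pipeline, pulled 2026-10-02"},
    {"title": "Wins", "footer": "Source: closed-won"},
    {"title": "Assumptions", "footer": "Source: open-pipeline, pulled 2026-10-02"},
]
print(check_deck(slides))  # ['slide 2: footer lacks report or pull date']
```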
Share the skill with your team
A skill packages your process, so others can run it on their own territories and get decks in the same format. On Team and Enterprise plans, unless skill sharing is off for your organization, share the skill with your team. Each person turns it on before the first use.
Put call briefs on a schedule
You can have Claude run recurring work, such as call briefs each morning or a weekly pipeline summary, as scheduled tasks. Ask for the day’s briefs in a chat first. When they read the way you want, set up the same request as a task like the one below. Check each point against its source before you use it on a call.
To set it up, describe the task and how often it should run. Review what Claude proposes, then click Schedule. If Claude doesn’t propose a schedule, open Scheduled, click New task, then click Create with Claude. If a connector tool needs your approval during a run, the run may wait for your answer or finish without that tool.
Example scheduled task: Weekday call briefs
Write a brief for each meeting on my calendar today with anyone outside my company. Say who is attending, how our last email thread ended, and which opportunities are open in Salesforce, and name the source of each point. Put the briefs in one doc. Don’t send or schedule anything.
Status: active. Runs weekdays at 7:30 AM.
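This task depends on two conditions: it’s a weekday, and a meeting includes someone outside your company. Here is a minimal sketch of that selection, assuming “outside” means an email domain other than yours. It isn’t how Claude’s scheduler works, and the meeting fields, function name, addresses, and dates are hypothetical.

```python
from datetime import date


def meetings_to_brief(meetings: list[dict], company_domain: str, today: date) -> list[str]:
    """Return titles of today's meetings that include an outside attendee."""
    if today.weekday() >= 5:  # Monday is 0, so 5 and 6 are the weekend
        return []
    titles = []
    for meeting in meetings:
        # Assumption: anyone on another email domain is outside the company.
        domains = {a.rsplit("@", 1)[-1].lower() for a in meeting["attendees"]}
        if meeting["date"] == today and domains - {company_domain.lower()}:
            titles.append(meeting["title"])
    return titles


# Made-up calendar, for illustration only.
meetings = [
    {"title": "Results review", "date": date(2026, 10, 13),
     "attendees": ["me@example.com", "controller@example.org"]},
    {"title": "Team sync", "date": date(2026, 10, 13),
     "attendees": ["me@example.com", "manager@example.com"]},
]
print(meetings_to_brief(meetings, "example.com", date(2026, 10, 13)))  # ['Results review']
```

If your company uses more than one email domain, consider naming each one in the task so internal meetings don’t get a brief.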
4. Where to go next
- Prepare for sales deals: details on comparable opportunities from your CRM, ready before a sales conversation.
- Create a sales proposal presentation: a client proposal deck that you refine with Claude.
- Research any account before the first call: a video walkthrough of one sales task, from the account brief to the write-up after the call.