Claude Academy
Tutorials
Getting started with Claude in Excel
Claude understands your entire workbook, from nested formulas to dependencies across multiple tabs.
7 min
Claude for Excel