Getting started with Claude Security

8 min · Claude Security

Claude Security is a capability built into Claude.ai. It continuously watches your codebases for security vulnerabilities, tracks each finding until it is fixed, and suggests targeted software patches for you to review, so you and your team can find and fix security issues that traditional methods often miss. It is a beta feature available to Claude Enterprise accounts.

Most engineering teams don’t have the reviewer-hours or the specialized skills to catch sophisticated vulnerabilities in every change, and many issues are easy to miss without a security-focused mindset. Claude Security helps close that gap: it scans your codebase, surfaces the issues that actually matter, and proposes patches that you or your team can review and apply. Claude Security is powered by our full family of models, including Claude Mythos, with no Cyber Verification Program access required.

This guide explains how to set up Claude Security, create your first Project, and review findings, and it ends with tips for ongoing use.

Prerequisites

Before you can use Claude Security, the following requirements must be in place:

  • Eligible plans: Your organization must have an active Claude Enterprise account.
  • Access to your repositories:
    • For repositories on GitHub, your administrator must have installed the Claude GitHub App and granted it access to the repositories you wish to scan, and each person who adds a repository must connect their own GitHub account to Claude. This is the same Claude GitHub App used for Claude Code in the cloud.
    • For GitHub Enterprise Server, the app must be installed on your GHES instance, and that instance must already be connected to Claude Code in the cloud.
    • For repositories hosted on other Git providers (e.g. GitLab or Bitbucket), you need the repository’s address and an auth token.
  • Permission to create Projects: Admins decide which RBAC roles can create Claude Security Projects.
  • User seats: Each person who uses Claude Security needs a seat that includes Claude Code.
  • Claude Code in the cloud (optional): Lets users run suggested fixes with Claude Code in the cloud. Without it, they copy a prompt into their own Claude Code.

Setup

If your organization already uses Claude Code in the cloud, most of the setup is complete. Here is what you need to confirm:

  1. Check billing. Scans are charged at direct token cost, with no additional platform fee. If your plan has Standard and Premium seats, turn on usage credits first. On other Enterprise plans, see “How am I billed for my Enterprise plan?” Costs scale with the size of your repositories and how often they change, so set spend limits that match your expected usage. After Claude Security is enabled, you can also set a separate spend limit for the feature.
  2. Give Claude access to your GitHub repositories. Install the Claude GitHub App on the repositories you want to scan (on a GitHub organization, an owner of that organization may need to approve it), and turn on the GitHub connector in Organization settings > Connectors. For GitHub Enterprise Server, follow the GitHub Enterprise Server guide. For repositories hosted on other Git servers, create an auth token for the repositories you plan to add.
  3. Enable the Claude Security feature in the admin console: http://claude.ai/admin-settings/claude-security
  4. Configure access and capabilities. By configuring the capabilities in custom roles, admins decide which RBAC roles can create Projects and who can view, triage, or manage all Projects.
  5. Enable Claude Code in the cloud (optional). This lets users run suggested fixes in the cloud.

Each person who uses Claude Security also connects their own GitHub account to Claude.
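
Because scans are billed at token cost and scale with repository size and change rate, a rough estimate can help you pick an initial spend limit. The sketch below assumes a simple linear model (one baseline scan plus a fixed token cost per change) and a single blended token price. The function name, the model, the headroom factor, and every number shown are hypothetical placeholders, not published rates or measured usage.

```python
def estimate_first_month_usd(
    baseline_tokens: int,
    tokens_per_change: int,
    changes_per_month: int,
    usd_per_million_tokens: float,
    headroom: float = 1.25,  # assumption: 25% buffer above the raw estimate
) -> float:
    """Hypothetical linear estimate: one baseline scan plus per-change scans."""
    total_tokens = baseline_tokens + tokens_per_change * changes_per_month
    return total_tokens / 1_000_000 * usd_per_million_tokens * headroom


# Placeholder inputs only; substitute your own rate and observed usage.
limit = estimate_first_month_usd(
    baseline_tokens=10_000_000,
    tokens_per_change=100_000,
    changes_per_month=100,
    usd_per_million_tokens=5.0,
)
print(f"Suggested starting limit: ${limit:.2f}")
```

Once a Project has run for a while, its actual cost is a better guide than any up-front estimate.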

Creating a Project

Once Claude Security is enabled, creating a Project is straightforward:

  1. Open Claude Security. Go to claude.ai and click the Security icon in the left sidebar, or go directly to claude.ai/security.
  2. Click “New project” and give it a name. A Project is the unit of access control and billing.
  3. Add repositories. Connect up to eight repositories from GitHub or other Git providers. For each repository, you can optionally set a branch, a folder scope, and excluded folders.
  4. Add what the code can’t show (optional). Tell Claude how your code is deployed, who can reach it, and which risks you’ve accepted, as notes or as documents such as architecture docs. You can edit these later.
  5. Create the Project. Click “Create project”. Claude reads the code, writes a threat model, and runs a deep baseline scan. Depending on the size of the repositories, the baseline scan may take anywhere from several minutes to hours. You can leave the page while it runs.
  6. Review findings. Findings appear on the Project’s Findings tab as Claude reports them, each with its vulnerability type, severity, affected file and line, and a description of the issue.

After the baseline scan, Claude checks for new commits and continuously scans for vulnerabilities.
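
If you are planning several Projects, it can help to write each one down before you fill in the form. The minimal sketch below records the same choices the steps above ask for and checks the eight-repository limit. It is a local planning aid only: the class names, field names, and repository addresses are hypothetical and do not correspond to a Claude Security configuration format or API.

```python
from dataclasses import dataclass, field
from typing import Optional

MAX_REPOSITORIES = 8  # limit per Project stated in this guide


@dataclass
class RepoPlan:
    """Hypothetical record of the options for one repository."""
    address: str
    branch: Optional[str] = None
    folder_scope: Optional[str] = None
    excluded_folders: list[str] = field(default_factory=list)


@dataclass
class ProjectPlan:
    """Hypothetical record of one Project you intend to create."""
    name: str
    repositories: list[RepoPlan]
    context_notes: str = ""  # deployment, exposure, accepted risks

    def problems(self) -> list[str]:
        """Return readable problems; an empty list means none were found."""
        found = []
        if len(self.repositories) > MAX_REPOSITORIES:
            found.append(f"more than {MAX_REPOSITORIES} repositories")
        addresses = [repo.address for repo in self.repositories]
        if len(set(addresses)) != len(addresses):
            found.append("duplicate repository address")
        return found


# Hypothetical example: a backend and its client app in one Project.
plan = ProjectPlan(
    name="payments",
    repositories=[
        RepoPlan("example-org/backend", branch="main", excluded_folders=["vendor"]),
        RepoPlan("example-org/client-app"),
    ],
    context_notes="Backend is reachable only from the internal network.",
)
print(plan.problems())
```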

Reviewing and acting on findings

A Project’s Findings tab lists its open findings. You have several options for each finding:

  • Review details. Each finding includes a description of the vulnerability, the affected code locations, the evidence and reasoning behind it, and a suggested fix. You can also ask Claude about a finding in the Project’s chat.
  • Start a fix. Click “Fix” on a finding to open Claude Code and fix that specific vulnerability.
  • Triage a finding. Mark it as fixed, or dismiss it with a reason: false positive, accepted risk, duplicate, or another reason.
  • Track fixes. Claude checks open findings against the code that changed and marks them fixed when the fix lands. A finding marked fixed reopens automatically if Claude later finds the issue again.
  • Export findings. To export findings into your own tracking and notification systems, use the Claude Security API, the Claude Security connector, or webhooks.
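
If you mirror findings in your own tracker, it can help to think of triage and fix tracking as a small state machine. The sketch below encodes only the transitions described in the list above. The status and event names are hypothetical labels rather than values from the Claude Security API, and any transition this guide does not describe is rejected instead of guessed.

```python
from enum import Enum


class Status(Enum):
    """Hypothetical status labels for a mirrored finding."""
    OPEN = "open"
    FIXED = "fixed"
    DISMISSED = "dismissed"


# (current status, hypothetical event name) -> new status
TRANSITIONS = {
    (Status.OPEN, "marked_fixed"): Status.FIXED,      # a person triages it
    (Status.OPEN, "fix_landed"): Status.FIXED,        # Claude sees the fix
    (Status.OPEN, "dismissed"): Status.DISMISSED,     # e.g. a false positive
    (Status.FIXED, "found_again"): Status.OPEN,       # automatic reopen
}


def next_status(status: Status, event: str) -> Status:
    """Apply one event, raising ValueError for transitions not listed above."""
    try:
        return TRANSITIONS[(status, event)]
    except KeyError:
        raise ValueError(f"no known transition from {status.value} on {event}") from None


# A fix lands, then the issue reappears in a later scan.
status = next_status(Status.OPEN, "fix_landed")
status = next_status(status, "found_again")
print(status.value)
```

The practical point is that “fixed” is not a terminal state, so a mirrored ticket should be able to reopen as well.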

Findings are categorized by severity to help you prioritize your remediation efforts. We recommend starting with the highest-severity items and working through the list.
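
For findings you have exported, the same ordering takes a few lines. This sketch uses its own sample findings, each a dictionary with severity, file, and line keys, and its own severity labels: critical, high, medium, and low. The sample findings are hypothetical.

```python
# The sample's labels, most severe first.
SEVERITY_RANK = {"critical": 0, "high": 1, "medium": 2, "low": 3}


def prioritize(findings: list[dict]) -> list[dict]:
    """Sort by severity, then by file and line so nearby issues stay together."""
    def key(finding: dict) -> tuple:
        # Unrecognized labels rank first so they are noticed rather than buried.
        rank = SEVERITY_RANK.get(finding["severity"].lower(), -1)
        return (rank, finding["file"], finding["line"])

    return sorted(findings, key=key)


# Hypothetical findings for illustration.
findings = [
    {"severity": "low", "file": "app/log.py", "line": 12},
    {"severity": "critical", "file": "app/auth.py", "line": 88},
    {"severity": "high", "file": "app/db.py", "line": 40},
]
for finding in prioritize(findings):
    print(finding["severity"], f"{finding['file']}:{finding['line']}")
```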

Tips for ongoing use

These tips cover setting up Projects, triaging findings, connecting your tools, and managing cost and access.

Set up Projects

  • Group related repositories in one Project: Create one Project per service or team so findings stay attributable and reviewers don’t have to wade through results that belong to someone else. Put repositories that work together, such as a backend and its client app, in the same Project so Claude can trace issues across them. A Project holds up to eight repositories from GitHub or other Git providers.
  • Scope large repositories: For large repositories and monorepos, set a folder scope on each repository and exclude the folders you don’t need covered. A narrower scope increases determinism and focuses Claude’s attention. When needed, Claude can still trace logic and pull context from the broader codebase, including excluded folders.
  • Add what the code can’t show: Tell Claude how your code is deployed, who can reach it, and which risks you’ve accepted. Claude keeps this in each Project’s threat model and uses it to decide what to flag and how to rate it. To read and edit the threat model or add documents such as architecture docs, open the Project’s Resources tab. People with the Full role can edit these resources.
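
Before you settle on a folder scope, you may want to preview which files sit under the folders you have in mind. The sketch below takes the scope and excluded folders as paths relative to the repository root and matches whole folders. The function name and the sample paths are hypothetical.

```python
from pathlib import PurePosixPath


def files_in_scope(paths: list[str], scope: str, excluded: list[str]) -> list[str]:
    """Keep paths under `scope` that are not under any excluded folder."""
    scope_dir = PurePosixPath(scope)
    excluded_dirs = [PurePosixPath(folder) for folder in excluded]
    kept = []
    for path in paths:
        # Comparing parent folders means "api" does not match "api-docs".
        parents = PurePosixPath(path).parents
        if scope_dir in parents and not any(d in parents for d in excluded_dirs):
            kept.append(path)
    return kept


# Hypothetical monorepo layout.
paths = [
    "services/api/auth.py",
    "services/api/vendor/lib.py",
    "services/api-docs/index.md",
    "services/web/app.ts",
]
print(files_in_scope(paths, "services/api", ["services/api/vendor"]))
```

To try it on a real repository, pass in the lines printed by git ls-files from the repository root.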

Triage and collaborate

  • Add a reason and a note when you triage: Pick the reason and add a triage note to create an audit trail and give future reviewers context. Claude also reads the notes on dismissed findings and uses them as context for the Project. Each finding keeps a History of who changed it and when, for audit and compliance.

  • Share Projects with teammates: In a Project, click Share to give specific members a role:

    • Full: manage findings, settings, and who has access
    • Triage: view findings, update their status, and start fixes
    • View: just stay informed

    You can also share a Project with your whole org.

Connect your tools

  • Pull findings into your systems with the API: Create a personal access token in Claude Security settings. Then use the Claude Security API to pull findings into your ticketing, vulnerability management, and reporting tools, and to resolve them from there, so triage and status live alongside everything else the team uses.
  • Fix and resolve in one session with the connector: With the Claude Security connector, engineers can pull up a finding in Claude or Claude Code, fix it, and resolve it in the same session.
  • Alert your team with webhooks: Create webhooks in Claude Security settings to push new-finding events into your own systems in real time. Wire them into tools like Slack or Jira so triage can start without anyone having to check the dashboard.

Manage cost and access

  • Track each Project’s cost: In a Project’s settings, open Usage to see its cost for the month to date and per day.
  • Roll out to more teams with custom roles: Admins can use custom roles to decide which RBAC roles can create Projects and who can view, triage, or manage all Projects.
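
The per-day costs on the Usage page can also give you an early warning of where a Project’s monthly cost is heading. This sketch projects the month-end total by assuming the remaining days cost about as much as the recent daily average, which keeps an expensive baseline scan earlier in the month from inflating the projection. The function name, the seven-day window, and the sample costs are hypothetical.

```python
import calendar


def project_month_end(daily_usd: list[float], year: int, month: int, window: int = 7) -> float:
    """Spend so far plus the trailing daily average for each remaining day.

    Assumes `daily_usd` has one entry per day, starting on the 1st.
    """
    days_in_month = calendar.monthrange(year, month)[1]
    if not 0 < len(daily_usd) <= days_in_month:
        raise ValueError("expected between one entry and one full month of entries")
    recent = daily_usd[-window:]
    remaining_days = days_in_month - len(daily_usd)
    return sum(daily_usd) + sum(recent) / len(recent) * remaining_days


# Placeholder costs: a baseline scan on day 1, then nine quieter days.
costs = [50.0] + [2.0] * 9
print(f"Projected total: ${project_month_end(costs, 2025, 4):.2f}")
```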