Getting started with Claude Tag

3 min · Claude Tag

Claude can now work with your whole team, right where you're already working. Add Claude to a channel in a team workspace like Slack, and it can keep up with everyone in real time. No more switching back and forth to your Claude chat window, or copying and pasting to give Claude all the context it needs. With Claude Tag, it's already in your team's workspace, following along.

You can ask it to take on complex tasks right from the channel. For example: “Compile a list of outstanding action items for this week. Check the threads from the last three days in this channel, our meeting notes in Google Drive, and our open Asana tasks.”

Claude Tag can sift through everything you give it access to: chat history, shared documents, even your team's connectors and tools. It can quickly answer questions, compile information from multiple sources, flag issues, draft entire documents, and even make updates directly in your team's tools. It works from its own accounts, logging every change and who asked for it. It can also access individual tools and respond on your behalf when it makes sense, asking for permission every time.

Claude Tag was built for collaboration. Anyone in a channel can build on an existing request or give Claude something new to tackle. Claude breaks tasks down into steps so everyone can see its progress as it works. It can keep going while you move on to other priorities, and it will let you know when it's done or when a decision needs your input. You can check in and follow up from any device your workspace is connected to.

As Claude follows along in a channel, it can remember important details and save any instructions you give it. Tell Claude something like, “Remember for this channel: include links directly to the source information in the event spreadsheet when answering questions.” Claude will save that instruction so you don't have to repeat it. Anyone can read and update its memory by tagging Claude in the channel. Claude will learn your team's style and preferences, so you can give it harder tasks over time.

You can also point Claude to docs it should cross-reference, like style guides and checklists. If you update one of those docs later, Claude will stay up to date by default.

Claude Tag is available for Team and Enterprise accounts. It was designed with organizations in mind, giving you full control over how much access it has to sensitive data and tools. For each channel you add it to, you can decide what it works on, how often it chimes in, and how much it can do on its own. You can give it access to information and data from other public channels, while DMs and private channels stay private.

Tag Claude in on your team's next task so you can all go focus on something else.