How to build a plugin from scratch in Claude

Build a Claude plugin from scratch to encode your team's workflows, institutional knowledge, and tool connections into a repeatable, shareable process.

15 min · Claude Cowork

A plugin is a group of files that teaches Claude how to do a specific job by encoding your methodology, your workflows, and your tool connections.

Anthropic publishes pre-built plugins for common roles like Sales, Finance, and Legal. You can tailor one of those to your needs by customizing it with your company's context. Build from scratch when your team has workflows, processes, or institutional knowledge that existing plugins don't cover.

To learn more about adding and using plugins, see Use plugins in Claude.

Why build from scratch

  • Your workflow doesn't map to an existing plugin. It has specifics that no existing plugin covers, and customizing one doesn't close the gap.
  • You want to encode institutional knowledge for your team. A plugin packages the way your team actually does things (your standards, your judgment calls, your process docs) so everyone works from the same playbook.
  • You need Claude to coordinate across your tools. Your workflow pulls from a particular combination of data sources, applies particular criteria, and produces a particular deliverable.

What's inside a plugin

A plugin can include a few types of components. Claude builds the right combination based on what you describe.
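
Since a plugin is a group of files, it helps to see where each component might live. This is a minimal sketch, assuming the folder layout follows Claude Code plugin conventions (a .claude-plugin/plugin.json manifest, a skills folder, an agents folder, and an .mcp.json file for tool connections). The plugin name finance-close and the helper scaffold_plugin are hypothetical, and the files Claude generates for you may be organized differently.

```python
import json
import tempfile
from pathlib import Path


def scaffold_plugin(root: Path, name: str, skills: list[str]) -> Path:
    """Hypothetical helper: create an empty plugin skeleton and return its folder."""
    plugin = root / name

    # Assumption: the layout follows Claude Code plugin conventions.
    manifest_dir = plugin / ".claude-plugin"
    manifest_dir.mkdir(parents=True)
    (manifest_dir / "plugin.json").write_text(json.dumps({"name": name}, indent=2))

    # Skills: one folder per skill, each holding a placeholder SKILL.md.
    for skill in skills:
        skill_dir = plugin / "skills" / skill
        skill_dir.mkdir(parents=True)
        (skill_dir / "SKILL.md").write_text(f"# {skill}\n")

    # Sub-agents: an empty folder for agent definitions.
    (plugin / "agents").mkdir()

    # Connectors: an empty tool-connection config.
    (plugin / ".mcp.json").write_text(json.dumps({"mcpServers": {}}, indent=2))
    return plugin


with tempfile.TemporaryDirectory() as tmp:
    # "finance-close" is a hypothetical plugin name.
    plugin = scaffold_plugin(Path(tmp), "finance-close", ["monthly-close"])
    files = sorted(
        p.relative_to(plugin).as_posix() for p in plugin.rglob("*") if p.is_file()
    )

print(files)
# ['.claude-plugin/plugin.json', '.mcp.json', 'skills/monthly-close/SKILL.md']
```

You don't need to create these files by hand, but knowing roughly where each piece sits makes it easier to review what Claude builds.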

Skills — the knowledge and workflows that shape how Claude works.

A skill might be a few lines describing a formatting preference, a detailed methodology covering your full review framework, or a structured workflow you trigger by typing / in your prompt. Claude reads each skill's description and draws on the skill when that description matches what you're working on. You can also invoke a skill directly from the slash menu.
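
To show how small a formatting-preference skill can be, here is a minimal sketch that renders one as text. It assumes a skill is stored as a Markdown file whose YAML frontmatter holds a name and a description. The skill name je-format and the helper render_skill are hypothetical.

```python
import json


def render_skill(name: str, description: str, instructions: str) -> str:
    """Hypothetical helper: build the text of a skill file."""
    # Assumption: YAML frontmatter with name and description, then Markdown instructions.
    # json.dumps wraps the description in double quotes so colons don't break the YAML.
    return (
        "---\n"
        f"name: {name}\n"
        f"description: {json.dumps(description)}\n"
        "---\n\n"
        f"{instructions}\n"
    )


# "je-format" is a hypothetical skill name.
skill_text = render_skill(
    name="je-format",
    description="Formats journal entries. Use when drafting or reviewing a JE.",
    instructions="Format the JE with debits on top.",
)
print(skill_text)
```

The description is the part Claude matches against your request, while the instructions are what it follows once the skill is in use.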

Skills can carry supporting reference documents (playbooks, compliance frameworks, pricing matrices) that Claude loads when relevant. They can accept inputs, so /close-package North America and /close-package Europe run the same process with a different scope. Recurring skills can run as scheduled tasks with your criteria applied each time, and skills can chain together so the output of one feeds the next.
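
Inputs and chaining can be pictured as ordinary function composition. This is a conceptual sketch, not how Claude runs skills internally: each skill is modeled as a function, and the functions close_package and write_summary, along with the CHAINS table, are hypothetical stand-ins.

```python
from typing import Callable


def parse_command(prompt: str) -> tuple[str, str]:
    """Split '/name some input' into the skill name and its input."""
    name, _, scope = prompt.removeprefix("/").partition(" ")
    return name, scope.strip()


# Hypothetical stand-ins for two skills.
def close_package(scope: str) -> str:
    return f"close package for {scope}"


def write_summary(package: str) -> str:
    return f"summary of {package}"


# Hypothetical mapping from a slash command to the skills it runs, in order.
CHAINS: dict[str, list[Callable[[str], str]]] = {
    "close-package": [close_package, write_summary],
}


def run(prompt: str) -> str:
    name, value = parse_command(prompt)
    for step in CHAINS[name]:
        value = step(value)  # the output of one skill feeds the next
    return value


print(run("/close-package North America"))  # summary of close package for North America
print(run("/close-package Europe"))  # summary of close package for Europe
```

The steps stay fixed and only the input changes, which is what makes the result repeatable across regions.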

Connectors — link Claude to your tools.

A plugin works without connectors, since you can upload data manually or describe the situation. With connected tools, though, Claude can pull what it needs mid-workflow and write results back.

You can direct Claude to search broadly across a connected tool or look in a specific place, depending on what the workflow needs.
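
The difference between a broad search and a targeted one can be sketched with an in-memory stand-in for a connected drive. The document paths, their contents, and the search function are all hypothetical; a real connector exposes its own search tools.

```python
from typing import Optional

# Hypothetical stand-in for the contents of a connected drive.
DOCS = {
    "finance/close/calendar.md": "Close calendar for North America",
    "finance/policy/materiality.md": "Materiality threshold for the monthly close",
    "sales/pricing.md": "Pricing tiers",
}


def search(query: str, folder: Optional[str] = None) -> list[str]:
    """Hypothetical search: match text everywhere, or only inside one folder."""
    return sorted(
        path
        for path, text in DOCS.items()
        if query.lower() in text.lower()
        and (folder is None or path.startswith(folder + "/"))
    )


print(search("close"))
# ['finance/close/calendar.md', 'finance/policy/materiality.md']
print(search("close", folder="finance/policy"))
# ['finance/policy/materiality.md']
```

A broad search suits open-ended research, while a specific location suits steps that should always read from the same source of truth.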

Sub-agents — specialized helpers for complex tasks.

One agent might research a company while another pulls data from your CRM and a third scans Slack for context. They can run in parallel or in sequence, each with its own focus and fresh context window.
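
This fan-out pattern can be sketched with a thread pool standing in for sub-agents. It is an analogy rather than Claude's implementation: the three agent functions and the account name are hypothetical, and each function sees only its own input, much as each sub-agent works in its own context window.

```python
from concurrent.futures import ThreadPoolExecutor


# Hypothetical stand-ins for three sub-agents. None of them shares state with another.
def research_company(account: str) -> str:
    return f"research notes on {account}"


def pull_crm_data(account: str) -> str:
    return f"CRM record for {account}"


def scan_slack(account: str) -> str:
    return f"Slack context on {account}"


AGENTS = {"research": research_company, "crm": pull_crm_data, "slack": scan_slack}


def run_parallel(account: str) -> dict[str, str]:
    """Submit every agent at once, then collect each result by name."""
    with ThreadPoolExecutor(max_workers=len(AGENTS)) as pool:
        futures = {name: pool.submit(agent, account) for name, agent in AGENTS.items()}
        return {name: future.result() for name, future in futures.items()}


def run_sequential(account: str) -> dict[str, str]:
    """Run the agents one after another."""
    return {name: agent(account) for name, agent in AGENTS.items()}


results = run_parallel("Example Co")  # hypothetical account name
print(results["crm"])  # CRM record for Example Co
```

Parallel runs fit independent lookups like these. A sequence is the better fit when one agent needs another's findings first.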

How to create a plugin

The components of a plugin give you a framework for what to share while building one: your knowledge, judgment calls, and repeatable tasks become skills, and your data sources become connectors. If you have existing documents or examples of deliverables you've been happy with, share them, and Claude maps them to the relevant parts of the plugin.

Select Customize > Plugins > Add > Create with Claude. This starts a conversation with a request already filled in. Describe the plugin you want to build. Even a sentence is enough to start.

[Image: A prompt in Claude describing a plugin to build for a procurement team]

A simpler start works too. Claude will follow up with questions about your workflow, your tools, your standards, and how you handle edge cases. For example:

I need a plugin for our customer success team

When Claude finishes, it shows the plugin as a file card. Select Save plugin to add it to your account.

What changes with a plugin

With detailed instructions, Claude can handle many workflows like the following on its own. A plugin packages those instructions into skills anyone on the team can run.

Finance

Here's our P&L. Materiality threshold is $25K. Decompose by price, volume, and mix. Check these GL accounts against the subledger. Format the JE with debits on top.

Without a plugin: Claude can handle it, but restating your full close methodology every session is overhead that compounds, and the output might vary depending on who's giving Claude the instructions.

/monthly-close North America

With your plugin: Skills load your chart of accounts, materiality thresholds, close calendar, and narrative standards. Connectors pull from your data warehouse. The skill runs the full process, so a new analyst gets the same rigor as everyone else.
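
The price, volume, and mix step is a good example of methodology worth pinning down in a skill, because teams define the split differently. This is a minimal sketch of one common convention: price is measured at actual quantities, volume at the budgeted average price, and mix at budgeted prices. The $25K threshold comes from the prompt above; the product figures, the function name, and applying the threshold to each driver separately are assumptions.

```python
MATERIALITY = 25_000  # $25K threshold from the example prompt

Sales = dict[str, tuple[int, float]]  # product -> (quantity, unit price)


def price_volume_mix(budget: Sales, actual: Sales) -> dict[str, float]:
    """Hypothetical helper: split the revenue variance into three drivers.

    Assumes both periods contain the same products.
    """
    budget_qty = sum(q for q, _ in budget.values())
    actual_qty = sum(q for q, _ in actual.values())
    avg_budget_price = sum(q * p for q, p in budget.values()) / budget_qty

    # Price: change in unit price times actual quantity.
    price = sum((p - budget[k][1]) * q for k, (q, p) in actual.items())
    # Volume: change in total units at the budgeted average price.
    volume = (actual_qty - budget_qty) * avg_budget_price
    # Mix: actual units at budget prices, minus the same total units at the budget mix.
    at_budget_prices = sum(q * budget[k][1] for k, (q, _) in actual.items())
    mix = at_budget_prices - actual_qty * avg_budget_price
    return {"price": price, "volume": volume, "mix": mix}


# Invented figures for illustration only.
budget = {"A": (1000, 100.0), "B": (1000, 200.0)}
actual = {"A": (900, 110.0), "B": (1300, 200.0)}

drivers = price_volume_mix(budget, actual)
# Assumption: the threshold applies to each driver on its own.
material = [name for name, amount in drivers.items() if abs(amount) >= MATERIALITY]

print(drivers)  # {'price': 9000.0, 'volume': 30000.0, 'mix': 20000.0}
print(material)  # ['volume']
```

The three drivers add up to the total variance ($359,000 actual minus $300,000 budget), which gives the skill a built-in check.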

Sales

Pull usage data for Meridian Health from our analytics dashboard. Check for support escalations in the last 90 days. Compare their current contract against our pricing tiers. Score the renewal risk and flag expansion opportunities.

Without a plugin: You're directing Claude to each source, restating your scoring criteria, and specifying the output format every time.

/renewal-score Meridian Health

With your plugin: Skills hold your scoring criteria and competitive positioning. Connectors pull from your CRM and analytics dashboard. Claude scores the account and flags expansion opportunities with consistent quality, whether a senior rep or a new hire runs the skill.
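
That consistency comes from writing the criteria down precisely enough that two people would reach the same score. Here is a minimal sketch of such criteria. The usage and 90-day escalation signals come from the prompt above; the weights, cutoffs, seat-based expansion rule, field names, and account figures are all hypothetical.

```python
from dataclasses import dataclass


@dataclass
class Account:
    # Hypothetical fields a skill might fill in from connectors.
    usage_change: float  # fractional change in usage, e.g. -0.15 for a 15% drop
    escalations_90d: int  # support escalations in the last 90 days
    seats_used: int
    seats_contracted: int


def renewal_risk(account: Account) -> int:
    """Return a score from 0 to 100, where higher means riskier."""
    score = 0
    # Assumption: a usage drop of more than 10% adds 50 points.
    if account.usage_change < -0.10:
        score += 50
    # Assumption: 10 points per escalation, counting at most five.
    score += 10 * min(account.escalations_90d, 5)
    return score


def expansion_opportunity(account: Account) -> bool:
    # Assumption: flag accounts using at least 90% of contracted seats.
    return account.seats_used >= 0.9 * account.seats_contracted


# Invented figures for illustration only.
account = Account(usage_change=0.05, escalations_90d=2, seats_used=95, seats_contracted=100)
print(renewal_risk(account), expansion_opportunity(account))  # 20 True
```

The same rules could be written as plain-language instructions in the skill. What matters is that the thresholds are explicit.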

Legal

Review this vendor agreement. Our standard on indemnification is capped at 2x contract value. Flag auto-renewals over 12 months. Use GREEN/YELLOW/RED.

Without a plugin: This prompt covers a few checks on one contract. A full review applies dozens of standard positions across every clause type, and you'd need to restate all of them for each new agreement.

/due-diligence

With your plugin: Skills hold your standard positions across every clause type and your severity classifications. A connector accesses the data room. Claude reviews every document against your playbook and produces a risk-rated summary.
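
A playbook like this pairs each standard position with a severity rule. This minimal sketch covers the two checks from the prompt above. The 2x cap, the 12-month limit, and the color labels come from that prompt; the YELLOW/RED boundaries (3x and 24 months), treating uncapped indemnification as RED, rating a contract by its worst clause, and the function names are assumptions.

```python
from typing import Optional

SEVERITY = ["GREEN", "YELLOW", "RED"]  # ordered from least to most severe


def rate_indemnification(cap: Optional[float], contract_value: float) -> str:
    if cap is None:
        return "RED"  # assumption: uncapped exposure is RED
    multiple = cap / contract_value
    if multiple <= 2:
        return "GREEN"  # within the 2x standard
    return "YELLOW" if multiple <= 3 else "RED"  # assumption: 3x boundary


def rate_auto_renewal(months: int) -> str:
    if months <= 12:
        return "GREEN"  # not over the 12-month limit
    return "YELLOW" if months <= 24 else "RED"  # assumption: 24-month boundary


def overall(ratings: dict[str, str]) -> str:
    # Assumption: the contract takes the rating of its worst clause.
    return max(ratings.values(), key=SEVERITY.index)


# Invented contract terms for illustration only.
ratings = {
    "indemnification": rate_indemnification(cap=200_000, contract_value=100_000),
    "auto_renewal": rate_auto_renewal(months=24),
}
print(ratings)  # {'indemnification': 'GREEN', 'auto_renewal': 'YELLOW'}
print(overall(ratings))  # YELLOW
```

A full review would repeat this pattern for every clause type, which is exactly the detail you don't want to restate for each agreement.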

Refining your plugin

  • Use it on real work and refine as you go. If you run a skill and something's off (a step is missing, the criteria need adjusting, the output format isn't right), tell Claude, and it can update the plugin so you can save the new version. Looking through the files after Claude builds them can also help you spot gaps early.
  • Show Claude the deliverable. Upload an example or point Claude to one in a connected drive. Claude picks up the structure, emphasis, and formatting directly.
  • Keep skills focused. Claude composes multiple skills when a task spans several areas, and focused skills with specific descriptions tend to activate more reliably than broad ones. If a skill isn't loading when you expect, its description is likely too vague. Structure it in three parts: what the skill does, when to use it, and what it covers.
  • Consider sub-agents for multi-source or long-running tasks. If a workflow pulls from several tools at once, or if a task regularly hits context limits from processing too much in one pass, sub-agents let Claude split the work across separate context windows.
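
The description structure from "Keep skills focused" can be turned into a small template that refuses to leave a part out. This is a minimal sketch: the helper build_description, its sentence pattern, and the sample wording are hypothetical, not a format Claude requires.

```python
def build_description(does: str, when: str, covers: list[str]) -> str:
    """Hypothetical helper: combine what a skill does, when to use it, and what it covers."""
    if not (does and when and covers):
        raise ValueError("a description needs all three parts")
    # Assumption: this sentence pattern is one reasonable layout, not a required one.
    return f"{does}. Use when {when}. Covers {', '.join(covers)}."


description = build_description(
    does="Reviews vendor agreements against our playbook",
    when="someone shares a vendor contract for review",
    covers=["indemnification caps", "auto-renewal terms"],
)
print(description)
```

Compared with a vague description like "Helps with contracts," the result names the task, the trigger, and the scope, which gives Claude more to match against.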

Things to know

  • Plugins work across Claude. Your plugin's skills are available in conversations, in tasks, and in Claude Code.
  • Plugins you add are saved to your account. Whether you add them in Claude on the web or in Claude Desktop, they follow you to Claude Code as well. Plugins your organization distributes work differently: they usually come from a private marketplace your admin manages, and an admin can make a plugin available for people to install or have it installed by default.
  • Sharing with teammates isn't automatic, but you have options. You can share a plugin as a .plugin file, host it on GitHub so teammates can get your updates, or have an admin provision it across your org. On Team and Enterprise plans, you can also select Share to give it to specific people. Learn more about sharing plugins.
  • Skills and connectors can also live outside plugins. If you have personal context that applies across everything you do in Claude and isn't tied to one plugin, you can add a skill or a connector by itself.

Plugins are available on all paid plans (Pro, Max, Ultra, Team, Enterprise). Browse available plugins.
