How to choose between Claude's Voice Mode and Dictation

Understand when to choose voice mode versus dictation while working with Claude.

6 min · Claude

Some problems you can't just talk your way through on your own. You keep circling the same few options. You can't tell what someone actually meant. You know something's off but not where. Those are the moments to think out loud with a partner sharp enough to keep up and push back instead of just nodding along. That's voice mode.

Most of the time, though, you already know what you want to say or do, and you just want to get it done quickly without reaching for the keyboard. That's dictation.

Claude gives you both, and they're built for different moments. This guide is about telling them apart: dictation gets your words down; voice mode helps you work out what you think.

Dictation: typing with your voice

Dictation is like typing with your voice. You speak, your words become text in the message box, and Claude replies in text the way it always does. It swaps your keyboard for your voice; everything else about the conversation stays the same.

On your computer, you press the mic, speak, and send when you're ready. On your phone, you tap the mic, speak, and tap the arrow to send. Where the app offers hold to talk, you can also hold the mic while you talk and let go to send.

Voice mode: a spoken conversation

Voice mode is a spoken conversation. You talk and Claude talks back, and you never need the keyboard. You can interrupt Claude mid-sentence when it's heading somewhere you didn't intend. You can ask the next question the moment it occurs to you, the way you would with a person.

When to reach for which

Start from where you are: if you already know what you want to say or do, use dictation. If you're trying to figure something out or practice, use voice mode.

Voice mode

Thinking and deciding

  • Think something through. Say your ideas out loud. Claude follows the whole conversation and asks questions that show you what you're missing. This helps when you're weighing a job offer, a business plan, or a decision you can't settle.
  • Capture your thoughts before they fade. Talk through what happened in a meeting as it comes back to you, and Claude keeps track of the pieces. The conversation saves like any chat, so you can ask for the decisions and action items later as text.

Practicing and learning

  • Prepare for an interview, a negotiation, or a hard conversation. Ask Claude to play the other side and throw you follow-up questions you didn't prepare for.
  • Practice a language. You can hear how something is pronounced and try it yourself in a real back-and-forth. Voice mode works in many languages beyond English.

Working with your email, documents, and tools

  • Work through a dense document. Add the document to the conversation and ask your way through it, from what it says to what's missing to where you'd push back.
  • Prepare for a customer call. Ask Claude to brief you from your calendar and CRM. Afterward, talk through how the call went and have Claude draft the notes.

Dictation

  • You have a long, messy request in your head. Speaking is faster than typing, and Claude can understand even rough phrasing.
  • You need to look over your prompt before it goes to Claude. Your speech becomes text in the message box, where you can edit it before sending.
  • You want the response back as text. A plan, a table, or a draft is easier to work with when you can see, copy, or edit it.
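
If it helps to see the choice as a checklist, here is a minimal sketch of it in Python. The names (Situation, pick_mode, and the fields) are hypothetical and are not part of any Claude product or API. Checking the text-related needs first follows this guide's tiebreaker: if you're unsure, think about the output you want back, and if it's text you can read and reuse, that's dictation.

```python
from dataclasses import dataclass


# Hypothetical type for illustration only; not a Claude API.
@dataclass
class Situation:
    knows_what_to_say: bool               # the request is already clear in your head
    practicing: bool = False              # rehearsing an interview, a language, etc.
    needs_to_review_prompt: bool = False  # you want to edit the text before sending
    wants_text_reply: bool = False        # you want a plan, table, or draft to reuse


# Hypothetical helper that suggests a mode for a given situation.
def pick_mode(situation: Situation) -> str:
    # Needing text to edit or reuse points to dictation.
    if situation.needs_to_review_prompt or situation.wants_text_reply:
        return "dictation"
    # Practicing or still working something out suits a spoken conversation.
    if situation.practicing or not situation.knows_what_to_say:
        return "voice mode"
    # You know what you want to say, so just get the words down.
    return "dictation"


# Weighing a job offer you haven't settled on yet.
print(pick_mode(Situation(knows_what_to_say=False)))  # voice mode
# A long request you already have in your head.
print(pick_mode(Situation(knows_what_to_say=True)))  # dictation
```

Treat it as a rule of thumb rather than a strict test, since real situations often mix these signals.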

Voice mode features

If you tried voice mode early on, here's what's different:

  • It keeps up with harder questions: On paid plans, voice conversations can now run on the more capable Claude models, Opus and Sonnet, in addition to our quicker model, Haiku. You can also use the model picker to switch models mid-conversation as things get more complex. The model you already use for text carries over to voice.
  • It can reach your daily tools, mid-conversation: On paid plans, Claude can now pull from your connected apps (email, calendar, docs, Slack) without you leaving the conversation. (Searching the web is not new; voice could already do that.) Ask it to catch you up on today's email while you make coffee.
  • It speaks many more languages (in beta for languages beyond English): Pick your language in settings, or ask Claude to switch. Claude doesn't detect your language automatically.
  • It remembers: Voice conversations are saved like any other chat, and Claude can draw on memory and your past conversations, so you can pick up where you left off.

Voice mode settings

Voice mode has a few settings of its own:

  • Select Claude's listening mode: Go hands-free so Claude listens the whole time and you can speak whenever a thought arrives. Or, in the iOS and Android apps, select push-to-talk so Claude hears you only while you hold the button; letting go sends what you said.
  • Change Claude's language: Voice conversations work in many languages beyond English (in beta). Claude doesn't detect your language automatically, so choose it before you start.
  • Pick the voice Claude speaks with: Choose the one you like from several options.
  • Choose the model behind the conversation (paid plans): Your usual chat model carries over as the default, and you can switch to a more capable model when the conversation calls for it.

Using them together

You can start in one and finish in the other. Think something through in voice mode on a walk, and when you've made up your mind, ask Claude to sum up the plan. The conversation is saved like any other chat, so everything you talked through is there as text when you come back to it. Open it again at your desk and dictate the follow-up.

A few things to know

  • Voice mode is available on every plan. It's built first for your phone (iOS and Android) and is also available on the web and in the desktop app.
  • In voice mode, paid plans include more capable models and tool connections.
  • In a voice mode conversation, you can mute the mic whenever you don't want Claude listening.
  • Dictation is available on the web, on mobile, and in the desktop app. It also understands many languages.

For more on voice mode, the help center article covers settings and getting set up.

Get started

Next time you're about to type a long message to Claude, try using dictation to speak it instead. And next time you catch yourself wishing you could talk something through, open voice mode and think out loud. If you're unsure which one to use, think about what sort of output you want back. If it's text you can read and reuse, that's dictation. If it's a conversation, that's voice mode. Either way, Claude keeps up as you do your best thinking.