How to create a skill with Claude through conversation

Learn how to create Claude Skills through natural conversation by describing workflows and having Claude structure them into reusable formats.

6 min · Claude

With Skills, you can teach Claude specific workflows, tools, and processes. A skill gives Claude a playbook it can reference whenever you need a particular type of help, whether that's generating reports in your company's format, cleaning and using data the way you normally do, or pulling and analyzing CRM data your way.

There are two paths for creating skills. One is to write the files yourself, which gives you full control over structure and implementation. See How to create custom skills and Skills authoring best practices for that approach.

This guide focuses on the other path: creating skills through conversation with Claude. You describe your process naturally, and Claude handles the formatting and structure. This approach makes Skills accessible to anyone, regardless of technical background.

New to skills? See What are Skills and Skills user guide to get started.

Creating a skill through conversation

Creating a skill with Claude means having a conversation where you explain your approach and share any materials you want included. Claude translates this into a properly formatted skill that can work in future chats.

1. Start a conversation

Open a new chat and say something like "I want to create a skill for quarterly business reviews" or "I need a skill that knows how to analyze customer feedback."

If you have materials that show your approach (templates you use, examples of work you're proud of, brand guidelines you follow, data files you reference), upload them. You can also mention any connected tools Claude should use. If you're unsure what else to include, ask Claude for guidance.

2. Answer Claude's questions

Claude will ask about your process. Provide enough detail that someone capable but unfamiliar could follow your approach.

You'll get questions about concrete usage ("Can you give examples of when you'd use this skill?") or about your process ("What makes output good for this type of work?").

3. Claude builds the skill

If you open the steps Claude took, you will see it load a skill-creator skill, which supplies best practices for structuring a skill. Claude creates a SKILL.md file (the instruction file every skill needs), organizes any materials you've provided, and generates code for the operations you described that need to run the same way every time. Claude then packages everything into a skill file.
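
Claude handles packaging for you, but a minimal sketch can show what the step amounts to: validate the skill (here, only by confirming that SKILL.md exists), then bundle the whole folder into one file. The skill file is a ZIP archive with a .skill extension, named after the skill. The package_skill function, the quarterly-review folder, and summarize.py are hypothetical names, and this is not the code skill-creator itself runs.

```python
import tempfile
import zipfile
from pathlib import Path


def package_skill(skill_dir: Path, out_dir: Path) -> Path:
    """Hypothetical helper: bundle a skill folder into one archive."""
    if not (skill_dir / "SKILL.md").is_file():
        raise FileNotFoundError("every skill needs a SKILL.md file")
    # The skill file is a ZIP archive with a .skill extension, named after the skill.
    archive = out_dir / f"{skill_dir.name}.skill"
    with zipfile.ZipFile(archive, "w", zipfile.ZIP_DEFLATED) as zf:
        for path in sorted(skill_dir.rglob("*")):
            if path.is_file():
                # Keep the skill's folder name as the top level of the archive.
                zf.write(path, path.relative_to(skill_dir.parent).as_posix())
    return archive


# Build a throwaway skill (hypothetical contents) and package it.
with tempfile.TemporaryDirectory() as tmp:
    root = Path(tmp)
    skill = root / "quarterly-review"
    (skill / "scripts").mkdir(parents=True)
    (skill / "SKILL.md").write_text("Instructions go here.\n", encoding="utf-8")
    (skill / "scripts" / "summarize.py").write_text("print('ok')\n", encoding="utf-8")
    with zipfile.ZipFile(package_skill(skill, root)) as zf:
        names = sorted(zf.namelist())

print(names)
```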

4. Save and test the skill

Save the skill file that Claude creates. From your skills list, you can see which skills you have and add or remove them as needed.

Test your skill by describing a task it should handle. Check whether Claude recognizes the situation (open the steps Claude took and look for one that loads the skill) and whether it produces the expected outcome. If something's off, tell Claude what to change and ask it to update the skill. Repeat until the skill works reliably.
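
One way to keep this loop organized is to log each test prompt and decide what to ask Claude to change. The sketch below is an illustration, not a Claude feature: you fill in the observations by hand, and the Trial class, the next_fix function, and the sample prompts are hypothetical. It assumes that loading problems usually trace back to the skill's description and output problems to its instructions.

```python
from dataclasses import dataclass


@dataclass
class Trial:
    """Hypothetical record of one manual test of the skill."""
    prompt: str
    should_load: bool  # you expect the skill to apply to this prompt
    loaded: bool       # you saw a step that loads the skill
    output_ok: bool    # the result matched what you expected


def next_fix(trial: Trial) -> str:
    # Assumption: loading issues point to the description, output issues to the instructions.
    if trial.should_load and not trial.loaded:
        return "broaden the description"
    if trial.loaded and not trial.should_load:
        return "narrow the description"
    if trial.loaded and not trial.output_ok:
        return "revise the instructions"
    return "no change"


trials = [
    Trial("Draft our Q3 business review", True, True, True),
    Trial("Summarize last quarter for leadership", True, False, False),
    Trial("Write a birthday note", False, False, True),
]
for trial in trials:
    print(f"{trial.prompt}: {next_fix(trial)}")
```

Including a prompt that should not load the skill helps catch a description that is too broad.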

Skills you can build

You can build skills for a range of tasks. Skills can capture how your organization works, give you access to specialized expertise you don't personally have, or work together to handle complex workflows.

  • CRM automation skill: creates contacts, updates opportunities, maintains data standards to eliminate repetitive entry
  • Legal contract review skill: evaluates agreements against standard terms, identifies risky clauses, suggests protective language
  • Sprint planning skill: calculates team velocity, estimates work based on past patterns, allocates capacity, generates planning docs
  • SEO content skill: analyzes opportunities, structures for search intent, optimizes while maintaining brand voice
  • Music composition skill: creates original tracks with realistic instruments, applies genre conventions, exports for production
  • Report automation skill: gathers monthly data, applies calculations, generates visualizations, formats results in your template, distributes them to stakeholders
  • Skill reviewer skill: evaluates another skill's effectiveness, suggests improvements to instructions, identifies missing edge cases, recommends structure changes
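
To make one of these concrete, here is a rough sketch of the arithmetic a sprint planning skill might encode. It assumes velocity is the average of the last three sprints and that capacity scales with available person-days. Your team's rules may differ, and the function names and numbers are hypothetical.

```python
import math
from statistics import fmean


def velocity(completed_points: list[int], window: int = 3) -> float:
    # Assumption: velocity is the mean of the most recent `window` sprints.
    return fmean(completed_points[-window:])


def planned_points(completed_points: list[int], available_days: int, normal_days: int) -> int:
    # Scale velocity by the share of person-days available, then round down.
    return math.floor(velocity(completed_points) * available_days / normal_days)


history = [21, 30, 27, 24]  # hypothetical points completed per sprint
print(velocity(history))                # 27.0
print(planned_points(history, 40, 50))  # 21
```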

What you can include within a skill

Skills bundle three types of content: instructions, reference materials, and scripts. Knowing these components helps you articulate what you need when creating a skill with Claude.

[Figure: The my-skill-name folder with SKILL.md and the scripts, references, and assets folders, beside an example SKILL.md template.]
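
As a minimal sketch, the my-skill-name layout can be recreated in a few lines. The folder names match that layout; the scaffold_skill function is a hypothetical helper, and Claude sets up this structure for you when you build a skill through conversation.

```python
import tempfile
from pathlib import Path


def scaffold_skill(parent: Path, name: str) -> Path:
    """Hypothetical helper: create an empty skill folder."""
    root = parent / name
    # scripts holds executable code; references and assets hold supporting files.
    for folder in ("scripts", "references", "assets"):
        (root / folder).mkdir(parents=True, exist_ok=True)
    # SKILL.md starts empty here and later holds the instructions.
    (root / "SKILL.md").touch()
    return root


with tempfile.TemporaryDirectory() as tmp:
    skill = scaffold_skill(Path(tmp), "my-skill-name")
    layout = sorted(item.name for item in skill.iterdir())

print(layout)  # ['SKILL.md', 'assets', 'references', 'scripts']
```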

Instructions

Every skill needs a SKILL.md file that explains your process. When you ask Claude to create a skill, describe your process so Claude can structure it into proper instructions. The top of the SKILL.md file holds the skill's name and a description of what it does. Claude scans this information first to decide whether to load and use the full skill during a conversation. Below that are clear instructions on how to do the task.
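
The sketch below shows this two-part structure: a short header that is read first and a body of instructions below it. It assumes the header sits between two "---" lines with name and description fields. The sample skill text and the split_skill function are hypothetical, and the parser is only an illustration, not how Claude reads the file.

```python
# Hypothetical SKILL.md contents; the "---" header layout is an assumption.
SKILL_MD = """\
---
name: quarterly-business-review
description: Drafts quarterly business reviews. Use when asked for a QBR or quarterly summary.
---

1. Collect the quarter's revenue and customer metrics.
2. Compare each metric with the previous quarter.
3. Fill in the company template and list three next steps.
"""


def split_skill(text: str) -> tuple[dict[str, str], str]:
    """Hypothetical helper: return the header fields and the instructions."""
    # The text before the first "---" is empty, so it is discarded.
    _, header, body = text.split("---\n", 2)
    fields = {}
    for line in header.splitlines():
        # Handles simple "key: value" lines only, not full YAML.
        key, _, value = line.partition(":")
        fields[key.strip()] = value.strip()
    return fields, body.strip()


fields, instructions = split_skill(SKILL_MD)
print(fields["name"])  # quarterly-business-review
```

Because the header is what Claude scans first, it can help for the description to say when to use the skill as well as what it does.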

Reference materials and assets

Sometimes instructions alone aren't enough, and Claude needs actual files to reference or use in the output. To include these, upload any relevant files or information when creating your skill. Claude determines whether to embed the guidance in the SKILL.md instructions or bundle it as a reference file.

  • Brand assets: font files, logos, color palettes, design templates
  • Reference documents: policy guides, workflow procedures, database schemas
  • Templates: spreadsheets with formulas, presentation layouts, document styles
  • Data files: CSV lookup tables, JSON configurations, pricing databases
  • Media files: audio samples, images, video clips
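
For example, a bundled CSV lookup table lets a skill read exact values instead of restating them in its instructions. This is a minimal sketch: the column names, SKUs, prices, and function names are all hypothetical, and the CSV is inlined so the example runs on its own.

```python
import csv
import io
from decimal import Decimal

# Hypothetical pricing table; in a skill this would be a bundled data file.
PRICES_CSV = "sku,unit_price\nA-100,12.50\nB-200,4.00\n"


def load_prices(text: str) -> dict[str, Decimal]:
    # Decimal keeps currency amounts exact, unlike binary floats.
    reader = csv.DictReader(io.StringIO(text))
    return {row["sku"]: Decimal(row["unit_price"]) for row in reader}


def quote(order: dict[str, int], prices: dict[str, Decimal]) -> Decimal:
    # An unknown SKU raises KeyError rather than producing a guessed price.
    return sum((prices[sku] * qty for sku, qty in order.items()), Decimal("0"))


prices = load_prices(PRICES_CSV)
print(quote({"A-100": 2, "B-200": 3}, prices))  # 37.00
```

With this design, updating a price means editing the data file while the instructions stay the same.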

Scripts

Scripts are executable code files that Claude can run to handle complex operations more reliably than instructions alone. You don't need to write them yourself. When you describe tasks that call for a script, Claude recognizes them and writes the code automatically. Examples include:

  • Data work for tasks like cleaning data, running calculations, and creating charts or dashboards
  • Document work to handle file processing tasks like batch editing and applying formatting
  • Integrations to connect your skill to other tools you use, such as fetching data from external sources
  • Media processing to transform images, edit videos, and generate audio
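
As an illustration of data work, suppose you told Claude to "trim whitespace, lowercase emails, and drop blank or duplicate contacts." A script for those rules might look something like this sketch. The rules, the clean_contacts function, the field names, and the sample rows are hypothetical, and the code Claude writes for you may differ.

```python
def clean_contacts(rows: list[dict[str, str]]) -> list[dict[str, str]]:
    """Hypothetical cleaning script: apply the same rules on every run."""
    seen = set()
    cleaned = []
    for row in rows:
        email = row["email"].strip().lower()
        # Skip rows with no email and repeats of an email already kept.
        if not email or email in seen:
            continue
        seen.add(email)
        cleaned.append({"name": row["name"].strip(), "email": email})
    return cleaned


# Hypothetical sample input.
raw = [
    {"name": " Ada ", "email": "ADA@example.com "},
    {"name": "Ada", "email": "ada@example.com"},
    {"name": "Lin", "email": ""},
]
print(clean_contacts(raw))  # [{'name': 'Ada', 'email': 'ada@example.com'}]
```

The same input always gives the same output, which is why fixed rules like these suit a script.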
