In Claude, a plugin bundles the skills and connectors for a role into a single package. Anthropic publishes pre-built plugins for roles like Sales, Finance, Legal, and Marketing, each with skills for that role's common workflows.
Out of the box, those skills are generic templates. Customizing a plugin rewrites them with your team's tools, standards, and reference material, so the same skills produce work that matches how your team does it.
If you're new to Claude, /setup-claude walks you through setting up your first plugin and connectors. See Get started in three steps.
Start a customize session
Open your plugins, select the plugin, and choose Edit with Claude from its menu.
Claude looks through your connected tools — Slack, email, Drive — for signs of which systems your team uses, then asks you questions to confirm what it found and fill in what it couldn't. Once you answer, Claude rewrites the plugin's skills to reference your tools, adds the matching connectors, and packages the result for you to save.
The questions depend on the plugin and what's already in your workspace, so treat the session as a conversation — answer what's asked, and add anything else Claude should know about how your team works.
What to give Claude
Claude asks which tools you use and leaves room for anything else you want to add. Your tool answers wire the plugin to the right connectors; the open-ended part is where you describe how your team actually works.
- Your tools. Pre-built skills reference tools generically (the CRM, the data warehouse). Naming yours maps each skill to the right connector, so /variance-analysis queries Snowflake and /call-prep reads from Salesforce without asking. If a connector you name isn't enabled yet, Claude lists it for you to connect later.
- How your team works. The defaults and standards a new teammate would need to know: what you call things, what counts as done, when something gets escalated. The role examples below show what this looks like for each plugin.
- Reference documents. Point Claude at examples of finished work — last quarter's close package, a brand guide, a redline that landed, your memo template. Claude reads them and writes the relevant patterns into the plugin's skills, so future output matches your formats.
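The effect of naming your tools can be pictured with a minimal sketch. It is a simplified model, not how Claude performs the rewrite: it assumes plain string substitution, and the function name and sample skill text are hypothetical. It shows the two outcomes described above, a skill that names your tools and a list of connectors you still need to enable.

```python
# Simplified, hypothetical model: plain substitution stands in for Claude's rewrite.
def customize_skill(text, tool_names, enabled_connectors):
    """Swap generic tool references for named tools and list connectors to enable."""
    to_connect = []
    for generic, named in tool_names.items():
        if generic in text:
            text = text.replace(generic, named)
            # A named tool without an enabled connector is listed for later.
            if named not in enabled_connectors:
                to_connect.append(named)
    return text, to_connect


TOOL_NAMES = {"the CRM": "Salesforce", "the data warehouse": "Snowflake"}
skill = "Read the account from the CRM, then query the data warehouse."  # hypothetical

rewritten, missing = customize_skill(skill, TOOL_NAMES, {"Salesforce"})
print(rewritten)  # Read the account from Salesforce, then query Snowflake.
print(missing)    # ['Snowflake']
```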
Review what Claude built
When the session finishes, Claude shows a summary of what changed and the plugin as a file card in the conversation. A plugin is a folder of plain-text instruction files, and you can click through any of them to read exactly what a skill will do.
Click Save plugin to add it to your account. From here, editing is the same as customizing: open a session with the plugin and tell Claude what to change.
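Because a plugin is a folder of plain-text files, ordinary file tools can review it too. The sketch below assumes you keep local copies of the folder from before and after a session; the skill text and helper functions are hypothetical. It lists the files that were added, removed, or edited.

```python
import tempfile
from pathlib import Path


def read_plugin(folder):
    """Map each file's relative path to its text (assumes every file is UTF-8 text)."""
    root = Path(folder)
    return {
        path.relative_to(root).as_posix(): path.read_text(encoding="utf-8")
        for path in root.rglob("*")
        if path.is_file()
    }


def changed_files(before, after):
    """Return paths that exist on only one side or whose text differs."""
    return sorted(p for p in before.keys() | after.keys() if before.get(p) != after.get(p))


with tempfile.TemporaryDirectory() as tmp:
    # Sample skill files, created here only for the demo.
    skills = Path(tmp) / "skills"
    (skills / "call-prep").mkdir(parents=True)
    (skills / "forecast").mkdir()
    (skills / "call-prep" / "SKILL.md").write_text("Read from the CRM.", encoding="utf-8")
    (skills / "forecast" / "SKILL.md").write_text("Weight the pipeline.", encoding="utf-8")
    before = read_plugin(tmp)

    # Simulate a customize session editing one skill.
    (skills / "call-prep" / "SKILL.md").write_text("Read from Salesforce.", encoding="utf-8")
    after = read_plugin(tmp)

print(changed_files(before, after))  # ['skills/call-prep/SKILL.md']
```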
Keep improving it
You don't need to cover everything in the first pass. Run a skill, and when you spot something to adjust (a step to add, a format to match more closely), tell Claude in the same session: "Add this to the plugin so it's right next time." Claude updates the skill, and you save the plugin again to keep the change.
To see what's still generic, start another customize session and ask: "What placeholders are left in this plugin?"
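If you have a local copy of the plugin folder, a rough version of the same check is a text search. This sketch searches the .md files, including each skill's SKILL.md, and assumes that leftover placeholders look like generic phrases such as "the CRM"; the phrase list, skill text, and function are hypothetical.

```python
import tempfile
from pathlib import Path

# Assumption: placeholders appear as generic phrases like these.
GENERIC_PHRASES = ["the CRM", "the data warehouse"]


def find_placeholders(folder, phrases):
    """Return (path, line number, phrase) for each case-insensitive match."""
    root = Path(folder)
    hits = []
    for path in sorted(root.rglob("*.md")):  # includes each skill's SKILL.md
        lines = path.read_text(encoding="utf-8").splitlines()
        for number, line in enumerate(lines, start=1):
            for phrase in phrases:
                if phrase.lower() in line.lower():
                    hits.append((path.relative_to(root).as_posix(), number, phrase))
    return hits


with tempfile.TemporaryDirectory() as tmp:
    # Sample skill files: one customized, one still generic.
    skills = Path(tmp) / "skills"
    (skills / "call-prep").mkdir(parents=True)
    (skills / "forecast").mkdir()
    (skills / "call-prep" / "SKILL.md").write_text("Read from Salesforce.\n", encoding="utf-8")
    (skills / "forecast" / "SKILL.md").write_text(
        "Forecast\nPull open deals from the CRM.\n", encoding="utf-8"
    )
    leftovers = find_placeholders(tmp, GENERIC_PHRASES)

print(leftovers)  # [('skills/forecast/SKILL.md', 2, 'the CRM')]
```

A search like this finds only the phrases you list, so it complements asking Claude rather than replacing it.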
Examples by role
Each role below shows the same three inputs — tools, how the team works, reference documents — and what the plugin's skills do once they're in place.
Sales
Connect: your CRM (like HubSpot or Salesforce) and call-recording tool.
Share: your qualification framework, deal stages, and competitive positioning.
Reference: proposals and outreach that landed well.
Result: /call-prep now produces briefs using your framework and recent call context. /forecast now weights pipeline by your stage probabilities.
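To see why your stage probabilities matter, here is a minimal sketch of a weighted pipeline, assuming each deal counts as its amount times its stage's win probability. The stages, percentages, and deal amounts are hypothetical, and the skill's own calculation may differ.

```python
# Hypothetical stages and win probabilities, in percent.
STAGE_PROBABILITY = {"discovery": 10, "proposal": 50, "negotiation": 80}


def weighted_pipeline(deals, probabilities):
    """Sum each deal's amount scaled by its stage probability (assumed formula)."""
    return sum(amount * probabilities[stage] / 100 for stage, amount in deals)


# Hypothetical open deals as (stage, amount) pairs; unweighted total is 165,000.
deals = [("discovery", 100_000), ("proposal", 40_000), ("negotiation", 25_000)]

forecast = weighted_pipeline(deals, STAGE_PROBABILITY)
print(forecast)  # 50000.0
```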
Finance
Connect: your ERP or data warehouse.
Share: your chart of accounts, materiality thresholds, and close calendar.
Reference: last period's close package and your memo template.
Result: /variance-analysis now decomposes by your drivers and flags what crosses your thresholds. /reconciliation now produces workpapers in your format.
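As an illustration of decomposing by driver and flagging against a threshold, the sketch below assumes a standard price/volume split of a revenue variance. The choice of drivers, the threshold, the figures, and the function names are hypothetical stand-ins for what your team would supply.

```python
def decompose_variance(budget_qty, budget_price, actual_qty, actual_price):
    """Split actual-minus-budget revenue into volume and price effects (assumed drivers)."""
    volume = (actual_qty - budget_qty) * budget_price  # quantity change at budget price
    price = (actual_price - budget_price) * actual_qty  # price change at actual quantity
    return {"volume": volume, "price": price, "total": volume + price}


def flag_material(variances, threshold):
    """Return the lines whose absolute variance meets or exceeds the threshold."""
    return [name for name, value in variances.items() if abs(value) >= threshold]


# Hypothetical figures: budget 1,000 units at 50, actual 900 units at 54.
variances = decompose_variance(1_000, 50, 900, 54)
print(variances)  # {'volume': -5000, 'price': 3600, 'total': -1400}

# Hypothetical materiality threshold of 4,000.
print(flag_material(variances, 4_000))  # ['volume']
```

In this example the net variance stays under the threshold while the volume effect crosses it, which is the kind of offset a total-only check would miss.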
Legal
Connect: your document store.
Share: your standard positions by clause type — what's acceptable, what's negotiated, what's escalated.
Reference: past redlines and your fallback clause library.
Result: /review-contract now flags deviations against your positions with your severity labels. /triage-nda now screens against your defaults for term, jurisdiction, and carveouts.
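One way to think about what to share is to write your defaults as explicit rules. This minimal sketch screens an NDA on term, jurisdiction, and carveouts. The default values, the severity assigned to each deviation, and the function name are all hypothetical; they show the level of detail worth giving Claude, not what the skill runs.

```python
# Hypothetical team defaults.
MAX_TERM_MONTHS = 24
JURISDICTIONS = {"Delaware", "New York"}
REQUIRED_CARVEOUTS = {"public information", "independently developed"}

# Hypothetical severity labels, ordered from least to most serious.
SEVERITY = ["acceptable", "negotiate", "escalate"]


def triage_nda(term_months, jurisdiction, carveouts):
    """Return the most serious label and the list of (label, issue) findings."""
    findings = []
    if term_months > MAX_TERM_MONTHS:
        findings.append(("negotiate", f"term of {term_months} months"))
    if jurisdiction not in JURISDICTIONS:
        findings.append(("escalate", f"jurisdiction {jurisdiction}"))
    for missing in sorted(REQUIRED_CARVEOUTS - set(carveouts)):
        findings.append(("negotiate", f"missing carveout: {missing}"))

    # With no findings, the NDA matches the defaults.
    labels = [label for label, _ in findings]
    return max(labels, key=SEVERITY.index, default="acceptable"), findings


label, findings = triage_nda(36, "Delaware", ["public information"])
print(label)  # negotiate
```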
Marketing
Connect: your CMS and analytics.
Share: your audience segments, channel mix, and style guide.
Reference: brand guidelines and past campaigns that performed.
Result: /campaign-plan now builds briefs for your audiences and channels. /draft-content now writes in your voice for your formats.
Share with your team
The customize session ends with a packaged .plugin file you can pass around.
- Send the file: teammates select Add › Upload plugin on the plugins page.
- Host on GitHub: push the plugin folder to a repo that is set up as a marketplace. Teammates add that marketplace, add the plugin from it, and can check for updates after you push.
- Hand it to your admin: an admin can add the plugin for your organization and, on Enterprise plans, give it to one group, so everyone in that department gets the same pre-configured version. See Manage plugins for your organization.
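For the GitHub option, setting up a marketplace may come down to adding a manifest that lists the plugins in the repo. The sketch below assumes the Claude Code convention of a .claude-plugin/marketplace.json file with name, owner, and plugins fields, so confirm the format against the current marketplace documentation. The plugins/ folder, the marketplace and plugin names, and the function are hypothetical.

```python
import json
import tempfile
from pathlib import Path


def write_marketplace(repo, name, owner):
    """Write a manifest listing every folder under plugins/ (hypothetical layout)."""
    repo = Path(repo)
    plugins = [
        {"name": folder.name, "source": f"./plugins/{folder.name}"}
        for folder in sorted((repo / "plugins").iterdir())
        if folder.is_dir()
    ]
    # Assumption: manifest path and fields follow the Claude Code marketplace format.
    manifest = {"name": name, "owner": {"name": owner}, "plugins": plugins}
    target = repo / ".claude-plugin" / "marketplace.json"
    target.parent.mkdir(exist_ok=True)
    target.write_text(json.dumps(manifest, indent=2) + "\n", encoding="utf-8")
    return target


with tempfile.TemporaryDirectory() as tmp:
    # Hypothetical repo holding one customized plugin folder.
    (Path(tmp) / "plugins" / "sales").mkdir(parents=True)
    path = write_marketplace(tmp, "team-plugins", "Example Team")
    written = json.loads(path.read_text(encoding="utf-8"))

print(written["plugins"])  # [{'name': 'sales', 'source': './plugins/sales'}]
```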
Things to note
- Plugins you add in Claude on the web or in Claude Desktop are saved to your account, not to your computer. If Claude tells you that customizing is only available in the desktop app, start the session there.
- Plugins can come from a few places: Anthropic's pre-built set, ones you add or build, and ones your organization provisions. The first two are yours to edit. You can't edit a plugin your organization manages or one a teammate shared with you.
- Skills and connectors also exist outside plugins. A standalone skill you add is available in every session, with or without a plugin.
Learn more
- Customize Claude for the work you do: connectors, skills, instructions, and plugins together.
- Get started in three steps: add your first plugin with /setup-claude.
- Build a plugin from scratch: when the pre-built plugins don't cover your workflow.
- Use plugins in Claude: add, turn on, and manage plugins.