The Small Business plugin puts Claude to work across the tools you already use: your accounting, payments, CRM, design, contracts, email, files, and calendar. You describe the job in plain English, and Claude reads the data, does the work, and shows you the result before anything sends, posts, or pays.
Running the plugin well is an act of delegation, in two moves: you put the job into plain words so Claude picks the right skill for it, and you stay involved while the work happens, reading what Claude stages before anything goes out. Claude works as a collaborator you direct: it brings the capability, and the intent and the judgment calls stay with you.
Install and run the plugin
You'll need a Pro, Max, Ultra, Team, or Enterprise plan. You can add the plugin in Claude on the web or in the Claude desktop app.
- Open Claude and select Customize in the left sidebar, then Plugins.
- Open Discover.
- Select Small Business, then Add.
- Connect your tools when asked.
After you add the plugin, all of the skills listed below are available. To tailor the plugin to your business and workflow, see the Customize the plugin for your business section of this guide.
To run a skill:
- Type / in the chat bar and pick it from the list, or
- Describe the job in plain English and Claude picks the skill that fits.
Either way, Claude follows the skill's instructions for that task. To learn more, see What are skills and Use plugins in Claude.
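If it helps to picture the difference between the two ways of running a skill, here is a minimal sketch. It is not how Claude actually chooses: simple keyword overlap stands in for Claude's reading of your request. The skill names come from this plugin, while `pick_skill` and the keyword sets are hypothetical.

```python
import re
from typing import Optional

# Assumption: these keyword sets are made up for illustration.
# Keyword overlap is a stand-in for Claude's judgment, not its real routing.
SKILL_KEYWORDS = {
    "invoice-chase": {"invoice", "invoices", "overdue"},
    "plan-payroll": {"payroll"},
    "restock": {"reorder", "suppliers"},
}


def pick_skill(message: str) -> Optional[str]:
    """Hypothetical helper: return the skill to run, or None if nothing fits."""
    text = message.strip()

    # Way 1: a leading slash names the skill directly, so nothing is inferred.
    if text.startswith("/"):
        parts = text[1:].split()
        name = parts[0] if parts else ""
        return name if name in SKILL_KEYWORDS else None

    # Way 2: plain English, so choose the skill that shares the most words.
    words = set(re.findall(r"[a-z]+", text.lower()))
    best = max(SKILL_KEYWORDS, key=lambda s: len(SKILL_KEYWORDS[s] & words))
    return best if SKILL_KEYWORDS[best] & words else None


print(pick_skill("/restock"))                     # restock
print(pick_skill("Which invoices are overdue?"))  # invoice-chase
```

The slash path involves no guessing, which makes it the natural fallback when a plain-English request lands on a skill you didn't mean.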
What's in the plugin
A plugin bundles a set of skills and the connectors they read from. Each skill is a set of instructions for a specific task. With the plugin installed, Claude already knows the steps for a range of tasks, so your prompt for one needs only a few words.
Some skills in this plugin run several others in sequence, asking for your decision between steps, so a bigger job is still one ask. The table lists each skill, what it does, and the tools it reads from.
| Skill | What it does | Tools it uses |
|---|---|---|
| Set up the plugin | | |
| smb-onboard | The setup skill. Asks about your business, helps you connect your tools, and saves your context so every other skill knows it. | All connectors |
| Extend beyond what's available | | |
| build-connector | Connects Claude to a tool that doesn't have an official connector yet. | Claude connector directory, Zapier |
| build-agent | Turns a task you keep doing by hand into a skill you can run by name or on a schedule. | Native |
| Run the business | | |
| /pay-the-bills | Codes your bills, checks you have the cash, and lines up the payment run for your OK. Runs ap-processor, cash-flow-snapshot, month-end-prep. | Expensify, Gmail, Gusto, Intuit QuickBooks, MYOB, NetSuite, Notion, PayPal, Ramp, Shopify, Square, Stripe, Xero, Zoho Books |
| /restock | Figures out what to reorder, drafts the purchase orders and supplier emails, and logs them in your books. Runs inventory-planner, ap-processor. | Expensify, Gmail, Google Calendar, Intuit QuickBooks, NetSuite, Notion, Ramp, Shopify, Square, Xero, Zoho Books |
| /report-pack | Runs your saved reports on a schedule and adds a quick business snapshot for context. Runs report-builder, business-pulse. | Any data source |
| /monday-brief | One page to start the week: cash, sales, pipeline, your calendar, and the one thing that most needs you. Runs business-pulse, report-builder. | Docusign, Expensify, Gmail, Google Calendar, Google Drive, Gusto, HubSpot, Intuit QuickBooks, MYOB, NetSuite, PayPal, Ramp, RingEX Chat, Shopify, Slack, Square, Stripe, TikTok Ads, Xero, Zoho Books, Zoho Desk |
| /close-month | Closes your books, updates your cash forecast, and writes the close packet for your accountant. Runs month-end-prep, cash-flow-snapshot, report-builder. | Expensify, Google Drive, Gusto, Intuit QuickBooks, MYOB, NetSuite, PayPal, Ramp, Shopify, Square, Stripe, Xero, Zoho Books |
| /tax-prep | Makes sure your books are closed, then prepares your quarterly taxes or 1099 list for your accountant. Runs month-end-prep, tax-season-organizer. | Expensify, Gusto, Intuit QuickBooks, MYOB, NetSuite, Notion, PayPal, Ramp, Shopify, Square, Stripe, Xero, Zoho Books |
| /plan-payroll | Checks you'll have the cash for payroll, drafts reminders for overdue invoices, and gets the run ready for you to submit. Runs cash-flow-snapshot, invoice-chase, payroll-prep. | Airwallex, Gmail, Gusto, Intuit QuickBooks, Microsoft 365, MYOB, NetSuite, Notion, PayPal, Ramp, Shopify, Square, Stripe, Xero, Zoho Books |
| inbox-manager | Sorts your inbox, tells you what needs you, and drafts replies in your voice. | Gmail, Google Calendar, Microsoft 365, Notion, Slack |
| report-builder | Builds a report you describe in plain English and saves it so you can rerun it anytime. | Any data source |
| ap-processor | Pulls bills from your inbox or uploads, codes them to the right account, and lines up who to pay. | Expensify, Gmail, Intuit QuickBooks, NetSuite, Notion, Ramp, Xero, Zoho Books |
| payroll-prep | Checks timesheets, flags anything that looks off, and gets payroll ready for you to submit. | Gusto, Intuit QuickBooks, MYOB, NetSuite, Notion, Xero, Zoho Books |
| inventory-planner | Tracks how fast each item sells, warns you before you run out, and drafts the reorders. | Google Calendar, Intuit QuickBooks, NetSuite, Shopify, Square |
| ticket-deflector | Reads a customer email, looks up their order and history, and drafts a reply matched to the situation. | Atlassian, Gmail, HubSpot, Notion, PayPal, RingEX Chat, Shopify, Square, Stripe, Zoho Desk |
| cash-flow-snapshot | Reads cash, invoices, bills, and incoming settlements and builds a 30/60/90-day forecast with the tight weeks flagged. | Gusto, Intuit QuickBooks, MYOB, NetSuite, PayPal, Ramp, Shopify, Square, Stripe, Xero, Zoho Books |
| invoice-chase | Ranks overdue invoices and drafts a reminder for each one, matched to how that customer has paid before. | Airwallex, Gmail, Intuit QuickBooks, Microsoft 365, MYOB, NetSuite, Notion, PayPal, Shopify, Square, Stripe, Xero, Zoho Books |
| month-end-prep | Reconciles your books against your payment processors, flags what's off, and writes the close packet for your accountant. | Expensify, Gusto, Intuit QuickBooks, MYOB, NetSuite, PayPal, Ramp, Shopify, Square, Stripe, Xero, Zoho Books |
| tax-season-organizer | Calculates quarterly estimated taxes or builds a year-end 1099 list, formatted for your accountant. | Expensify, Gusto, Intuit QuickBooks, MYOB, NetSuite, Notion, PayPal, Ramp, Square, Stripe, Xero, Zoho Books |
| business-pulse | One page: cash, sales trend, pipeline, this week's calendar, and the one thing that most needs you. | All connectors |
| hiring-screener | Ranks your applicants against the job's requirements, drafts replies, and schedules interviews. | Docusign, Gmail, Google Calendar, Google Drive, Gusto, Microsoft 365, Trello |
| contract-review | Reads a contract and writes a plain-English summary, a red-flag list, and a marked-up redline. | None required; optional Docusign, Gmail |
| job-post-builder | Writes a job post, a structured interview guide with a scoring rubric, and an offer letter template. | None required; optional Docusign, Gmail, Google Drive |
| Grow the business | | |
| /call-list | Picks the top leads to call today and writes a call card with talking points for each. Runs lead-triage. | Apollo, Clay, Gmail, Google Calendar, HubSpot |
| /grow-pipeline | Finds new prospects, writes outreach in your voice, and logs every touch in your CRM. Runs lead-finder, outreach-composer, crm-autopilot. | Apollo, Clay, Gmail, HubSpot; Google Calendar, Intuit Mailchimp, Intuit QuickBooks, Microsoft 365, Monday.com, Notion, PayPal, RingEX Chat, Salesforce, Shopify, Stripe, Trello, Zoho CRM, Zoom |
| /speed-to-lead | Answers new inquiries on nights and weekends and updates your CRM. Runs speed-to-lead, outreach-composer, crm-autopilot. | Gmail, Google Calendar, HubSpot; Apollo, Clay, Intuit Mailchimp, Microsoft 365, Monday.com, Notion, RingEX Chat, Salesforce, Slack, Trello, Zoho CRM, Zoom |
| /marketing-monday | One page to start the week on growth: what's working, what customers are saying, and what competitors changed. Runs growth-pulse, review-reputation. | Apollo, Clay, Gmail, HubSpot, Intuit Mailchimp, Intuit QuickBooks, Monday.com, PayPal, Shopify, Slack, Square, Stripe, TikTok Ads, Zoho CRM, Zoho Desk |
| /reactivate | Finds customers who've stopped buying and drafts a personal win-back message for each one. Runs review-reputation, outreach-composer, crm-autopilot. | Apollo, Clay, Gmail, Google Calendar, HubSpot, Intuit Mailchimp, Intuit QuickBooks, Microsoft 365, Monday.com, MYOB, NetSuite, Notion, PayPal, RingEX Chat, Salesforce, Shopify, Square, Stripe, Trello, Xero, Zoho Books, Zoho CRM, Zoho Desk, Zoom |
| lead-finder | Finds new prospects that look like your best customers, with the right person to contact at each. | Apollo, Clay, HubSpot, Intuit QuickBooks, Notion, PayPal, Shopify, Stripe |
| lead-triage | Scores your leads on engagement, fit, and urgency, and writes a call card for the top ones with talking points. | Apollo, Clay, Gmail, Google Calendar, HubSpot |
| outreach-composer | Writes outreach and follow-up emails that sound like you, personalized to each prospect. | Apollo or Clay, Gmail or Microsoft 365, HubSpot, Intuit Mailchimp |
| speed-to-lead | Answers new inquiries fast with a reply and real meeting times, and flags hot leads for you. | Gmail, Google Calendar, HubSpot, Notion, RingEX Chat, Slack |
| proposal-builder | Turns your notes, photos, or an RFP into a priced proposal and sends it for signature once you approve. | Apollo, Atlassian, Canva, Docusign, Gmail, Google Drive, Intuit QuickBooks, Microsoft 365, MYOB, NetSuite, Notion, PayPal, Square, Stripe, Trello, Xero, Zoho Books, Zoom |
| ad-manager | Shows what your ads are earning and wasting, suggests changes, and makes them once you say yes. | Canva, HubSpot, Intuit QuickBooks, Shopify, Square, TikTok Ads; other ad platforms via build-connector |
| seo-ai-visibility | Checks how easily customers can find you on search engines and AI assistants, and gives you the fixes. | None required; optional Shopify, Wix |
| growth-pulse | One page on growth: sales by channel, marketing results, customer reviews, and three actions for this week. | Gmail, HubSpot, Intuit Mailchimp, Intuit QuickBooks, PayPal, Shopify, Slack, Square, Stripe, TikTok Ads |
| canva-creator | Builds the campaign from an approved brief: posting calendar, social designs, captions, and email copy. | Canva, HubSpot, Shopify, Square |
| social-content-engine | Keeps your social calendar full with on-brand posts in your voice, ready for your approval. | Canva, HubSpot, Intuit Mailchimp, Notion, Shopify, Trello |
| review-reputation | Gathers your reviews and customer feedback into themes, drafts review replies, and spots customers who've gone quiet. | Gmail, HubSpot, Monday.com, PayPal, Shopify, Square, Stripe, Zoho CRM, Zoho Desk |
| crm-autopilot | Keeps your CRM up to date from your emails, calls, and meetings, and flags deals that have gone quiet. | Emergent, Gmail, Google Calendar, HubSpot, Monday.com, Notion, RingEX Chat, Salesforce, Trello, Zoho CRM, Zoom |
| content-strategy | Reads your sales data, finds what's selling and what isn't, and drafts a content plan that pushes the winners. | Intuit QuickBooks, Notion, PayPal, Shopify, Square, Stripe |
| grant-rfp-writer | Finds grants and bids you qualify for, tells you which are worth pursuing, and drafts the application. | Docusign, Google Calendar, Google Drive or Microsoft 365, Trello |
The tools listed are the defaults. When you customize the plugin, you can point a skill at the tools you actually use, such as a different payment processor, accounting tool, or CRM, and the skill reads from those instead.
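Two ideas from this section, skills that run others in sequence and tool defaults you can override, can be sketched together. The skills under /plan-payroll come from the table, and the sketch assumes they run in the order listed there. The trimmed tool lists, `run_workflow`, and the `approve` callback are hypothetical and don't reflect the plugin's actual format.

```python
from typing import Callable, Optional

# Skill names come from the table. Assumption: they run in the listed order.
WORKFLOWS = {
    "plan-payroll": ["cash-flow-snapshot", "invoice-chase", "payroll-prep"],
}

# Assumption: a small subset of each skill's listed tools, for illustration.
DEFAULT_TOOLS = {
    "cash-flow-snapshot": ["Intuit QuickBooks", "Stripe"],
    "invoice-chase": ["Gmail", "Intuit QuickBooks"],
    "payroll-prep": ["Gusto"],
}


def run_workflow(
    name: str,
    approve: Callable[[str], bool],
    overrides: Optional[dict[str, list[str]]] = None,
) -> list[tuple[str, list[str]]]:
    """Hypothetical helper: return each skill that ran and the tools it read."""
    # Your customized tools replace the defaults, skill by skill.
    tools = {**DEFAULT_TOOLS, **(overrides or {})}
    steps = WORKFLOWS[name]
    completed = []
    for i, skill in enumerate(steps):
        completed.append((skill, tools[skill]))  # Stand-in for doing the work.
        # Between steps, wait for your decision and stop if you decline.
        if i < len(steps) - 1 and not approve(skill):
            break
    return completed


# Read cash from Xero and Square, and decline to continue after invoice-chase.
result = run_workflow(
    "plan-payroll",
    approve=lambda skill: skill != "invoice-chase",
    overrides={"cash-flow-snapshot": ["Xero", "Square"]},
)
for skill, used in result:
    print(skill, used)
```

In this run payroll-prep never starts, because the decision point sits between steps rather than at the end of the whole job.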
Customize the plugin for your business
The skills come with defaults written for a typical small business. There are two ways to make them yours.
Ask Claude to customize the plugin for your business. Start a new conversation and type this prompt in the chat bar:
Customize the "small-business" plugin for me based on my company.
Claude asks about your business (what you do, who works with you, what's hardest right now) and rewrites the plugin's defaults to match. Claude shows the result as a file card. Select Save plugin to add it to your account. From then on, the skills carry your context: your industry, your team size, your priorities, the way you like things done.
Update the skills as you use them. Once you've seen the output a skill produces, you can tell Claude to change it at any time. Say what you'd like different, and save the plugin again when Claude shows the updated version. Over time, the skills come to match how you like things done and how you want the outputs to look.
For the full pattern, see How to customize plugins in Claude.
Examples to try
Pick something that's on your list this week and describe it the way you'd describe it to someone you trust to handle it. Claude reads your prompt and runs the skill that fits.
Set up the plugin
- Get me started. I run a coffee roaster with two cafes, a wholesale business, and an online shop.
Extend beyond what's available
- My roasting software isn't on your list. Can you connect to it so I can see each day's roast batches?
- Every Monday I pull last week's wholesale orders and email cafes about anything we're short on. Can you turn that into something I can just ask for?
Run the business
- Pay the bills. Can I cover everything due this week and still make payroll?
- We're running low on beans and bags. Figure out what to reorder and draft the POs for my suppliers.
- Run my weekly numbers pack and send it to me every Monday morning.
- Give me my Monday brief. What do I need to know this week?
- Close the books for August and get the packet ready for my accountant.
- Get me ready for taxes. Close out the quarter and tell me what to set aside for my estimated payment.
- Money's tight and payroll is due Friday. Can I make it, and if so, get the run ready?
Grow the business
- Who should I call today? Give me my top 5 with talking points.
- Fill my funnel. Find cafes like my best wholesale accounts and write the outreach.
- Run speed-to-lead every night and weekend so no inquiry sits unanswered.
- Give me my Monday marketing brief. What's working, what are customers saying, and what did competitors change?
- Some of our regulars haven't ordered in months. Find who's gone quiet and help me win them back.
For a step-by-step walkthrough of three of these (payroll, the month-end close, and the Monday brief), see Using Claude for your small business.
Practice: run one skill yourself
Take one job from your week, one where you already know roughly what the answer should look like, and describe it in the chat bar the way you'd hand it to a person:
Which invoices are overdue, and which ones should I follow up on first?
If invoices aren't on your mind this week, swap in your own job. Keep the wording plain and leave out the skill name so Claude picks the skill that fits. If what comes back isn't the job you meant, type / and choose the skill yourself.
Before you approve anything, check the result against something you already know:
- Confirm one line against your books. Pick a customer you know offhand and check that what the draft reminder says about them matches your records.
- Scan the list for anything that doesn't belong. An invoice you know was settled showing up as open is your cue to stop and sort out the mismatch before anything goes out.
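The two checks above amount to comparing the drafted list with your own records. A minimal sketch, assuming made-up invoice numbers and amounts and a hypothetical `find_mismatches` helper; in practice you do this by eye against your books.

```python
from dataclasses import dataclass


@dataclass(frozen=True)
class BookEntry:
    """Hypothetical record of what your own books say about one invoice."""
    amount_cents: int
    settled: bool


def find_mismatches(
    drafted: dict[str, int], books: dict[str, BookEntry]
) -> list[str]:
    """Compare drafted reminders (invoice -> amount in cents) with your books."""
    problems = []
    for invoice, amount in drafted.items():
        entry = books.get(invoice)
        if entry is None:
            problems.append(f"{invoice}: not in your books")
        elif entry.settled:
            # A settled invoice doesn't belong on an overdue list.
            problems.append(f"{invoice}: already settled")
        elif entry.amount_cents != amount:
            # The reminder quotes a different amount than your records show.
            problems.append(f"{invoice}: amount differs")
    return problems


# Assumption: all invoice numbers and amounts below are sample data.
books = {
    "INV-1": BookEntry(45000, settled=False),
    "INV-2": BookEntry(12000, settled=True),
    "INV-3": BookEntry(30000, settled=False),
}
drafted = {"INV-1": 45000, "INV-2": 12000, "INV-3": 33000}

problems = find_mismatches(drafted, books)
print(problems)  # ['INV-2: already settled', 'INV-3: amount differs']
```

Any entry in that list is a reason to hold off on approving until you've sorted out the mismatch.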
The habit to keep: describe the job, let Claude pick the skill, and check the result against something you know before you approve it. It works the same for every skill in this plugin.
Things to note
- You approve before anything sends, posts, or pays: skills draft, propose, and stage. Nothing goes out until you say so.
- Your existing permissions hold: Claude reads what your account in each tool can read, and it can't see data you don't already have access to. If an employee can't see something in QuickBooks today, they can't see it through Claude.
- Anthropic doesn't train Claude on your business data: the full policy is in the Trust Center.
- The big decisions stay with you: Claude prepares the work and shows you what it found, but the calls that matter (what to charge, what to sign, what to send your accountant) are for you and your professionals to make.
- Some features depend on your plan in a connected tool: generating designs or staging sends may need a higher tier in that tool. When something isn't available, the skill tells you and offers a workaround.
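The first two points, approval before anything goes out and inherited permissions, can be pictured as a small model. This is a sketch of the behavior described above, not how the plugin is built; the `Session` class, its methods, and the sample records are all hypothetical.

```python
class Session:
    """Hypothetical model: reads follow your permissions, actions wait for you."""

    def __init__(self, records: dict[str, str], allowed: set[str]) -> None:
        self._records = records      # Everything stored in the connected tool.
        self._allowed = allowed      # What your own account can already read.
        self.staged: list[str] = []  # Drafted, not yet sent.
        self.sent: list[str] = []    # Released only through approve().

    def read(self, key: str) -> str:
        # The session can see no more than your account can.
        if key not in self._allowed:
            raise PermissionError(f"your account can't read {key}")
        return self._records[key]

    def stage(self, action: str) -> None:
        # Skills draft and stage; this step never sends anything.
        self.staged.append(action)

    def approve(self, action: str) -> None:
        # Raises ValueError if the action was never staged.
        self.staged.remove(action)
        self.sent.append(action)


# Assumption: sample data for an account that can read invoices but not payroll.
session = Session(
    records={"invoices": "2 overdue", "payroll": "restricted"},
    allowed={"invoices"},
)
session.stage("reminder to customer A")
session.stage("reminder to customer B")
session.approve("reminder to customer A")

print(session.sent)    # ['reminder to customer A']
print(session.staged)  # ['reminder to customer B']
```

Keeping staging and approval as separate steps means anything you don't approve simply stays a draft.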
Learn more
- Introducing Claude for Small Business: the launch announcement
- Using Claude for your small business: workflows the plugin runs end to end
- How to customize plugins in Claude: make the skills run from your context
- What are skills: how skills work in Claude