1. What Claude's effort setting controls
As Claude models become more agentic, they tend to complete more of the task before coming back to you. Effort is a setting that controls how thoroughly Claude works through a task on its own before returning an answer to you. Claude still sizes its work to the problem you give it; effort just shifts that baseline up or down.
When you raise effort, Claude thinks longer, makes more tool calls, and checks more of its work before answering. It might try an approach, check over its own output, and redo what didn't work, all before you see the first reply. When you lower effort, Claude takes a quicker, more direct pass and comes back sooner.
You can think of effort as a behavioral signal for Claude. Lower effort directs Claude toward doing less, such as briefer thinking and fewer checks. Higher effort gives it more room to try different approaches and verify its work.
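
One loose way to picture the try, check, and redo cycle is as a loop with more or less room for revision. The toy sketch below is only an analogy, not how Claude works internally: effort is a signal rather than a hard cap, and the `work` function, the revision counts, and the sample drafts are all hypothetical.

```python
from typing import Callable

# Hypothetical allowances for illustration only; real effort is not a fixed count.
MAX_REVISIONS = {"low": 0, "medium": 1, "high": 3}


def work(
    attempt: Callable[[int], str],
    passes_check: Callable[[str], bool],
    effort: str,
) -> tuple[str, int]:
    """Return the final answer and the number of drafts it took."""
    answer = attempt(0)
    drafts = 1
    for revision in range(1, MAX_REVISIONS[effort] + 1):
        if passes_check(answer):
            break  # Stop early once the check passes.
        answer = attempt(revision)
        drafts += 1
    return answer, drafts


def is_correct(answer: str) -> bool:
    return answer == "correct"


def easy_task(revision: int) -> str:
    return "correct"  # Right on the first draft.


def hard_task(revision: int) -> str:
    # Only the third draft is right.
    return ["wrong", "closer", "correct"][min(revision, 2)]


print(work(hard_task, is_correct, "low"))   # ('wrong', 1)
print(work(hard_task, is_correct, "high"))  # ('correct', 3)
print(work(easy_task, is_correct, "high"))  # ('correct', 1)
```

In this sketch the easy task takes one draft even at high effort, which mirrors the idea that Claude still sizes its work to the problem.
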
2. How effort affects your usage limit
All of this work (the thinking, the tool use, the checking and revision) affects how quickly you see an answer and how much of your usage limit each task consumes.
On claude.ai, in Chat and Cowork, your usage limit is measured in tokens, which are small units of text Claude processes. Everything Claude does (reading your prompt, processing files, thinking, writing responses) is measured that way and draws from your usage limit. Lower effort means Claude uses fewer tokens, so each task spends less of your limit. Raising effort does the opposite. This is why matching effort to the task matters.
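
To see the arithmetic, here is a minimal sketch that adds up the four kinds of token use and divides a limit by the total. The limit, the token counts, and the names are made up for illustration, and it assumes every token counts equally against the limit, which may not match how usage is actually calculated.

```python
from dataclasses import dataclass

# Hypothetical limit, not a real plan allowance.
USAGE_LIMIT = 200_000


@dataclass
class TaskUsage:
    """Tokens spent on one task (assumed to be weighted equally)."""
    prompt: int
    files: int
    thinking: int
    response: int

    def total(self) -> int:
        return self.prompt + self.files + self.thinking + self.response


def tasks_within_limit(usage: TaskUsage, limit: int = USAGE_LIMIT) -> int:
    """Count how many identical tasks fit inside the limit."""
    return limit // usage.total()


# Same prompt and files; only the invented thinking and response sizes differ.
low_effort = TaskUsage(prompt=500, files=6_000, thinking=1_000, response=500)
high_effort = TaskUsage(prompt=500, files=6_000, thinking=12_000, response=1_500)

print(low_effort.total(), tasks_within_limit(low_effort))    # 8000 25
print(high_effort.total(), tasks_within_limit(high_effort))  # 20000 10
```
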
3. Why adjust effort vs. switch models
You have two levers for balancing what a task costs. Changing the selected Claude model changes both capability and cost: switching from a model like Opus to Sonnet gives you a lower price per token but a less capable model. Changing the effort setting, by contrast, changes cost while keeping the model's core capabilities intact: its advanced judgment, reasoning ability, and pattern recognition.
Lowering effort on a frontier model doesn't remove these capabilities. It reduces the time the model spends planning, exploring options, and re-reading and verifying its work.
This is the practical difference: If you're thinking about switching to an older or smaller model to avoid hitting your limits, try lowering effort on the newer model instead. A frontier model at medium or low effort often outperforms an older model at high or maximum effort.
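
The two levers can be sketched as two factors of a product: the model sets the price per token, and effort shifts how many tokens get spent. All prices, token counts, and names below are hypothetical, and the sketch assumes both models spend the same number of tokens at a given effort level.

```python
# Hypothetical prices in arbitrary units per 1,000 tokens (not real pricing).
PRICE_PER_1K = {"frontier": 10, "smaller": 6}

# Hypothetical tokens spent per task, assumed identical across models.
TOKENS_BY_EFFORT = {"low": 4_000, "medium": 8_000, "high": 16_000}


def task_cost(model: str, effort: str) -> int:
    """Cost of one task: thousands of tokens times the model's price."""
    return TOKENS_BY_EFFORT[effort] // 1_000 * PRICE_PER_1K[model]


print(task_cost("frontier", "high"))    # 160: starting point
print(task_cost("smaller", "high"))     # 96: lever 1, switch models
print(task_cost("frontier", "medium"))  # 80: lever 2, lower effort
```

Both levers cut the cost in this sketch, but only the second one leaves you on the more capable model.
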
4. Cost per task vs. cost per token
Most people assume that a model with a lower price per token is cheaper overall. In practice, the unit that matters more is the cost per completed task, which can diverge significantly from cost per token.
A frontier model solving a difficult problem efficiently often costs less per task than a smaller model struggling through it, even when the frontier model costs more per token. Frontier models have better judgment, so they are better at spending tokens on what matters. They figure out problems faster and are more likely to solve them in one careful pass, with fewer follow-up prompts and less redirection.
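
A rough break-even rule makes this concrete. The symbols here are introduced for illustration, under the simplifying assumption of a single flat price per token: $p$ is the price per token, $r$ is the number of rounds needed to finish, and $t$ is the average tokens per round, with subscripts $f$ for the frontier model and $s$ for the smaller one.

$$
C_{\text{task}} = p \, r \, t,
\qquad
C_f < C_s \iff \frac{p_f}{p_s} < \frac{r_s \, t_s}{r_f \, t_f}
$$

With made-up numbers, suppose the frontier model costs twice as much per token, finishes in one round of 6,000 tokens, and the smaller model needs three rounds of 5,000 tokens. The right-hand ratio is 15,000 / 6,000 = 2.5, which exceeds the price ratio of 2, so the frontier model is cheaper for that task.
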
For example: Say you're analyzing why customers churned last quarter. A smaller model at high effort finds patterns in the data but doesn't catch that your pricing changed mid-quarter, which skews the analysis. You have to follow up and clarify. A frontier model at medium effort recognizes the pricing context automatically and adjusts its analysis.
The frontier model finishes in one pass, while the smaller model needs extra clarification and revision. Fewer total rounds mean a lower cost per task for the frontier model, even though it costs more per token.
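
The churn scenario can be sketched as a per-task cost calculation. The prices, token counts, and function name are hypothetical, and the sketch assumes that each follow-up re-reads the whole conversation so far as input, with no caching or other discounts.

```python
def cost_per_task(
    rounds: list[tuple[int, int]],
    input_price: float,
    output_price: float,
) -> float:
    """Total cost across rounds of (prompt_tokens, output_tokens).

    Prices are in arbitrary units per 1,000 tokens.
    """
    history = 0
    total = 0.0
    for prompt_tokens, output_tokens in rounds:
        # Assumption: the full conversation so far is billed as input each round.
        history += prompt_tokens
        total += history * input_price + output_tokens * output_price
        history += output_tokens
    return total / 1_000


# Invented numbers: the frontier model costs twice as much but needs one round.
frontier = cost_per_task([(10_000, 4_000)], input_price=4, output_price=20)

# The smaller model needs a second round to account for the pricing change.
smaller = cost_per_task([(10_000, 6_000), (500, 5_000)], input_price=2, output_price=10)

print(frontier, smaller)  # 120.0 163.0
```

Under these assumptions, even a short clarifying prompt is costly, because the second round pays for the earlier context again and for a new answer.
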
5. How to know what effort setting a task needs
To stretch your limit, lowering effort on a frontier model often works better than switching to a cheaper model, since it can still outperform an older model at maximum effort. The key is matching effort to what the task actually demands.
Claude starts at a default effort level, which is the recommended setting for everyday work. The default balances thoroughness against speed and usage, and it works well for most tasks. But no single balance fits all work, so the effort controls let you spend more on the tasks you decide are worth it, and less on the ones that aren't.
How to find your sweet spot: Try different effort settings on a task you do regularly. Run it at default effort. Note how long it took, how complete the answer was, and how much you had to revise. Then run it again one level lower. Repeat this for three different task types and compare the results.
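
If you want to record this comparison, here is one minimal sketch. The 1 to 5 completeness scale, the decision rule, the names, and the sample observations are all assumptions for illustration; replace them with your own notes.

```python
from dataclasses import dataclass


@dataclass
class Trial:
    """Your notes from one run of a task."""
    seconds: int
    completeness: int  # Hypothetical 1-5 rating that you assign yourself.
    revisions: int


def lower_is_enough(default: Trial, lower: Trial) -> bool:
    """Assumed rule: lower effort is fine if quality does not drop."""
    return (
        lower.completeness >= default.completeness
        and lower.revisions <= default.revisions
    )


# Placeholder observations: (default effort, one level lower).
trials = {
    "summarize a thread": (Trial(40, 5, 0), Trial(20, 5, 0)),
    "draft a report": (Trial(90, 5, 1), Trial(55, 4, 1)),
    "analyze a spreadsheet": (Trial(150, 4, 1), Trial(80, 4, 3)),
}

for task, (default, lower) in trials.items():
    verdict = "lower effort" if lower_is_enough(default, lower) else "keep default"
    print(f"{task}: {verdict} (lower was {default.seconds - lower.seconds}s faster)")
```

The rule deliberately ignores speed when deciding: a faster answer only counts as a saving if you don't spend the difference revising it.
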
Consider choosing effort by the shape of the task.
Once Claude responds, watch for signs that the effort setting does or doesn't match the task:
- Too little effort: Instructions get missed, or long work wraps up before it's finished. Turn the effort up, ask again, and watch whether the new answer follows your instructions.
- Too much effort: Responses become more verbose without improving in quality, or the scope expands past what you asked for. The model may reach a correct answer, continue verifying, and talk itself out of it. Turn the effort down and see whether these problems go away.
- The right amount of effort: Your task is completed successfully in one or a few turns, without many follow-ups. Claude's response time feels proportional to your task.
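
These signs amount to a simple adjustment rule, sketched here. The sign labels and the function are hypothetical shorthand, and the levels available to you may differ. Treating signs of too little effort as the priority when both kinds appear is an assumption.

```python
# Effort levels from lowest to highest; check which ones your app actually offers.
LEVELS = ["low", "medium", "high", "xhigh", "max"]

# Hypothetical labels for the signs you might notice in a response.
TOO_LITTLE = {"missed_instructions", "stopped_early"}
TOO_MUCH = {"verbose", "scope_expanded", "talked_out_of_correct_answer"}


def next_effort(current: str, signs: set[str]) -> str:
    """Move one level up or down based on observed signs, or stay put."""
    index = LEVELS.index(current)
    if signs & TOO_LITTLE:
        # Assumption: incomplete work takes priority over verbosity.
        index = min(index + 1, len(LEVELS) - 1)
    elif signs & TOO_MUCH:
        index = max(index - 1, 0)
    return LEVELS[index]


print(next_effort("medium", {"stopped_early"}))  # high
print(next_effort("high", {"verbose"}))          # medium
print(next_effort("medium", set()))              # medium
```

Moving one level at a time makes it easier to tell whether the change actually fixed the problem.
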
Learn more
- Choosing the right effort level in Claude Code: the same setting in Claude Code, with `/effort`, the settings that control it, and a worked example.
- Choosing a Claude model and effort level in Claude Code: the concepts behind model choice and effort, from the Claude Code team.
- Claude models explained: how the Claude models differ and how to choose one for your use case.