How to use Claude in Excel for accounting: Revenue model validation

Use Claude to validate ASC 606 revenue models, surface reconciliation issues, and build financial visualizations

10 min · Claude for Excel

Claude in Excel works inside your spreadsheet through a sidebar, where it reads your data and makes changes as you converse with it. In this tutorial, you'll see how an accountant uses Claude to validate an ASC 606 (Revenue from Contracts with Customers) revenue recognition model, the kind of multi-tab workbook you might inherit during an audit or a transaction.

What you'll learn

Understand workbooks you didn't build: Ask Claude to explain how the tabs connect. It reads every sheet first, then maps the structure, showing how schedules tie together and which tabs feed which.

Surface errors and inconsistencies: Claude flags reconciliation gaps, duplicate entries, and missing data across multiple sheets. Instead of clicking through tabs yourself, you see everything it found upfront and choose what to tackle first.

Fix issues with confirmation: When Claude finds a problem, it shows you what's wrong, explains the recommended fix, and waits for your go-ahead. You stay in control of what changes.

Add columns and formatting through conversation: Describe what you need (status indicators, legends, new calculations) and Claude builds it. It picks up patterns from your existing data and applies them consistently.

Create charts by describing them: Tell Claude what visualization you need. It creates helper tables when necessary, builds the chart, and rebuilds it if the first version isn't right.

In this video

Follow along with the video, or copy these prompts to try in your own workbook.

0:00 — Get oriented in an unfamiliar model

Ask Claude to explain a workbook you've inherited or need to audit. Claude reads every tab before responding, so it has full context for your follow-up questions.

Walk me through this model. What's on each tab and how does everything tie together?
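
One concrete meaning of "how everything ties together" is which sheets each sheet's formulas point to. The minimal sketch below builds that map by scanning formulas for sheet references. The sheet names, cells, and the helper sheet_dependencies are hypothetical, and this is an illustration of the idea, not a description of how Claude reads a workbook.

```python
import re

# Hypothetical workbook (assumption): sheet name -> {cell: value or formula}.
workbook = {
    "Contracts": {"B2": 120000},
    "Rev Schedule": {"C2": "=Contracts!B2/12"},
    "Rollforward": {"B4": "=SUM('Rev Schedule'!C2:C4)", "B5": "=Contracts!B2"},
}

# Matches quoted ('Rev Schedule'!) and unquoted (Contracts!) sheet references.
SHEET_REF = re.compile(r"'([^']+)'!|([A-Za-z0-9_]+)!")


def sheet_dependencies(book):
    """Hypothetical helper: map each sheet to the other sheets it references."""
    deps = {}
    for sheet, cells in book.items():
        sources = set()
        for value in cells.values():
            if isinstance(value, str) and value.startswith("="):
                for quoted, bare in SHEET_REF.findall(value):
                    sources.add(quoted or bare)
        deps[sheet] = sorted(sources - {sheet})
    return deps


deps = sheet_dependencies(workbook)
print(deps["Rollforward"])  # ['Contracts', 'Rev Schedule']
```

A text scan like this misses links made through named ranges or INDIRECT, so treat it as a starting point.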

1:13 — Let Claude surface issues for you

After reading the workbook, Claude proactively identifies problems: reconciliation gaps, duplicate entries, missing data. You choose which to tackle first.

Yes, please look at the reconciliation issue first.
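
The three issue types named here can each be written as a simple check between a revenue schedule and the journal. This is a minimal sketch with made-up entry IDs and amounts, assuming one scheduled amount per month; the helper find_issues is hypothetical and is not Claude's actual procedure.

```python
from collections import Counter
from decimal import Decimal

# Made-up figures (assumption), not taken from the tutorial workbook.
schedule = {"Jul": Decimal("1000"), "Aug": Decimal("1000"), "Sep": Decimal("1200")}
journal = [
    ("JE-1", "Jul", Decimal("1000")),
    ("JE-2", "Aug", Decimal("1000")),
    ("JE-2", "Aug", Decimal("1000")),
]


def find_issues(schedule, journal):
    """Hypothetical helper: report the gap, duplicates, and unposted months."""
    posted_months = {month for _, month, _ in journal}
    return {
        # Posted total minus scheduled total; nonzero means they don't reconcile.
        "gap": sum(amount for _, _, amount in journal) - sum(schedule.values()),
        # IDs of rows whose ID, month, and amount all appear more than once.
        "duplicates": [row[0] for row, n in Counter(journal).items() if n > 1],
        # Scheduled months with no journal entry at all.
        "missing": [month for month in schedule if month not in posted_months],
    }


issues = find_issues(schedule, journal)
print(issues["gap"], issues["duplicates"], issues["missing"])  # -200 ['JE-2'] ['Sep']
```

In this made-up data, a 1,000 duplicate and a 1,200 missing entry net to a gap of only 200, which is why it helps to see all the issues together.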

2:17 — Fix data with confirmation

Claude shows you what it found and what it recommends. It won't make changes until you say so.

Yes, go ahead.
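
Before approving a fix, it helps to compare the variance before and after the proposed change. A minimal sketch of that preview-then-confirm pattern follows, assuming the fix is removing one duplicate row. The amounts and both helper functions are hypothetical.

```python
from decimal import Decimal

# Made-up figures (assumption): the third amount is a duplicate posting.
entries = [Decimal("1000"), Decimal("1000"), Decimal("1000"), Decimal("1200")]
expected_total = Decimal("3200")


def preview_removal(rows, index, expected):
    """Hypothetical helper: return proposed rows plus variance before and after."""
    proposed = rows[:index] + rows[index + 1:]  # new list; rows is left unchanged
    return proposed, sum(rows) - expected, sum(proposed) - expected


def apply_if_confirmed(current, proposed, reply):
    """Hypothetical helper: keep the current rows unless the reply starts with yes."""
    return proposed if reply.strip().lower().startswith("yes") else current


proposed, before, after = preview_removal(entries, 2, expected_total)
print(f"Variance before: {before}, after: {after}")  # Variance before: 1000, after: 0
result = apply_if_confirmed(entries, proposed, "Yes, go ahead.")
```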

3:09 — Add columns through conversation

Describe what you want (status indicators, legends, new calculations) and Claude adds it.

Add a check mark column showing testing status for each contract. Use ✓ for tested, IP for in progress, and NP for not yet started. Add a legend at the bottom.
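
The prompt amounts to a small lookup from testing status to symbol, plus a legend built from the same lookup. A minimal sketch, assuming each contract already has a text status; the contract IDs and their statuses are made up, and only the three symbols come from the prompt.

```python
# Symbols come from the prompt; one mapping drives both the column and the legend.
SYMBOLS = {"tested": "✓", "in progress": "IP", "not yet started": "NP"}

# Hypothetical contracts and statuses (assumption).
contracts = [
    ("C-001", "tested"),
    ("C-002", "in progress"),
    ("C-003", "not yet started"),
]

# New column; an unrecognized status raises KeyError instead of being mislabeled.
status_column = [(contract, SYMBOLS[status]) for contract, status in contracts]

# Legend rows to place at the bottom of the sheet, e.g. "IP = in progress".
legend = [f"{symbol} = {status}" for status, symbol in SYMBOLS.items()]
```

Building both from one mapping keeps the legend from drifting out of sync with the column.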

4:24 — Create charts by describing them

Tell Claude what visualization you need. It creates helper tables when necessary and will rebuild if the first version isn't right.

Create a waterfall chart showing the Q3 deferred revenue rollforward—beginning balance, bookings, revenue recognized, adjustments, and ending balance.
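
The rollforward behind this chart is ending balance = beginning balance + bookings - revenue recognized + adjustments (where adjustments carry their own sign). One common helper-table layout draws the waterfall as a stacked column chart with an invisible base series. The sketch below builds that table; the layout, the amounts, and the helper waterfall_rows are assumptions, and the table Claude creates may differ.

```python
# Made-up figures (assumption); movements are signed.
beginning = 500
movements = [("Bookings", 300), ("Revenue recognized", -350), ("Adjustments", -20)]


def waterfall_rows(start, moves):
    """Hypothetical helper: rows of (label, base, total, increase, decrease).

    Assumes the running balance never goes below zero.
    """
    rows = [("Beginning balance", 0, start, 0, 0)]
    running = start
    for label, change in moves:
        new_balance = running + change
        # The invisible base rises to the lower of the two balances.
        base = min(running, new_balance)
        rows.append((label, base, 0, max(change, 0), max(-change, 0)))
        running = new_balance
    rows.append(("Ending balance", 0, running, 0, 0))
    return rows


rows = waterfall_rows(beginning, movements)
for row in rows:
    print(row)
# Last line printed: ('Ending balance', 0, 430, 0, 0)
```

Comparing the computed ending balance with the balance reported in the model is a quick check that the chart ties out.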

6:11 — Return to earlier issues

Claude keeps the context of your conversation, so you can circle back to issues it flagged earlier without re-explaining them.

Let's go back to the issues you identified—a missing journal entry and one other I think?

What to notice

Claude reads before it answers. When you ask about the model, Claude doesn't guess. It reads all six sheets first, then explains how they connect. This helps avoid errors caused by incomplete context and gives Claude the baseline it needs for follow-up questions.

Issues surface together. Instead of discovering problems one at a time as you click through tabs, Claude presents everything it found upfront: the reconciliation gap, the duplicate, the missing entry, the flagged items. You decide what to tackle first.

Changes require confirmation. Claude shows the math, explains what will change, and waits for your "yes, go ahead" before modifying anything. You see exactly what's happening and can verify the logic.

Context carries through the conversation. When you say "let's go back to the issues you identified," Claude recalls what it flagged earlier. You don't need to re-explain the issues or walk through the model again.

Claude learns patterns from your data. When adding the September journal entries, Claude analyzes the existing July and August entries, identifies that revenue splits 80% Platform / 12% Support / 8% Services, and applies the same split. The new entries follow your established pattern.
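
That pattern check is easy to reproduce when reviewing the new entries: derive the split from July and August, confirm both months agree, then allocate September. In this minimal sketch only the 80/12/8 split comes from the tutorial; the monthly amounts, the rounding rule, and the helper names are assumptions.

```python
from decimal import Decimal, ROUND_HALF_UP

# Made-up amounts (assumption) chosen to match the 80% / 12% / 8% split.
history = {
    "Jul": {"Platform": Decimal("8000"), "Support": Decimal("1200"), "Services": Decimal("800")},
    "Aug": {"Platform": Decimal("9600"), "Support": Decimal("1440"), "Services": Decimal("960")},
}


def infer_split(months):
    """Hypothetical helper: return the shared split, or fail if months disagree."""
    splits = []
    for lines in months.values():
        total = sum(lines.values())
        splits.append({name: amount / total for name, amount in lines.items()})
    if any(split != splits[0] for split in splits):
        raise ValueError("Historical months do not share one split")
    return splits[0]


def allocate(total, split):
    """Hypothetical helper: round to cents; the last line takes the remainder."""
    *leading, last = split
    cent = Decimal("0.01")
    result = {name: (total * split[name]).quantize(cent, ROUND_HALF_UP) for name in leading}
    result[last] = total - sum(result.values())
    return result


split = infer_split(history)
september = allocate(Decimal("12345.67"), split)
for name, amount in september.items():
    print(name, amount)
# Platform 9876.54
# Support 1481.48
# Services 987.65
```

Giving the last line the remainder keeps the three amounts summing exactly to the month's total. Real entries are already rounded, so an exact comparison between months may need a small tolerance.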

Next steps

This tutorial shows one use case: validating an ASC 606 revenue model with reconciliation issues and missing entries. The same approach applies to other multi-sheet models, such as budgets, forecasts, and audit workpapers, where you need to understand the structure, catch problems, or extend what's already built.

Get started:

  • Install Claude in Excel from Microsoft AppSource
  • Open it with Ctrl+Option+C (Mac) or Ctrl+Alt+C (Windows)
  • Start with "Walk me through this model" on any spreadsheet you've inherited