Claude for Excel brings Claude directly into your spreadsheet workflow. It appears as a sidebar that can read your entire workbook (every tab, every formula, every relationship between cells) and help you understand, fix, and extend what's there.
This tutorial walks through an HR headcount planning model with four tabs, formulas that link across sheets, and errors that need fixing. You'll see how to use plain language to have Claude map a workbook you've inherited, trace and fix formula errors, run what-if scenarios, and build new calculations that reference data across sheets.
What you can do
Understand workbooks you didn't build
Ask Claude to explain how tabs connect. It reads the whole workbook first, then maps the data flow: which cells feed into which sheets, where assumptions live, and how totals roll up.
Find and fix formula errors
Claude catches broken references and traces where they cascade. Instead of hunting through tabs, you see every affected cell at once and choose how to fix the source of the error.
Run scenarios instantly
Change an assumption and see the impact across departments, totals, and downstream calculations. Claude recalculates and summarizes what shifted.
Build formulas with business logic
Describe what you want calculated. Instead of static values you'd have to update manually, Claude writes formulas that reference the right cells, apply conditional logic based on job levels or departments, and stay connected to your assumptions.
Create visualizations from plain language
Ask for a pivot table or chart. Claude builds it from your data and tells you what stands out.
In this video
Follow along with the video, or copy these prompts to try in your own workbook.
0:51 — Get oriented in an inherited model
The workbook has four tabs (Assumptions, Headcount, Compensation, and Summary) linked by cross-sheet formulas. Ask Claude to explain how it all connects before you start making changes.
Walk me through this workbook—what's on each tab and how do they connect?
1:18 — Claude maps data flow and finds errors
Claude reads all four sheets, then returns a diagram showing how data flows from Assumptions through to Summary. It also catches #REF! errors you didn't ask about and maps every cell they affect across three sheets.
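To picture how one broken cell spreads, here is a minimal sketch that treats the workbook as a dependency graph and walks outward from the error with a breadth-first search. It is an illustration, not how Claude for Excel works internally. The formulas, every cell address other than Headcount!E15, and the affected_cells helper are hypothetical, and the parser assumes simple single-cell references only.

```python
import re
from collections import defaultdict, deque

# Hypothetical workbook contents: "Sheet!Cell" -> formula text.
formulas = {
    "Headcount!E15": "=D15*#REF!",
    "Headcount!F15": "=D15-E15",
    "Compensation!C15": "=Headcount!F15*B15",
    "Summary!B2": "=Headcount!F15",
    "Summary!B3": "=Compensation!C15",
    "Summary!B4": "=Assumptions!B2",
}

# Assumption: single-cell A1 references with an optional sheet prefix.
# Ranges, quoted sheet names, and named ranges are not handled.
REF = re.compile(r"(?:(\w+)!)?\$?([A-Z]{1,3})\$?(\d+)")


def affected_cells(formulas, start):
    """Hypothetical helper: list every cell that depends on `start`."""
    # Invert the formulas: referenced cell -> cells that read it.
    dependents = defaultdict(set)
    for cell, formula in formulas.items():
        own_sheet = cell.split("!")[0]
        for sheet, col, row in REF.findall(formula):
            dependents[f"{sheet or own_sheet}!{col}{row}"].add(cell)

    # Breadth-first walk from the broken cell through its dependents.
    seen = set()
    queue = deque([start])
    while queue:
        for dependent in dependents[queue.popleft()]:
            if dependent not in seen:
                seen.add(dependent)
                queue.append(dependent)
    return sorted(seen)


broken = [cell for cell, formula in formulas.items() if "#REF!" in formula]
for cell in broken:
    print(cell, "->", affected_cells(formulas, cell))
```

In this made-up data, one broken cell reaches four others on three sheets, while Summary!B4 is untouched because it reads only from Assumptions.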
1:57 — Investigate a broken formula
A #REF! error is cascading through the model. Claude traces it to a reference to a deleted cell, then analyzes the pattern in nearby cells to infer what the value should be.
There's a #REF! error in cell E15 on the Headcount tab. What's causing it and can you fix it?
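One way to reason from nearby cells is to ask which formula shape the healthy rows share and apply it to the broken row. The sketch below does that with a simple majority vote. It is not Claude's actual method, and the column contents, the Assumptions!$B$4 address, and the helper names are all hypothetical.

```python
import re
from collections import Counter

# Hypothetical column E on the Headcount tab: row number -> formula text.
column_e = {
    13: "=D13*Assumptions!$B$4",
    14: "=D14*Assumptions!$B$4",
    15: "=D15*#REF!",
    16: "=D16*Assumptions!$B$4",
}


def to_template(formula, row):
    """Hypothetical helper: swap same-row relative references for a placeholder."""
    # "D13" in row 13 becomes "D{row}"; absolute rows such as "$B$4" stay as-is.
    return re.sub(rf"([A-Z]{{1,3}}){row}\b", r"\1{row}", formula)


def suggest_fix(column, broken_row):
    """Hypothetical helper: apply the most common healthy pattern to the broken row."""
    templates = Counter(
        to_template(formula, row)
        for row, formula in column.items()
        if "#REF!" not in formula
    )
    template, _ = templates.most_common(1)[0]
    return template.replace("{row}", str(broken_row))


print(suggest_fix(column_e, 15))  # =D15*Assumptions!$B$4
```

A majority pattern is a suggestion, not proof: the broken row may have been a deliberate exception, so it is worth confirming before you apply it.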
2:33 — Choose how to fix it
Rather than fixing the error silently, Claude explains the root cause, shows you the options (0, 1, or a custom value), and lets you decide. You stay in control of what changes.
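The choice matters because each option clears the error but can produce a very different plan. As a rough illustration, assume the missing value is a rate multiplied by a row's headcount to get departures. That assumption, the headcount of 20, the custom value of 0.10, and the preview helper are all hypothetical.

```python
def preview(headcount, options):
    """Hypothetical helper: map each option to (departures, remaining headcount)."""
    results = {}
    for label, value in options.items():
        # Assumption: the broken formula is departures = headcount * missing value.
        departures = round(headcount * value, 2)
        results[label] = (departures, round(headcount - departures, 2))
    return results


# The three kinds of fix; 0.10 is a hypothetical custom value.
options = {"0": 0, "1": 1, "custom": 0.10}
results = preview(20, options)
for label, (departures, remaining) in results.items():
    print(f"{label:>6}: {departures} leave, {remaining} remain")
```

Under this assumption, 0 means nobody leaves and 1 means everybody does, so previewing the downstream effect helps you pick the value that matches the model's intent.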
3:18 — Run a what-if scenario
Change one assumption and see the impact everywhere. Claude updates the model, then returns a before/after comparison by department so you can see which teams are hit hardest.
Update the plan to assume 15% attrition instead of 10%. Show me what changes across departments.
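The arithmetic behind a before/after comparison might look like this minimal sketch. The 10% and 15% rates come from the prompt. The department names, starting headcounts, and compare_attrition helper are hypothetical, and it assumes one rate applies to every department with no new hires.

```python
# Hypothetical starting headcount per department.
headcount = {"Engineering": 120, "Sales": 80, "Support": 40}


def compare_attrition(headcount, old_rate, new_rate):
    """Hypothetical helper: (department, before, after, change), largest drop first."""
    rows = []
    for department, start in headcount.items():
        # Assumption: ending headcount = start * (1 - attrition), with no hiring.
        before = round(start * (1 - old_rate))
        after = round(start * (1 - new_rate))
        rows.append((department, before, after, after - before))
    return sorted(rows, key=lambda row: row[3])


comparison = compare_attrition(headcount, 0.10, 0.15)
for department, before, after, change in comparison:
    print(f"{department:<12} {before:>4} -> {after:>4} ({change:+d})")
```

With a single shared rate, the largest team loses the most people in absolute terms. A model with department-level rates or planned hires could rank the teams differently.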
4:26 — Create a pivot table and chart
Describe the visualization you need. Claude builds a pivot table from your headcount data, adds a stacked bar chart, and points out patterns, such as which job level has the most people and which departments they're concentrated in.
Create a pivot table showing headcount by department and level, then add a stacked bar chart to visualize it.
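Conceptually, this pivot counts employees for each department and level pair, and each stacked bar lays one department's counts end to end. Here is a small sketch of that idea with a text bar standing in for the Excel chart. The employee rows, department names, and pivot helper are hypothetical.

```python
from collections import Counter

# Hypothetical employee rows: (department, level).
employees = [
    ("Engineering", "IC"), ("Engineering", "IC"), ("Engineering", "IC"),
    ("Engineering", "Manager"), ("Engineering", "Director"),
    ("Sales", "IC"), ("Sales", "IC"), ("Sales", "Manager"),
]
LEVELS = ["IC", "Manager", "Director"]


def pivot(rows):
    """Hypothetical helper: department -> level -> headcount."""
    counts = Counter(rows)
    departments = sorted({department for department, _ in rows})
    # Counter returns 0 for missing pairs, so every level appears in every row.
    return {d: {level: counts[(d, level)] for level in LEVELS} for d in departments}


table = pivot(employees)
for department, by_level in table.items():
    # One letter per person, grouped by level, as a text-only stacked bar.
    bar = "".join(level[0] * count for level, count in by_level.items())
    print(f"{department:<12} {bar}")

# The level with the highest total across all departments.
largest_level = max(LEVELS, key=lambda lvl: sum(row[lvl] for row in table.values()))
print("Largest level:", largest_level)  # Largest level: IC
```

To spot-check one cell of the pivot in Excel, a COUNTIFS formula works. Assuming departments are in column B and levels in column C, it could be =COUNTIFS(Headcount!B:B,"Engineering",Headcount!C:C,"IC").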
5:33 — Build a calculated column with business logic
Ask for a new column and Claude writes live formulas rather than static values. Here, it pulls benefit rates from the Assumptions tab and applies a different bonus percentage for each job level: 10% for individual contributors (ICs), 15% for managers, and 20% for directors.
Add a column that calculates the fully loaded cost per employee using the rates on the Assumptions tab.
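A minimal sketch of the logic, assuming the cost is base salary plus benefits and bonus, each taken as a percentage of salary. The bonus tiers come from the tutorial. The 25% benefits rate, the salaries, the cell addresses, and the helper names are hypothetical, and the formula Claude writes for your workbook may differ.

```python
# Bonus tiers from the tutorial.
BONUS_RATES = {"IC": 0.10, "Manager": 0.15, "Director": 0.20}
BENEFITS_RATE = 0.25  # Hypothetical value.


def loaded_cost(salary, level):
    """Hypothetical helper: salary plus benefits plus level-based bonus."""
    # Assumption: benefits and bonus both apply to base salary only.
    return round(salary * (1 + BENEFITS_RATE + BONUS_RATES[level]), 2)


def excel_formula(row):
    """Hypothetical helper: the same logic as an Excel formula for one row."""
    # Assumed layout: level in column C, salary in column D, benefits rate in
    # Assumptions!B5, and a level-to-bonus table in Assumptions!A8:B10.
    return (
        f"=D{row}*(1+Assumptions!$B$5"
        f"+VLOOKUP(C{row},Assumptions!$A$8:$B$10,2,FALSE))"
    )


print(loaded_cost(100_000, "IC"))  # 135000.0
print(excel_formula(2))
```

The dollar signs keep the Assumptions references fixed when the formula is filled down the column, and FALSE makes VLOOKUP require an exact match on the job level.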
What to notice
Claude reads before it answers.
When you ask about the workbook, Claude doesn't guess. It reads all four sheets first, then explains how they connect, which helps avoid mistakes caused by incomplete context.
Errors surface with their full impact.
A single broken reference can cascade across multiple sheets. Claude shows you every affected cell so you understand the scope before you fix anything.
Claude values your input.
You can ask Claude to walk through its reasoning at any point, including before it makes changes. If something doesn't look right, undo (Cmd+Z on Mac or Ctrl+Z on Windows) reverses most actions.
Formulas stay formulas.
When Claude builds a new calculated column, it writes actual Excel formulas that reference your Assumptions tab and apply conditional logic. If your assumptions change later, the calculations update automatically.
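As a loose analogy, a static value is computed once, while a formula is re-evaluated against the current assumptions. In this sketch a Python function stands in for an Excel formula. The salary, the benefits rates, and the names are hypothetical; the 10% bonus matches the tutorial's IC tier.

```python
# Stand-in for the Assumptions tab; the benefits rate is hypothetical.
assumptions = {"benefits": 0.25, "bonus": 0.10}
salary = 100_000  # Hypothetical base salary.


def live_cost():
    """Hypothetical helper: reads the assumptions every time it is called."""
    return round(salary * (1 + assumptions["benefits"] + assumptions["bonus"]), 2)


static_cost = live_cost()       # Like pasting a number into the cell.
assumptions["benefits"] = 0.30  # An assumption changes later.

print(static_cost)  # 135000.0 (stale)
print(live_cost())  # 140000.0 (reflects the new rate)
```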
Get started
- Install Claude for Excel from the Claude for Microsoft 365 listing on Microsoft AppSource
- Open it with Ctrl+Option+C (Mac) or Ctrl+Alt+C (Windows)
- Start with "Walk me through this workbook" on any spreadsheet you've inherited
Claude for Excel is available on all paid plans.