What is the Clinical Trial Protocol Draft Generation demo skill?
The Clinical Trial Protocol Draft Generation demo skill digests initial documentation about a new medical device or investigational drug and follows regulatory guidelines to generate a first draft of a phase 2 or 3 trial protocol. It does this by:
- Searching for relevant FDA guidance documents to determine classification & regulatory pathway
- Reviewing OpenFDA and ClinicalTrials.gov for predicate devices and similar trials
- Using a sample size calculator to determine how many participants each treatment arm needs to detect a statistically significant effect
- Drafting an initial full protocol following the formal FDA/NIH template for IND & IDE protocols
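To give a feel for the OpenFDA and ClinicalTrials.gov review step, here is a minimal sketch of how such lookups could be formed. It is not the skill's own code. It assumes the public OpenFDA 510(k) endpoint and the ClinicalTrials.gov v2 studies endpoint; the function names and search terms are hypothetical, and you should check the parameters against each service's current documentation.

```python
from urllib.parse import urlencode

# Assumed public endpoints; the skill itself may query different ones.
OPENFDA_510K = "https://api.fda.gov/device/510k.json"
CTGOV_STUDIES = "https://clinicaltrials.gov/api/v2/studies"


def predicate_search_url(device_name: str, limit: int = 5) -> str:
    """Hypothetical helper: URL for 510(k) records matching a device name."""
    # The quotes ask OpenFDA to match the name as a phrase.
    params = {"search": f'device_name:"{device_name}"', "limit": limit}
    return f"{OPENFDA_510K}?{urlencode(params)}"


def similar_trials_url(condition: str, intervention: str, page_size: int = 10) -> str:
    """Hypothetical helper: URL for studies by condition and intervention."""
    params = {
        "query.cond": condition,
        "query.intr": intervention,
        "pageSize": page_size,
    }
    return f"{CTGOV_STUDIES}?{urlencode(params)}"


# Illustrative search terms only; this builds the URLs without sending requests.
print(predicate_search_url("glucose monitor"))
print(similar_trials_url("diabetes", "glucose monitor"))
```

A name match only produces candidates. Whether a device is a valid predicate, or a trial is truly comparable, still needs review of the returned records.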
This is a sample skill that gives you a starting point to customize for your own use cases. Be sure to review the README.md file before using the skill.
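The sample size step depends on inputs you will likely want to check when customizing. As a rough illustration, the sketch below uses the standard normal-approximation formula for comparing two means with equal-sized arms and a two-sided test. This formula is an assumption for illustration and may differ from the calculator the skill uses; the function name and all input values are hypothetical.

```python
from math import ceil
from statistics import NormalDist


def per_arm_sample_size(delta: float, sigma: float, alpha: float = 0.05,
                        power: float = 0.80, dropout: float = 0.0) -> int:
    """Hypothetical helper: participants to enroll in each of two equal arms.

    delta is the difference in means to detect; sigma is the assumed
    common standard deviation of the outcome.
    """
    z = NormalDist().inv_cdf
    z_alpha = z(1 - alpha / 2)  # critical value for a two-sided test
    z_beta = z(power)           # quantile for the target power
    # Normal approximation: n = 2 * (z_alpha + z_beta)^2 * sigma^2 / delta^2
    evaluable = ceil(2 * (z_alpha + z_beta) ** 2 * sigma ** 2 / delta ** 2)
    # Inflate enrollment so the expected number of completers reaches `evaluable`.
    return ceil(evaluable / (1 - dropout))


# Illustrative inputs only: detect a 5-point difference with SD 10.
print(per_arm_sample_size(delta=5, sigma=10))                # 63
print(per_arm_sample_size(delta=5, sigma=10, dropout=0.15))  # 75
```

Because delta is squared in the denominator, halving the difference you want to detect roughly quadruples the required enrollment.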
Who should use the Clinical Trial Protocol Draft Generation demo skill?
This skill is designed for regulatory affairs professionals at pharmaceutical and medical device companies who need to draft clinical trial protocols and determine their regulatory pathway without writing code from scratch.
How to access the skill in Claude.ai
For Organization Owners (Team and Enterprise)
- Download the ZIP file for clinical-trial-protocol-skill
- Review the sample skill thoroughly and make edits and adjustments to fit your organization’s workflows
- Open Organization settings, search for “Skills”, and click the first result. Make sure the switches for skills and code execution are both turned on.
- Open your organization’s skills and plugins, select the add button at the top, and upload the skill ZIP file
Learn about provisioning and managing skills for your organization
For Individual Claude Users
- Download the ZIP file for clinical-trial-protocol-skill
- Review the sample skill thoroughly and make edits and adjustments to fit your workflow
- Open skills in Claude and select Add. If you don’t see skills or Add, search Settings for “Code execution” and make sure it’s on (on a Team or Enterprise plan, contact your team admin).
- Choose the upload option, then select the skill ZIP file
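If you unpack the skill to edit it, you will need to zip it again before uploading. Any archive tool works; the sketch below is one way to do it. It assumes the archive should keep the skill folder as its top-level entry, so compare the result with the layout of the ZIP file you downloaded. The helper name and the demo folder contents are hypothetical.

```python
import shutil
import tempfile
import zipfile
from pathlib import Path


def zip_skill(folder: Path) -> Path:
    """Hypothetical helper: write <folder>.zip next to the skill folder."""
    # Assumption: the folder itself should be the top-level entry in the ZIP.
    archive = shutil.make_archive(
        str(folder), "zip", root_dir=folder.parent, base_dir=folder.name
    )
    return Path(archive)


# Demo on a throwaway folder that stands in for the edited skill.
with tempfile.TemporaryDirectory() as tmp:
    skill = Path(tmp) / "clinical-trial-protocol-skill"
    skill.mkdir()
    (skill / "README.md").write_text("placeholder", encoding="utf-8")
    archive_path = zip_skill(skill)
    with zipfile.ZipFile(archive_path) as zf:
        # Skip directory entries and keep only file paths.
        packed_files = [n for n in zf.namelist() if not n.endswith("/")]

print(packed_files)
```

For real use, pass the path of your edited folder to zip_skill and upload the file it returns.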
How to access the skill in Claude Code
Commands
/plugin marketplace add anthropics/life-sciences
/plugin install clinical-trial-protocol@life-sciences