How to use the FHIR Developer agent skill with Claude Code

3 min · Claude Code

What is the FHIR Developer agent skill for Claude Code?

The FHIR Developer agent skill helps Claude Code connect healthcare systems faster and with fewer errors, improving the interoperability of medical data. It gives Claude Code specialized knowledge of the HL7 FHIR R4 standard for healthcare data exchange, including resource structures, cardinality rules (which fields are required and which are optional), coding systems (LOINC, SNOMED CT, RxNorm), RESTful API patterns, and patterns for implementing validation.
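
To make cardinality rules and coding systems concrete, here is a minimal sketch that checks the two mandatory (1..1) elements of an R4 Observation, status and code, against a heart-rate reading coded in LOINC. The function name validate_observation and the sample values are hypothetical. This illustrates the kind of rule involved; it is not the skill's own output or a complete validator.

```python
# Illustrative sketch: validate_observation is a hypothetical helper,
# not part of the skill or of any FHIR library.

# Codes allowed for Observation.status in FHIR R4 (required binding).
OBSERVATION_STATUS = {
    "registered", "preliminary", "final", "amended",
    "corrected", "cancelled", "entered-in-error", "unknown",
}


def validate_observation(resource):
    """Return OperationOutcome-style issues for the two 1..1 elements only."""
    issues = []

    def add(code, expression, text):
        issues.append({
            "severity": "error",
            "code": code,
            "diagnostics": text,
            "expression": [expression],
        })

    # status must be present and must come from the bound value set.
    status = resource.get("status")
    if status is None:
        add("required", "Observation.status", "status is required")
    elif status not in OBSERVATION_STATUS:
        add("code-invalid", "Observation.status", f"unknown status: {status}")

    # code must be present and non-empty; its contents are not checked here.
    if not resource.get("code"):
        add("required", "Observation.code", "code is required")

    return issues


# Sample data (made up): a heart-rate reading with a LOINC code and UCUM unit.
heart_rate = {
    "resourceType": "Observation",
    "status": "final",
    "code": {"coding": [{
        "system": "http://loinc.org",
        "code": "8867-4",
        "display": "Heart rate",
    }]},
    "valueQuantity": {
        "value": 72,
        "unit": "beats/minute",
        "system": "http://unitsofmeasure.org",
        "code": "/min",
    },
}

print(validate_observation(heart_rate))  # prints []
```

Optional elements such as valueQuantity can be omitted without producing an issue. A production validator would also check data types, invariants, and any profiles the resource claims to conform to.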

Who should use the FHIR Developer agent skill?

This agent skill is designed for healthcare software developers and integrators who need to build FHIR-compliant REST APIs, convert healthcare data to FHIR format, or implement clinical data validation without writing code from scratch.
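
As a rough picture of the conversion and REST work involved, the following sketch maps one flat record to an R4 Patient resource and prepares (but does not send) a FHIR create request for it. The source column names, the MM/DD/YYYY date format, the single-letter sex codes, the example.org URLs, and both function names are assumptions made for illustration, not anything the skill prescribes.

```python
import json
import urllib.request
from datetime import datetime

# Assumption: the source system uses single-letter codes.
GENDER_MAP = {"M": "male", "F": "female", "O": "other"}
# Assumption: placeholder namespace for local medical record numbers.
MRN_SYSTEM = "https://example.org/mrn"


def to_patient(row):
    """Hypothetical helper: map a flat record to a FHIR R4 Patient."""
    # Assumption: source dates are MM/DD/YYYY; FHIR full dates are YYYY-MM-DD.
    birth_date = datetime.strptime(row["dob"], "%m/%d/%Y").date()
    return {
        "resourceType": "Patient",
        "identifier": [{"system": MRN_SYSTEM, "value": row["mrn"]}],
        "name": [{"family": row["last"], "given": [row["first"]]}],
        # Unmapped source codes fall back to the FHIR code "unknown".
        "gender": GENDER_MAP.get(row["sex"], "unknown"),
        "birthDate": birth_date.isoformat(),
    }


def build_create_request(base_url, resource):
    """Hypothetical helper: build a create request, POST [base]/[type]."""
    return urllib.request.Request(
        url=f"{base_url.rstrip('/')}/{resource['resourceType']}",
        data=json.dumps(resource).encode("utf-8"),
        headers={"Content-Type": "application/fhir+json"},
        method="POST",
    )


# Made-up record and placeholder server URL; nothing is sent over the network.
row = {"mrn": "12345", "first": "Jane", "last": "Doe", "sex": "F", "dob": "04/09/1980"}
patient = to_patient(row)
request = build_create_request("https://example.org/fhir", patient)
print(request.get_method(), request.full_url)
# prints POST https://example.org/fhir/Patient
```

The local record number goes in identifier rather than id because, on a create interaction, the server assigns the resource's logical id. A real integration would also need authentication and error handling, which are left out here.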

How to access the agent skill in Claude Code

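Run these commands in a Claude Code session. The first adds the anthropics/healthcare plugin marketplace, and the second installs the fhir-developer plugin from it: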

/plugin marketplace add anthropics/healthcare
/plugin install fhir-developer@healthcare