What is the Instrument Data to Allotrope skill?
The instrument-data-to-allotrope skill converts raw laboratory instrument output files (CSV, Excel, TXT, etc.) into standardized Allotrope Simple Model (ASM) JSON or flattened 2D CSV files for easier integration with LIMS, ELNs, and data lakes. It auto-detects the instrument type and, when applicable, uses the allotropy library (authored by Benchling) to parse files. It also generates exportable Python parser code so data engineers can reliably replicate the conversion in production pipelines. Users can also customize the skill to target their own data schemas or file output formats instead of the Allotrope standard.
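
To give a sense of what "flattened 2D CSV" can mean, here is a minimal sketch that turns a nested JSON-style record into one row per measurement. It is not the skill's parser and does not use allotropy. The function names, the field names other than `measurement-document`, and the sample values are all hypothetical placeholders, and the record is a simplified stand-in rather than a valid ASM document.

```python
import csv
import io


def flatten(node, prefix=""):
    """Collapse nested dicts into one dict with underscore-joined keys."""
    flat = {}
    for key, value in node.items():
        name = f"{prefix}_{key}" if prefix else key
        if isinstance(value, dict):
            flat.update(flatten(value, name))
        else:
            flat[name] = value
    return flat


def measurements_to_csv(document, list_key="measurement-document"):
    """Return CSV text with one row per entry under list_key."""
    # Everything outside the measurement list is repeated on every row.
    shared = flatten({k: v for k, v in document.items() if k != list_key})
    rows = [{**shared, **flatten(m)} for m in document[list_key]]
    # Union of all column names, kept in first-seen order.
    columns = list(dict.fromkeys(col for row in rows for col in row))
    buffer = io.StringIO()
    writer = csv.DictWriter(buffer, fieldnames=columns, lineterminator="\n")
    writer.writeheader()
    writer.writerows(rows)  # Columns missing from a row are left empty.
    return buffer.getvalue()


# Hypothetical, simplified record with placeholder values (not valid ASM).
example = {
    "device": {"model": "EXAMPLE-1"},
    "measurement-document": [
        {"sample": "S1", "viability": {"value": 95.0, "unit": "%"}},
        {"sample": "S2", "viability": {"value": 90.0, "unit": "%"}},
    ],
}

print(measurements_to_csv(example))
```

Repeating the shared metadata on every row makes the file larger, but each row can then be loaded on its own into a system that expects a flat table.
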
Who should use the Instrument Data to Allotrope skill?
This skill is designed for lab scientists, data managers, and informatics teams who need to standardize the output of disparate laboratory instruments (cell counters, plate readers, spectrophotometers, etc.) without writing code from scratch. The resulting consistent format can be used for downstream analysis, regulatory submissions, or integration with enterprise data systems.
How to access the skill in Claude.ai
For Organization Owners (Team and Enterprise)
- Download the ZIP file for the instrument-data-to-allotrope skill.
- Open Organization settings, search for “Skills”, and click the first result. Make sure the switches for skills and code execution are both turned on.
- Open your organization’s skills and plugins, select the add button at the top, and upload the skill ZIP file.
Learn about provisioning and managing skills for your organization.
For Individual Claude Users
- Download the ZIP file for the instrument-data-to-allotrope skill.
- Open skills in Claude and select Add. If you don’t see skills or Add, search Settings for “Code execution” and make sure it’s on (on a Team or Enterprise plan, contact your team admin).
- Choose the upload option, then select the skill ZIP file.
How to access the skill in Claude Code
- Download the ZIP file for the instrument-data-to-allotrope skill.
- On your own computer, unzip it into a new folder named `instrument-data-to-allotrope` inside `~/.claude/skills/`, so that the skill's `SKILL.md` file is at `~/.claude/skills/instrument-data-to-allotrope/SKILL.md`.
- Start Claude Code and run `/skills` to check that instrument-data-to-allotrope is listed.
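
If you prefer to script the unzip step above, here is a minimal sketch. The `install_skill` helper is hypothetical, not an official installer. Because the layout of the download is an assumption here, the sketch looks for the shallowest `SKILL.md` in the archive and treats its folder as the skill root, so it should work whether or not the ZIP wraps everything in a top-level folder.

```python
import zipfile
from pathlib import Path, PurePosixPath

SKILL_NAME = "instrument-data-to-allotrope"


def install_skill(zip_path, skills_dir=None):
    """Hypothetical helper: unpack the skill ZIP and return the SKILL.md path."""
    if skills_dir is None:
        skills_dir = Path.home() / ".claude" / "skills"
    target = Path(skills_dir) / SKILL_NAME

    with zipfile.ZipFile(zip_path) as archive:
        # Map each file entry to a path object; directory entries end in "/".
        files = {n: PurePosixPath(n) for n in archive.namelist() if not n.endswith("/")}
        manifests = [p for p in files.values() if p.name == "SKILL.md"]
        if not manifests:
            raise FileNotFoundError("No SKILL.md found in the ZIP file")

        # Assumption: the shallowest SKILL.md marks the root of the skill.
        root = min(manifests, key=lambda p: len(p.parts)).parent

        for name, member in files.items():
            # Skip entries outside the skill root or containing "..".
            if root not in member.parents or ".." in member.parts:
                continue
            destination = target.joinpath(*member.relative_to(root).parts)
            destination.parent.mkdir(parents=True, exist_ok=True)
            destination.write_bytes(archive.read(name))

    return target / "SKILL.md"
```

For example, call `install_skill("skill.zip")`, replacing the placeholder `skill.zip` with the path to the file you downloaded. Files already in the target folder are overwritten if they share a name with a file in the archive.
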
Learn about where Claude Code loads skills from.