How to use the Prior Auth Review sample skill with Claude

What is the Prior Auth Review sample skill?

The Prior Authorization skill is a sample skill that digests request packet documentation and performs several initial checks to be verified by a human reviewer. These include:

  • NPI Physician Registry
  • ICD-10 Lookup
  • CMS Coverage Database
  • CPT Codes

The skill then extracts clinical data to summarize the argument for medical necessity and confirms that all required documentation is present.
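To give a feel for this kind of first-pass screening, here is a minimal offline sketch. It is not the skill's own code and does not query any registry or database: it only checks whether the NPI, ICD-10, and CPT identifiers look well formed and whether any documents are missing. The packet fields, function names, code patterns, and required-document list are all hypothetical.

```python
import re

# Hypothetical list: real requirements depend on the payer's policy.
REQUIRED_DOCS = {"order", "clinical_notes", "treatment_history"}

# Assumed, deliberately loose shape checks; a match does not prove a code exists.
ICD10_PATTERN = re.compile(r"[A-Z][0-9A-Z]{2}(\.?[0-9A-Z]{1,4})?")
CPT_PATTERN = re.compile(r"[0-9]{4}[0-9A-Z]")


def npi_is_well_formed(npi: str) -> bool:
    """Return True if npi is 10 digits and passes the Luhn check with prefix 80840."""
    if not re.fullmatch(r"[0-9]{10}", npi):
        return False
    total = 0
    for position, char in enumerate(reversed("80840" + npi)):
        digit = int(char)
        if position % 2 == 1:  # double every second digit from the right
            digit *= 2
            if digit > 9:
                digit -= 9
        total += digit
    return total % 10 == 0


def precheck(packet: dict) -> list:
    """Collect findings for a human reviewer; makes no approval decision."""
    findings = []
    if not npi_is_well_formed(packet["npi"]):
        findings.append(f"malformed NPI: {packet['npi']}")
    for code in packet["icd10"]:
        if not ICD10_PATTERN.fullmatch(code):
            findings.append(f"malformed ICD-10 code: {code}")
    for code in packet["cpt"]:
        if not CPT_PATTERN.fullmatch(code):
            findings.append(f"malformed CPT code: {code}")
    # Sorted so the findings appear in a stable order.
    for doc in sorted(REQUIRED_DOCS - set(packet["documents"])):
        findings.append(f"missing document: {doc}")
    return findings


# Hypothetical packet with illustrative values.
sample_packet = {
    "npi": "1234567893",
    "icd10": ["M54.16"],
    "cpt": ["72148"],
    "documents": ["order", "clinical_notes"],
}
print(precheck(sample_packet))  # ['missing document: treatment_history']
```

The sketch returns a list of findings rather than a yes or no answer, which keeps the final judgment with the human reviewer.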

Because this is a sample skill, treat it as a starting point to customize for your own use cases. Be sure to review the README.md file before using the skill.

Who should use the Prior Auth Review sample skill?

This skill is designed for payer clinical reviewers who need to significantly reduce the time to initial recommendation without writing code from scratch.

How to access the skill in Claude.ai

For Organization Owners (Team and Enterprise)

  1. Download the ZIP file for prior-auth-review-skill.
  2. Review the sample skill thoroughly and edit it to fit your organization’s workflows.
  3. Open Organization settings, search for “Skills”, and click the first result. Make sure the switches for skills and code execution are both turned on.
  4. Open your organization’s skills and plugins, select the add button at the top, and upload the skill ZIP file.

Learn about provisioning and managing skills for your organization

For Individual Claude Users

  1. Download the ZIP file for prior-auth-review-skill.
  2. Review the sample skill thoroughly and edit it to fit your workflow.
  3. Open skills in Claude and select Add. If you don’t see skills or Add, search Settings for “Code execution” and make sure it’s on (on a Team or Enterprise plan, contact your team admin).
  4. Choose the upload option, then select the skill ZIP file.
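Both sets of steps have you edit the skill before uploading it, so the edited folder needs to be zipped again. A minimal sketch of that step, assuming the unzipped folder has a SKILL.md file at its top level and that the archive should contain the folder itself as its root entry; the helper name package_skill is hypothetical.

```python
import shutil
from pathlib import Path


def package_skill(skill_dir: str) -> str:
    """Hypothetical helper: zip skill_dir next to itself and return the archive path."""
    folder = Path(skill_dir).resolve()
    # Assumption: a skill folder is identified by a top-level SKILL.md file.
    if not (folder / "SKILL.md").is_file():
        raise FileNotFoundError(f"no SKILL.md found in {folder}")
    # Assumption: entries should be stored as <folder name>/..., so archive
    # from the parent directory and use the folder as the base directory.
    return shutil.make_archive(
        base_name=str(folder),
        format="zip",
        root_dir=str(folder.parent),
        base_dir=folder.name,
    )
```

For example, calling package_skill("prior-auth-review-skill") writes prior-auth-review-skill.zip beside the folder, replacing any existing file with that name, so keep a copy of the original download elsewhere if you want to compare against it later.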

How to access the skill in Claude Code

Run these commands inside a Claude Code session to add the healthcare marketplace and install the plugin:

/plugin marketplace add anthropics/healthcare
/plugin install prior-auth-review@healthcare