How to use the Scientific Problem Selection Skill with Claude

What is the Scientific Problem Selection skill?

The Scientific Problem Selection skill is a systematic workflow, based on Fischbach et al., 2024, that guides scientists from initial ideation through project execution. It helps them choose high-impact problems by generating ideas with structured "intuition pumps," assessing risk rigorously through assumption analysis, selecting appropriate success metrics, fixing parameters strategically, and navigating decision trees when projects inevitably encounter adversity.
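
To give a feel for assumption analysis, here is a minimal sketch of one way it could be made concrete. It is not the skill's implementation or the method of Fischbach et al. The Assumption class, the function names, and all example claims and numbers are hypothetical, and the sketch assumes the assumptions are independent so their probabilities can be multiplied.

```python
from dataclasses import dataclass
from math import prod


@dataclass
class Assumption:
    """Hypothetical record of one thing that must be true for a project to work."""
    claim: str
    p_holds: float         # subjective probability in [0, 1] that the claim is true
    months_to_test: float  # rough time needed to find out


def chance_all_hold(assumptions: list[Assumption]) -> float:
    # Assumption: the claims are independent, so their probabilities multiply.
    return prod(a.p_holds for a in assumptions)


def riskiest_first(assumptions: list[Assumption]) -> list[Assumption]:
    # Least likely claims come first; ties go to the one that is quicker to test.
    return sorted(assumptions, key=lambda a: (a.p_holds, a.months_to_test))


# Made-up example values, for illustration only.
project = [
    Assumption("The assay is sensitive enough", 0.9, 1),
    Assumption("The pathway drives the phenotype", 0.5, 6),
    Assumption("Enough samples can be collected", 0.8, 3),
]

print(f"{chance_all_hold(project):.2f}")  # prints 0.36
print(riskiest_first(project)[0].claim)   # prints The pathway drives the phenotype
```

Even when no single assumption looks unlikely, the combined chance can be low, which is one reason to list assumptions explicitly and test the weakest early.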

Who should use the Scientific Problem Selection skill?

This skill is for scientists and engineers at any career stage, in any research domain, who want to deliberate carefully when selecting and refining a scientific problem. It collaborates with them as they identify new problems, weigh the likelihood of success against the potential impact of each research direction, and pivot strategically when projects hit roadblocks, so they do not have to rely solely on intuition or ad hoc mentorship. You can use the skill as an end-to-end collaborator or for any single step of the process.
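
Weighing likelihood of success against impact is a trade-off between two scores. One simple way to picture it, sketched here as a Pareto filter rather than as anything the skill is known to use, is to drop every idea that another idea matches or beats on both axes. The function name, the 0 to 10 impact scale, and the example ideas are all hypothetical.

```python
def non_dominated(ideas: dict[str, tuple[float, float]]) -> list[str]:
    """Hypothetical helper: keep the ideas that no other idea dominates.

    Each value is (likelihood of success in [0, 1], impact on an assumed 0-10 scale).
    """
    def dominates(a: tuple[float, float], b: tuple[float, float]) -> bool:
        # a is at least as good on both axes and strictly better on at least one.
        return a[0] >= b[0] and a[1] >= b[1] and a != b

    return [
        name
        for name, score in ideas.items()
        if not any(dominates(other, score) for other in ideas.values())
    ]


# Made-up scores, for illustration only.
ideas = {
    "A": (0.9, 2.0),  # safe, modest impact
    "B": (0.5, 7.0),  # balanced
    "C": (0.4, 5.0),  # worse than B on both axes
    "D": (0.1, 9.0),  # long shot, high impact
}

print(non_dominated(ideas))  # prints ['A', 'B', 'D']
```

A filter like this only removes clearly weaker options; choosing among the remaining ideas still depends on how much risk you are willing to take on.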

How to access the skill in Claude.ai

For Organization Owners (Team and Enterprise)

  1. Download the ZIP file for the scientific-problem-selection skill.
  2. Open Organization settings, search for “Skills,” and click the first result. Make sure the switches for skills and code execution are both turned on.
  3. Open your organization’s skills and plugins, select the add button at the top, and upload the skill ZIP file.

Learn about provisioning and managing skills for your organization

For Individual Claude Users

  1. Download the ZIP file for the scientific-problem-selection skill.
  2. Open skills in Claude and select Add. If you don’t see skills or Add, search Settings for “Code execution” and make sure it’s turned on (on a Team or Enterprise plan, contact your team admin).
  3. Choose the upload option, then select the skill ZIP file.
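
If you want to sanity-check the download before uploading it, a short script like this sketch may help. It assumes a skill archive contains a file named SKILL.md, which this guide does not state, and the script name check_skill_zip.py and the function name are hypothetical.

```python
import sys
import zipfile
from pathlib import PurePosixPath


def find_skill_files(archive) -> list[str]:
    """Hypothetical helper: list SKILL.md entries in a ZIP (path or file object)."""
    with zipfile.ZipFile(archive) as zf:
        # testzip() returns the name of the first corrupt member, or None.
        bad = zf.testzip()
        if bad is not None:
            raise ValueError(f"Corrupt entry in archive: {bad}")
        # Assumption: a skill is identified by a file named SKILL.md.
        return [n for n in zf.namelist() if PurePosixPath(n).name == "SKILL.md"]


if __name__ == "__main__":
    # Check each ZIP path given on the command line.
    for path in sys.argv[1:]:
        found = find_skill_files(path)
        print(path, found if found else "no SKILL.md found")
```

For example, run python check_skill_zip.py followed by the path to the downloaded ZIP file. Passing this check only suggests the archive is intact; it does not guarantee the upload will succeed.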

How to access the skill in Claude Code

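Run these commands in Claude Code, in order. The first adds the anthropics/life-sciences marketplace, and the second installs the skill from it: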

/plugin marketplace add anthropics/life-sciences
/plugin install scientific-problem-selection@life-sciences