How to use the scVI-Tools bioinformatics skill bundle with Claude

What is the scVI-Tools skill bundle?

The bundle is a single skill for deep learning-based single-cell analysis with scvi-tools and the scverse ecosystem. It covers batch integration (scVI, scArches), cell type annotation (SCANVI, CellAssign), spatial transcriptomics deconvolution (DestVI, Tangram, cell2location, Stereoscope), chromatin accessibility analysis (PeakVI, scBasset), multimodal data integration (TotalVI for CITE-seq, MultiVI for RNA+ATAC), and perturbation analysis (contrastiveVI). For each model, the skill provides step-by-step workflows, parameter tuning guidance, and troubleshooting help.

Who should use the scVI-Tools skill bundle?

This skill is designed for scientists who analyze single-cell data (including scRNA-seq, spatial, and epigenetic data) and want to use the deep learning methods in scvi-tools without reading through extensive documentation. It is particularly useful for researchers working with multi-batch experiments, multimodal assays (CITE-seq, multiome), spatial transcriptomics, or scATAC-seq who need guidance on model selection, parameter tuning, and best practices.

How to access the skill in Claude Code

  1. Download the ZIP file for the scvi-tools skill
  2. On your own computer, unzip it into a new folder named scvi-tools inside ~/.claude/skills/, so that the skill's SKILL.md file is at ~/.claude/skills/scvi-tools/SKILL.md
  3. Start Claude Code and run /skills to check that scvi-tools is listed
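
Step 2 is easy to get wrong if the archive wraps its contents in an extra folder, which would leave SKILL.md one level too deep. The minimal sketch below scripts that step. It assumes the shallowest SKILL.md in the archive marks the root of the skill; the helper install_skill and its parameters are hypothetical names for illustration, not part of Claude Code or scvi-tools.

```python
import shutil
import tempfile
import zipfile
from pathlib import Path


def install_skill(zip_path, skills_dir=None, name="scvi-tools"):
    """Hypothetical helper: unzip a skill to <skills_dir>/<name>/SKILL.md."""
    # Default to ~/.claude/skills/, the location given in step 2.
    skills_dir = Path(skills_dir or Path.home() / ".claude" / "skills")
    target = skills_dir / name
    if target.exists():
        # Refuse to overwrite an existing installation.
        raise FileExistsError(f"{target} already exists")

    with tempfile.TemporaryDirectory() as tmp:
        # Extract to a scratch folder first so the layout can be inspected.
        with zipfile.ZipFile(zip_path) as archive:
            archive.extractall(tmp)

        manifests = list(Path(tmp).rglob("SKILL.md"))
        if not manifests:
            raise FileNotFoundError("no SKILL.md found in the archive")

        # Assumption: the shallowest SKILL.md sits at the root of the skill.
        skill_root = min(manifests, key=lambda path: len(path.parts)).parent

        # copytree creates the target folder and any missing parents.
        shutil.copytree(skill_root, target)

    return target / "SKILL.md"
```

For example, install_skill("scvi-tools.zip") (the file name is a placeholder for your download) returns the path to the installed SKILL.md. Run /skills in Claude Code afterwards to confirm that the skill is listed.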

Learn about where Claude Code loads skills from.

How to access the skill in Claude.ai

For Organization Owners (Team and Enterprise)

  1. Download the ZIP file for the scvi-tools skill
  2. Open Organization settings, search for “Skills” and click the first result. Make sure the switches for skills and code execution are both turned on.
  3. Open your organization’s skills and plugins, select the add button at the top, and upload the skill ZIP file

Learn about provisioning and managing skills for your organization.

For Individual Claude Users

  1. Download the ZIP file for the scvi-tools skill
  2. Open skills in Claude and select Add. If you don’t see skills or Add, search Settings for “Code execution” and make sure it’s on (on a Team or Enterprise plan, contact your team admin).
  3. Choose the upload option, then select the skill ZIP file
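
Before uploading, whether for yourself or for an organization, you may want to confirm that the download is intact. The sketch below checks the archive for corrupt entries and lists any SKILL.md files it contains. It assumes a usable skill archive includes a SKILL.md file; the helper find_skill_manifests is a hypothetical name, and this is not the validation Claude.ai itself performs.

```python
import zipfile
from pathlib import PurePosixPath


def find_skill_manifests(zip_path):
    """Hypothetical helper: list the SKILL.md entries in a skill ZIP file."""
    with zipfile.ZipFile(zip_path) as archive:
        # testzip() returns the name of the first corrupt entry, or None.
        corrupt = archive.testzip()
        if corrupt is not None:
            raise zipfile.BadZipFile(f"corrupt entry: {corrupt}")

        # Assumption: a usable skill archive contains at least one SKILL.md.
        # ZIP entry names use forward slashes, hence PurePosixPath.
        return [
            entry.filename
            for entry in archive.infolist()
            if not entry.is_dir()
            and PurePosixPath(entry.filename).name == "SKILL.md"
        ]
```

An empty result from find_skill_manifests("scvi-tools.zip") (a placeholder file name) suggests you have the wrong file, and a BadZipFile error suggests you should download it again.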