How to use the single-cell-rna-qc skill with Claude

Learn how to use the single-cell-rna-qc skill to run quality control (QC) on single-cell RNA-seq data, with MAD-based filtering and visualizations.

3 min · Claude

What is the single-cell-rna-qc skill?

The single-cell-rna-qc skill lets Claude perform quality control on single-cell RNA-seq data stored in .h5ad and .h5 files. It follows scverse best practices, filters cells using thresholds based on the median absolute deviation (MAD), and generates comprehensive visualizations.
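
To give a sense of what MAD-based filtering does, here is a minimal sketch of the general idea rather than the skill's own code: a cell is flagged when a QC metric lies more than a set number of median absolute deviations from the median. The function name mad_outliers, the two metrics, the cutoffs of 5 and 3 MADs, and the toy values are all assumptions made for illustration; the skill may use different metrics and thresholds.

```python
from math import log1p
from statistics import median


def mad_outliers(values, n_mads, upper_only=False):
    """Hypothetical helper: flag values more than n_mads MADs from the median."""
    center = median(values)
    # Unscaled MAD: the median distance of each value from the median.
    mad = median(abs(v - center) for v in values)
    low, high = center - n_mads * mad, center + n_mads * mad
    if upper_only:
        return [v > high for v in values]
    return [v < low or v > high for v in values]


# Made-up per-cell metrics, for illustration only.
cells = ["cell_1", "cell_2", "cell_3", "cell_4", "cell_5", "cell_6", "cell_7"]
total_counts = [5200, 4800, 5600, 5000, 5300, 300, 4900]
pct_mito = [3.1, 2.8, 3.5, 3.0, 22.0, 3.3, 2.9]

# Assumed cutoff: 5 MADs on log-transformed counts, checked on both sides.
count_flags = mad_outliers([log1p(c) for c in total_counts], n_mads=5)
# Assumed cutoff: 3 MADs on mitochondrial percentage, high side only.
mito_flags = mad_outliers(pct_mito, n_mads=3, upper_only=True)

# Keep cells that neither check flagged.
kept = [c for c, a, b in zip(cells, count_flags, mito_flags) if not (a or b)]
print(kept)  # ['cell_1', 'cell_2', 'cell_3', 'cell_4', 'cell_7']
```

In this toy data, cell_5 is dropped for its high mitochondrial percentage and cell_6 for its low counts. Because the median and the MAD barely move when a few cells have extreme values, the thresholds adapt to each dataset without being pulled toward the low-quality cells they are meant to catch.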

Who should use the single-cell-rna-qc skill?

This skill is designed for bioinformaticians, computational biologists, single-cell genomics researchers, and data scientists who work with single-cell RNA-seq data. It helps them quickly assess data quality, identify and filter out low-quality cells, and generate standard QC visualizations without writing code from scratch.

How to access the skill in Claude Code

  1. Download the ZIP file for the single-cell-rna-qc skill.
  2. On your computer, unzip it into a new folder named single-cell-rna-qc inside ~/.claude/skills/. The skill's SKILL.md file should end up at ~/.claude/skills/single-cell-rna-qc/SKILL.md.
  3. Start Claude Code and run /skills to check that single-cell-rna-qc is listed.
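
If you prefer to script the unzip step, the sketch below extracts the archive and confirms that SKILL.md lands at the expected path. The function name install_skill is hypothetical, and the sketch assumes SKILL.md sits at the top level of the ZIP file; if the archive wraps its files in an extra folder, the check reports where SKILL.md ended up instead.

```python
import zipfile
from pathlib import Path

SKILL_NAME = "single-cell-rna-qc"


def install_skill(zip_path, skills_dir=None):
    """Hypothetical helper: unzip the skill and return the path to SKILL.md."""
    if skills_dir is None:
        skills_dir = Path.home() / ".claude" / "skills"
    target = Path(skills_dir) / SKILL_NAME
    target.mkdir(parents=True, exist_ok=True)

    # Extract every file in the archive into the skill folder.
    with zipfile.ZipFile(zip_path) as archive:
        archive.extractall(target)

    # Assumption: SKILL.md is at the top level of the ZIP file.
    skill_md = target / "SKILL.md"
    if not skill_md.is_file():
        # List any nested copies so the files can be moved up by hand.
        nested = [str(p) for p in target.rglob("SKILL.md")]
        raise FileNotFoundError(f"Expected {skill_md}; found instead: {nested}")
    return skill_md
```

For example, calling install_skill("single-cell-rna-qc.zip") from the folder that holds the download would install the skill under ~/.claude/skills/. That file name is an assumption, so use the name of the file you downloaded, then confirm the result with /skills in Claude Code.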

Learn about where Claude Code loads skills from.

How to access the skill in Claude.ai

For Organization Owners (Team and Enterprise)

  1. Download the ZIP file for the single-cell-rna-qc skill.
  2. Open Organization settings, search for “Skills”, and click the first result. Make sure the switches for skills and code execution are both turned on.
  3. Open your organization’s skills and plugins, select the add button at the top, and upload the skill ZIP file.

Learn about turning on skills for your team.

For Individual Claude Users

  1. Download the ZIP file for the single-cell-rna-qc skill.
  2. Open skills in Claude and select Add. If you don’t see skills or Add, search Settings for “Code execution” and make sure it’s on (on a Team or Enterprise plan, contact your team admin).
  3. Choose the upload option, then select the skill ZIP file.