Some things land faster drawn than said, and a good teacher knows when to reach for the whiteboard.
Now, Claude can do that too. When a visual is the clearer answer to what you asked, Claude builds one as part of its response, shaped to your question: a diagram you click into as Claude explains, a chart you filter while you ask follow-ups, something that plays when the concept is a sound.
The visual streams in alongside the text and the conversation keeps going. You can adjust it, click into what's still unclear, or ask a follow-up and Claude draws the next one. If something turns out to be worth keeping, you can copy or download it for later.
You don't need to do anything special. Claude decides when a visual would help. You can also ask for one explicitly: any version of "draw this," "show me," or "can I see that" works.
What this is, practically
- Appears as part of Claude's answer, in the flow of the conversation rather than a side panel. If you've used Artifacts, this is the lighter version.
- Often interactive: sliders, draggable points, buttons, and even sound.
- Built from what you gave it: context from the conversation, files you uploaded, or what Claude knows about you.
- Diagrams, charts, and tools, not image generation.
- Available on web and desktop, on all plans while in beta.
A few moments where this may help you
Here's what it looks like in practice — the prompt, the response, and the visual appearing mid-answer.
Seeing the explanation drawn out
A concept from lecture, a dense passage from a textbook, a thing you keep hearing about but can't picture: drawn so you can see what it actually means.
Interacting with the concept in chat
Some things you need to hear, or change, or click. Claude builds the interactive version so you're doing, not just reading.
Visualizing how things connect
Some concepts are spatial — things connect, one number feeds into another. Text forces you to hold it all in your head. Claude draws the connections so you can trace them.
Practicing what you just learned
Stay hands-on while you study — the quiz appears right where you're learning, so you're trying things while the idea is fresh.
Things to try out while studying with Claude
1. See the mechanism behind an explanation
When a concept has moving parts (a cycle, a cascade, a sequence that fires in order), a static diagram shows you only one frame of it. Ask Claude, and you can turn the explanation into something you watch move and interact with.
- "Show me how [mechanism] works, step by step. I want to watch it move, not just read the steps."
- "Walk me through one pass of this process. I want to see what happens at each stage."
- "A concept from class has moving parts I can't picture. Draw where each piece goes."
See it in action: Visualize the mechanism behind an explanation mid-chat
2. See the thing you can't picture
Some passages describe a structure, a sequence, or a shape and assume you can picture it. When you can't, paste the text. Claude draws the thing the words refer to. The explanation stays the same; what you get is the picture that was missing.
- "Here's a passage I can't picture. Draw what it's describing so I can see it."
- "I keep rereading this and it's not landing. Show me what this concept actually looks like."
- "The textbook explains this in words. I need the diagram it didn't include."
See it in action: Plan your course from its syllabus
3. Apply a concept as you learn it
Sometimes the way to learn a thing is to practice it: try it, get it wrong, see why. Ask Claude for something interactive and you get a tool to practice on, with the explanation right there as you go. It might be a simulation where you change the inputs, a quiz that shows you where you're off, or a problem that responds while you work it.
- "I get this concept on paper. Give me something interactive so I can try it and see what changes."
- "Explain this topic, then let me put it in my own words. Show me where I've got it wrong."
- "Quiz me on this concept — I want to find the gaps before the exam does."
See it in action: Apply a formula as you learn it
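If you're curious about the loop behind a practice tool like this (change an input, make a guess, see where you're off), here is a minimal sketch of it. It isn't how Claude builds its visuals. The topic (projectile range on level ground, ignoring air resistance), the function names, and the 5% tolerance are all assumptions picked for illustration.

```python
import math

G = 9.81  # m/s^2, approximate gravity at Earth's surface (assumed value)


def projectile_range(speed, angle_deg):
    """Hypothetical helper: range in meters on level ground, no air resistance."""
    return speed ** 2 * math.sin(math.radians(2 * angle_deg)) / G


def check_guess(guess, speed, angle_deg, tolerance=0.05):
    """Hypothetical helper: say whether a guess is close, high, or low.

    The 5% default tolerance is an assumption, not a standard.
    """
    actual = projectile_range(speed, angle_deg)
    if abs(guess - actual) <= tolerance * actual:
        return "close enough"
    return "too high" if guess > actual else "too low"


# The simulation part: hold speed fixed and move the angle, like a slider.
for angle in (15, 30, 45, 60, 75):
    print(angle, round(projectile_range(20, angle), 1))

# The quiz part: commit to a guess first, then see which way it missed.
print(check_guess(30, 20, 45))  # prints "too low"
```

The feedback gives a direction rather than the answer, so you still have to work out why the guess missed.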
4. Work through your own material
Bring what you have — lab data, lecture notes, a difficult problem. As you chat with Claude, a visual appears built around the topic: a chart to dig into together, a map of your notes, a quiz, a correction.
- "Here's my [data / notes / draft]. Help me see what's in it before I write anything up."
- "These are my notes so far. Map how the ideas connect so I can see what's still missing."
- "I know something's wrong in here: [upload]. Walk me through where I went off."
See it in action: Chart your data before you commit · Map your lit review mid-conversation
What you can do with what Claude draws
Make it interactive. If what you got is static and you want it to move, say so: "let me adjust this" or "make it interactive" is enough.
Go deeper. Buttons at the bottom of a visual send a follow-up. Click one and a new visual appears below. The first one stays, so you can scroll between them. What you see in the first visual can shape the follow-up questions you ask next.
Adjust. The first version is a starting point. Say what's missing, what's too simple, or what's off, and Claude redraws. Add a layer, make the practice harder, fix the formatting if it came back cramped. The visual can evolve with the conversation.
Evaluate. Look at what Claude drew with some skepticism. It's built for your question, not pulled from a verified source, so it can be wrong in ways a textbook figure usually isn't. Checking it is good for you: spotting an error means you understand the material well enough to notice one, and not being sure tells you where your grasp is still shaky. Both leave you better off than taking the picture at face value.
Save it. To keep your visual, hover over what Claude drew and a few options appear in the corner.
- Copy as image: a snapshot for notes or slides. The move most of the time.
- Download as SVG or Download as HTML: for the source code.
To reopen the interactive version later, or to share it, ask Claude to turn it into an artifact. The whiteboard becomes a document.
Take it further. Ask Claude to help you write up what clicked from the visual in a doc for your notes. Explain it to someone else to test whether it stuck. Or ask Claude to map what you now understand and what's still fuzzy; articulating one gap often surfaces the next. Whichever you choose, check the content against a real source before treating it as authoritative.
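One small way to start that check, if you saved the visual as an SVG: list its labels and compare them with the terms your textbook uses. This is a minimal sketch that reads standard SVG text elements. The helper names and the sample diagram are made up for illustration.

```python
import xml.etree.ElementTree as ET

# Standard SVG namespace, in the form ElementTree uses for tag names.
SVG_NS = "{http://www.w3.org/2000/svg}"


def svg_labels(svg_source):
    """Hypothetical helper: return the non-empty text labels in an SVG string."""
    root = ET.fromstring(svg_source)
    # Reads text elements only, not shapes or embedded images.
    labels = ("".join(node.itertext()).strip() for node in root.iter(SVG_NS + "text"))
    return [label for label in labels if label]


def missing_terms(svg_source, expected):
    """Hypothetical helper: return expected terms that match no label exactly
    (ignoring case)."""
    found = {label.lower() for label in svg_labels(svg_source)}
    return [term for term in expected if term.lower() not in found]


# Made-up sample standing in for the contents of a downloaded file.
sample = """<svg xmlns="http://www.w3.org/2000/svg">
  <text x="10" y="20">Evaporation</text>
  <text x="10" y="40">Condensation</text>
</svg>"""

print(missing_terms(sample, ["evaporation", "condensation", "precipitation"]))
# prints ['precipitation']
```

A check like this only catches missing or differently worded terms. Whether the arrows and relationships are right still takes reading the picture against the source.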
A few practical things
- If you expected a visual and didn't get one, any version of "show me" or "visualize this" brings one in.
- If the visual renders oddly — overlapping elements, cut-off labels — ask Claude to fix the formatting.
- Works on the web at claude.ai and in the desktop apps. Not on mobile yet.
Go deeper — the full set of walkthroughs
Each of these is a complete use case with a tested prompt, a chat-window view of what Claude builds, follow-ups, and tips.
For students:
- Visualize the mechanism behind an explanation mid-chat
- Apply a formula as you learn it, in chat with Claude
For your own work and research:
- Chart your data in conversation with Claude before you commit to a reading
- Map your lit review mid-conversation to surface the underlying debate
- Work through grant options in chat with Claude
For teaching and planning:
- Bring your whiteboard lesson to life in conversation with Claude
- Plan your syllabus in chat with Claude: see which weeks are locked
Next time something isn't clicking, ask Claude to imagine it with you. Claude draws it, and the conversation continues from there.