Install financial services plugins for Claude

Add Anthropic's open-source financial services plugins to Claude for financial modeling, equity research, investment banking, private equity, and fund administration workflows.

3 min · Claude Cowork

We offer a set of open-source plugins that extend Claude with specialized capabilities for financial services workflows, including financial modeling, equity research, investment banking, private equity, and fund administration.

These plugins are available in a public GitHub repository that you can add as a marketplace in Claude.

What's included

The repository contains a core plugin and several add-on plugins that build on it:

  • Financial analysis (core) — Build comparable company analyses, DCF models, LBO models, and 3-statement financials. This plugin also includes all shared MCP connectors for financial data providers. Add this first.
  • Investment banking — Draft CIMs, teasers, and process letters. Build buyer lists, run merger models, and create strip profiles.
  • Equity research — Write earnings updates and initiating coverage reports. Track catalysts and screen for new ideas.
  • Private equity — Source and screen deals, run due diligence checklists, draft IC memos, and monitor portfolio company KPIs.
  • Fund administration — Reconcile the general ledger, trace breaks, prepare accruals and roll-forwards, write variance commentary, and tie out NAV.
  • Operations — Parse KYC documents and check them against a rules grid.

The repository also includes partner-built plugins from LSEG and S&P Global, which bring their financial data and analytics directly into Claude.

Add the marketplace

  1. Open Claude.
  2. Go to Customize > Plugins > Add > Add marketplace.
  3. Select Browse Anthropic sources.
  4. Select Add next to Financial Services, then select Done.
  5. Once the marketplace is added, its plugins are available for you to add.

On a Team or Enterprise plan, you won't see Browse Anthropic sources. Instead, an admin adds Financial Services for the whole organization from Organization settings > Plugins & skills.

Add plugins

  1. On the Plugins page, find the financial services plugins.
  2. Select the financial analysis plugin, then select Add. Add it first, because it is the core plugin that provides the shared tools and data connectors all other plugins use.
  3. Add any other plugins your workflow needs.
  4. If a plugin has connectors, connect them when prompted.

Once added, plugins activate automatically. Claude applies skills when they are relevant, and you can also invoke them manually during your session by typing "/" or selecting the "+" button.

Available skills

After you add the plugins, you can use skills such as:

  • /comps [company] — Run a comparable company analysis
  • /dcf [company] — Build a DCF valuation model
  • /earnings [company] [quarter] — Generate a post-earnings update report
  • /one-pager [company] — Create a one-page company profile
  • /ic-memo [project name] — Draft an investment committee memo
  • /source [criteria] — Source deals based on criteria
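
To spot-check the output of a skill like /dcf, it can help to recompute the core arithmetic yourself. This is a minimal sketch of a textbook DCF, not the plugin's model. It assumes end-of-year cash flows and a Gordon growth terminal value; the function name and figures are hypothetical.

```python
def dcf_enterprise_value(fcfs, discount_rate, terminal_growth):
    """Hypothetical helper: PV of forecast free cash flows plus terminal value."""
    if not fcfs:
        raise ValueError("need at least one forecast year")
    if discount_rate <= terminal_growth:
        raise ValueError("discount rate must exceed terminal growth")

    # Assumption: each cash flow arrives at the end of year t = 1, 2, ..., N.
    pv_forecast = sum(
        fcf / (1 + discount_rate) ** t for t, fcf in enumerate(fcfs, start=1)
    )

    # Assumption: Gordon growth terminal value, measured at the end of year N.
    terminal_value = fcfs[-1] * (1 + terminal_growth) / (discount_rate - terminal_growth)
    pv_terminal = terminal_value / (1 + discount_rate) ** len(fcfs)

    return pv_forecast + pv_terminal


# Illustrative figures: a flat 100 per year at 10% equals a perpetuity, 100 / 0.10.
print(f"{dcf_enterprise_value([100, 100, 100], 0.10, 0.0):.2f}")  # 1000.00
```

The skill's model may use different conventions, such as mid-year discounting or an exit multiple, so compare assumptions before comparing totals.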

MCP connectors

The financial analysis core plugin includes connectors for third-party financial data providers such as Daloopa, Morningstar, S&P Global, FactSet, Moody's, MT Newswires, Aiera, LSEG, PitchBook, Chronograph, and Egnyte.

Access to these connectors may require a separate subscription or API key from the respective provider. Contact your data provider for details.

Customize plugins for your firm

These plugins are starting points that you can adapt to your firm's workflows. Ask Claude to customize a plugin for your firm, or edit the plugin files in your own copy of the repository. For example:

  • Add your firm's terminology, processes, and formatting standards to skill files.
  • Swap or add MCP connectors to point at your specific data providers.
  • Adjust workflow instructions to reflect how your team does analysis.
  • Use /ppt-template to teach Claude your firm's branded PowerPoint layouts.

If you ask Claude to make the changes, it shows the result as a file card. Select Save plugin to add it to your account.
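
If you edit your own copy of the repository instead, adding a connector and adding firm standards are both plain text changes. This is a minimal sketch, assuming connectors are defined in a JSON file under an "mcpServers" key with "type" and "url" fields, and that skill files are Markdown. The helper names, connector name, URL, and standards are hypothetical, so check the layout of the actual files first.

```python
import json


def set_connector(config_text, name, url):
    """Hypothetical helper: add a connector, or replace one with the same name."""
    config = json.loads(config_text)
    # Assumption: connectors live under "mcpServers" with "type" and "url" fields.
    config.setdefault("mcpServers", {})[name] = {"type": "http", "url": url}
    return json.dumps(config, indent=2) + "\n"


def append_firm_standards(skill_text, standards):
    """Hypothetical helper: append a Markdown section to a skill file's text."""
    bullets = "\n".join(f"- {item}" for item in standards)
    return f"{skill_text.rstrip()}\n\n## Firm standards\n\n{bullets}\n"


# Hypothetical connector name and placeholder URL.
new_config = set_connector("{}", "firm-data", "https://mcp.example.com/mcp")

# Hypothetical skill text and firm conventions.
new_skill = append_firm_standards(
    "# Comps analysis\n",
    ["Show multiples to one decimal place.", "Report figures in USD millions."],
)

print(new_config)
print(new_skill)
```

Both helpers take and return text, so you can review the result as a diff before writing it back to the file.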

Good to know

  • Plugins are file-based. A skill can include executable scripts (Python, JavaScript, or Bash) in an optional scripts/ directory, but you can customize a plugin without writing code or setting up infrastructure.
  • These plugins work in both Claude and Claude Code.
  • Always have qualified professionals review AI-generated financial analysis before it is used in decision-making.
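
A script in a skill's scripts/ directory can be quite small. This minimal sketch shows the kind of deterministic check a fund administration skill might run: rolling NAV forward from an opening balance and comparing it with the reported closing balance. It is not a script from the repository; the file name, function name, sign convention, and figures are hypothetical.

```python
# Hypothetical file: scripts/nav_tie_out.py
from decimal import Decimal


def nav_break(opening, movements, reported_closing):
    """Return reported closing NAV minus rolled-forward NAV (zero means it ties out).

    Assumption: amounts are strings, inflows are positive, outflows are negative.
    """
    # Decimal avoids binary floating-point rounding in currency amounts.
    expected = Decimal(opening) + sum((Decimal(m) for m in movements), Decimal("0"))
    return Decimal(reported_closing) - expected


# Illustrative movements: subscriptions, redemptions, income, and expenses.
movements = ["250000.00", "-100000.00", "12500.50", "-3200.25"]
print(nav_break("1000000.00", movements, "1159350.25"))  # 50.00
```

Here the rolled-forward NAV is 1,159,300.25, so the reported balance shows a break of 50.00 for a reviewer to trace.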

Learn more

See our blog post for more information: Cowork and plugins for finance.