Intro to Projects
Learn how Projects can streamline your workflow with Claude for more organized and efficient conversations.
7 min · Claude.ai