How to make room for your best work with Claude Duet, a proactive agent

Learn about the work a proactive agent like Claude Duet makes possible, and set goals it can keep working toward while you’re away.

8 min

New to Claude Duet? Start with the intro, then come back here to hand off bigger goals.

1. Let Claude Duet automate your routine to-dos

Working with Claude usually begins when you have time to ask a question or start a task. But new work keeps coming in while you’re busy. A proactive agent like Claude Duet can help:

  • Before you start a task, by noticing new work or updates and taking the first step.
  • After you step away, by coordinating the work you’ve already started (on your own or with Claude) and keeping it moving after you close the app.

Screens in this tutorial are simulated, with fictional data.

Describe the result you want, even if you’re not sure it’s possible. Once your apps are connected, Claude Duet might create a file, schedule a meeting, or reason through an idea with you, depending on what the work requires. It’s designed to ask for your approval before taking important steps, but it won’t always ask first.

2. Keep work moving while you’re away

Move from tasks to goals

A task is usually one step toward a larger goal. If you give Claude Duet one task at a time, you still have to start and coordinate the follow-up work yourself. When you share the big-picture goal, Claude Duet knows what success looks like, so it can help plan the steps, spot problems early, and adjust as things change.

  • Share your intent: Describe the result you want and why it matters.
  • Keep the goal current: Tell Claude Duet when your objective or priorities change.
  • Check the work: Review the plan first, then compare the results with your goal.
  • Give feedback: Say what was good, what to change next time, and why. This helps Claude Duet better understand your goal.

When you delegate this way, a request can grow from a single task into a routine, and then into a long-standing goal:

  • A task: Write the webinar invite.
  • A routine: Send me the sign-up count each morning.
  • A goal: Help me get 200 webinar sign-ups by May 6. Draft a plan for the materials, promotion, and follow-up. Check the count each morning, and if it’s low, work out what to try next.
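
In the goal above, “low” only means something relative to the target and the time left. Here is a minimal sketch of one way to define it, assuming sign-ups should arrive at a steady pace. The target of 200 and the May 6 deadline come from the example. The steady pace, the start date, the year, and the function names are assumptions for illustration, not a description of how Claude Duet evaluates progress.

```python
from datetime import date


def expected_signups(target: int, start: date, deadline: date, today: date) -> float:
    """Hypothetical helper: sign-ups expected by today at a steady pace."""
    total_days = (deadline - start).days  # assumes the deadline is after the start
    elapsed_days = (today - start).days
    # Keep the fraction between 0 and 1 for dates outside the campaign.
    fraction = min(max(elapsed_days / total_days, 0.0), 1.0)
    return target * fraction


def is_behind(count: int, target: int, start: date, deadline: date, today: date) -> bool:
    """Hypothetical helper: True when the count is below the steady pace."""
    return count < expected_signups(target, start, deadline, today)


# Assumed dates: a 20-day campaign, checked on day 10, so 100 are expected.
start, deadline = date(2025, 4, 16), date(2025, 5, 6)
print(is_behind(80, 200, start, deadline, date(2025, 4, 26)))  # True
```

The routine only reports the count of 80. The goal adds the target and deadline, which are what turn that number into a signal to try something new.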

Manage your goals from one thread

A goal usually depends on work spread across several places. Claude Duet can notice a change in one place and take the next step in another, whether that’s across your connected apps, your Claude chats and projects, or websites and services in a browser. You can follow that work from one thread, even after you leave your desk. Connect the apps you work in, and review which projects and sessions Claude Duet can access.

When one topic starts to fill your main thread, start a channel for that topic. A channel is a separate thread with the same memory.
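
One way to picture “a separate thread with the same memory” is two message lists that point to one shared set of notes. This is only a mental model: the Thread class, its fields, and the sample values are hypothetical and don’t describe how Claude Duet stores memory.

```python
from dataclasses import dataclass, field


@dataclass
class Thread:
    """Hypothetical model: each thread has its own messages, memory is shared."""
    memory: dict
    messages: list = field(default_factory=list)


shared_memory = {}
main_thread = Thread(memory=shared_memory)
webinar_channel = Thread(memory=shared_memory)

# The message is added only to the channel.
webinar_channel.messages.append("Draft the reminder email.")
# The preference goes into the dictionary that both threads point to.
webinar_channel.memory["format"] = "short bullets"

print(main_thread.messages)          # []
print(main_thread.memory["format"])  # short bullets
```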

3. Tailor Claude Duet to how you work

Claude Duet is more useful when it knows your preferences. It can see deadlines in your connected apps, but only you know what matters most and how you like to communicate.

Set your preferences

Because Claude Duet has memory, it can adapt to you as you give feedback and direction.

  • Ask for visuals: Request a timeline or chart when you want to understand something quickly.
  • Reinforce a format: When you like how a reply is organized, ask for that format from now on.
  • Share your priorities: Say what’s urgent and why, and what can wait.

Decide what Claude Duet can do without you

You don’t want to come back and find the work waiting on a simple yes. Set a standing rule by telling Claude Duet once which steps it can take on its own. It’s still designed to check in before taking high-risk actions. Start with what’s easy to undo, and add more rules as you review its work.
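
You set standing rules in plain language, but it can help to think of them as a list of allowed steps that sits below a check for high-risk actions. The sketch below shows that ordering. The Action class and the action names are for illustration, not Claude Duet’s actual decision logic.

```python
from dataclasses import dataclass


@dataclass(frozen=True)
class Action:
    """Hypothetical description of a step an agent could take."""
    name: str
    high_risk: bool = False


def decide(action: Action, standing_rules: set) -> str:
    """Hypothetical helper: return "ask", "proceed", or "no rule" for one action."""
    if action.high_risk:
        return "ask"      # still designed to check in before high-risk steps
    if action.name in standing_rules:
        return "proceed"  # you allowed this step once, in advance
    return "no rule"      # no standing rule covers this step yet


# Start with steps that are easy to undo (sample names).
rules = {"save draft", "label email"}
print(decide(Action("save draft"), rules))   # proceed
print(decide(Action("send invite"), rules))  # no rule

# Add a rule after reviewing the work.
rules.add("send invite")
print(decide(Action("send invite"), rules))  # proceed
```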

4. Take on work you couldn’t do before

Once Claude Duet is helping with the tasks you already do, look at your to-do list as a whole. What is the underlying goal? Sending a newsletter, following up on leads, and asking for referrals are all about finding new clients.

Other tasks could accomplish the same goal, but you likely chose the ones you had the time and skills to complete. AI has different strengths than you do, so you can ask it for different kinds of work.

Your work is also limited to what you notice or choose to begin. Even in a Claude chat, you have to know about a problem or opportunity before you can ask for help. Claude Duet can keep checking your connected apps and the web, so you can ask for work that starts when something changes.
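
One simple way to picture work triggered by a change is to compare what a source looked like at the last check with what it looks like now, then act only on the differences. This is a minimal sketch of that idea using snapshot comparison. The technique, the function name, and the sample leads are assumptions for illustration and may not match how Claude Duet detects changes.

```python
def find_changes(previous: dict, current: dict) -> list:
    """Hypothetical helper: list items that are new or updated since the last check."""
    changes = []
    for key, value in current.items():
        if key not in previous:
            changes.append(("new", key))
        elif previous[key] != value:
            changes.append(("updated", key))
    # Items that disappeared from the source are ignored in this sketch.
    return changes


# Fictional snapshots of a leads list on two mornings.
yesterday = {"Lead A": "contacted", "Lead B": "contacted"}
today = {"Lead A": "replied", "Lead B": "contacted", "Lead C": "uncontacted"}

print(find_changes(yesterday, today))  # [('updated', 'Lead A'), ('new', 'Lead C')]
```

Each item in the result is a possible starting point for work, such as answering the reply or introducing yourself to the new lead, that you didn’t have to spot first.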

Start from your true goal, and let Claude Duet use its strengths to work out the best way to reach it.

Build your own prompt

Use what you learned to build one prompt, starting from your goal, your preferences, and your standing rules. Send it once you’ve connected your apps and turned on notifications.
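
As one possible template, the sketch below combines the pieces from this tutorial (intent, priorities, and standing rules) into a single message. The function name, the labels, and every sample value other than the webinar goal are assumptions. Claude Duet doesn’t need this exact structure, so plain sentences that cover the same points can work too.

```python
def build_prompt(goal: str, why: str, priorities: list, allowed: list) -> str:
    """Hypothetical template that joins the parts of a request, one per line."""
    lines = [
        f"Goal: {goal}",
        f"Why it matters: {why}",
        f"Priorities: {'; '.join(priorities)}",
        f"You can do these without asking: {'; '.join(allowed)}",
        "Show me the plan before you start.",
    ]
    return "\n".join(lines)


# The goal comes from the webinar example; the other values are fictional.
prompt = build_prompt(
    goal="Help me get 200 webinar sign-ups by May 6.",
    why="The webinar is how I plan to meet new clients.",
    priorities=["the invite is urgent", "follow-up emails can wait"],
    allowed=["save drafts", "check the sign-up count"],
)
print(prompt)
```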
