The Claude desktop app puts Claude on your computer. You can open Claude from any app with a shortcut, and Claude can work in more of your apps and websites and directly read, edit, or save files in your folders, carrying more of a task from start to finish.
Working in code? See the Claude Code desktop docs.
- 1. Claude is one shortcut away: You want Claude without switching windows
- 2. Claude can work in your files, apps, and websites: The work is in your files, an app on your computer, or a website
- 3. Claude can keep going while you're away: A task takes a while and needs your computer
- Get started: Set up Claude on a real piece of your work
Conversations, projects, memory, skills, uploads, voice, and your connectors (email, calendar, Slack, Drive) work the same on the web, your phone, and the desktop app.
1. Claude is one shortcut away
In the Claude desktop app, quick entry is a small Claude window that opens on top of whatever app you're in. Reach it a few ways:
- Type: Double-tap Option on a Mac, or use the shortcut you set in Settings on Windows or Linux (beta), then type your question.
- Speak (Mac): Press Caps Lock, talk, then press Caps Lock again (turn this shortcut on in Settings).
- Menu bar or system tray: Click the Claude icon in the menu bar (Mac) or system tray (Windows). Turn the icon on or off with the Menu bar or System tray option in Settings.
On a Mac you can also show your screen. Hover over a window to send a screenshot of it, or drag to capture part of the screen (the first time, choose Turn on screenshots). To attach a file, drag it onto the app icon or open it with Claude.
Voice, dictation, and uploads work on the web, your phone, and the desktop app (dictation isn't available on Linux yet). The desktop app lets you reach them quickly from whatever app you're in.
Things to ask with a screenshot:
- What do these numbers mean, and which one should I keep an eye on?
- Summarize what's on my screen right now.
- Help me word a reply to this message.
2. Claude can work in your files, apps, and websites
On the desktop app, Claude can work directly in the files, apps, and websites where your work already is. Instead of bringing material to Claude and copying the results back out, you let Claude handle the whole task in place. You can give Claude access to folders, apps, websites, or your screen.
Folders
On the web you might upload or drag in files. On the desktop app, Claude can go directly to your folders to read and edit what it needs and save finished work back to them.
To give access:
- From the message box, add a folder.
- Allow Claude to edit the files in it.
With that permission, Claude reads what it needs from the folder and saves finished work back to it.
Once Claude can see a folder, you can ask it to:
- Pull the numbers from a folder of PDF invoices into one spreadsheet.
- Sort a cluttered Downloads folder into clearly named subfolders.
- Each month, add the new invoices to that same spreadsheet, building a running record.
A task like that can later run on a schedule.
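To make the monthly running record concrete, here is a minimal sketch of what such a task has to get right: adding only the invoices that aren't in the spreadsheet yet. It assumes the spreadsheet is a CSV file and that the numbers have already been pulled from the PDFs. The function name, column names, and sample invoices are hypothetical, and this is not how Claude necessarily does the work.

```python
import csv
import tempfile
from pathlib import Path

# Hypothetical columns for the running record (assumed to be a CSV file).
FIELDS = ["invoice_id", "vendor", "amount"]


def append_new_invoices(sheet, invoices):
    """Hypothetical helper: append unseen invoices, return how many were added."""
    sheet = Path(sheet)
    existed = sheet.exists()
    seen = set()
    if existed:
        # Collect the IDs already recorded so they aren't added twice.
        with sheet.open(newline="") as f:
            seen = {row["invoice_id"] for row in csv.DictReader(f)}

    added = 0
    with sheet.open("a", newline="") as f:
        writer = csv.DictWriter(f, fieldnames=FIELDS)
        if not existed:
            writer.writeheader()  # Only a brand-new sheet needs the header row.
        for invoice in invoices:
            if invoice["invoice_id"] in seen:
                continue
            writer.writerow(invoice)
            seen.add(invoice["invoice_id"])
            added += 1
    return added


# Placeholder data: the second month's folder still contains the first invoice.
month_one = [{"invoice_id": "A-1", "vendor": "Vendor A", "amount": "120.00"}]
month_two = month_one + [{"invoice_id": "B-1", "vendor": "Vendor B", "amount": "75.50"}]

with tempfile.TemporaryDirectory() as tmp:
    record = Path(tmp) / "invoices.csv"
    print(append_new_invoices(record, month_one))  # 1
    print(append_new_invoices(record, month_two))  # 1 (A-1 is skipped)
```

Skipping invoices that are already recorded is what makes a repeated run safe, so it's worth saying so in your prompt.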
Apps
Connectors are available wherever you use Claude and connect tools like your email, docs, and CRM. The desktop app also lets you add extensions for apps like Apple Notes or Messages on a Mac. Add them from Extensions in the desktop app. See the extensions guide.
Things to ask:
- Turn the action items from this thread into a new Apple note.
- Text Sam that I'm running ten minutes late.
- Pull my notes on the Rivera account into a summary I can send.
Websites
The built-in browser is a panel inside the desktop app, next to your task. Claude can open sites, read pages, click, type, and fill forms in it, and you can watch each step as it happens. Its tabs and history are separate from your own browser's, so your Chrome stays free for you while Claude works in its own window.
- In Settings, set the built-in browser as your preferred browser.
- Ask Claude to use a website.
- The first time Claude acts on that site, you choose to allow it once, allow it always for that site, or deny it. In Auto mode, Claude acts on most sites without asking first.
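The difference between the three choices can be sketched as a small per-site rule. The class and method names are hypothetical, and Auto mode is left out.

```python
class SitePermissions:
    """Hypothetical model of the once / always / deny prompt (no Auto mode)."""

    def __init__(self, ask):
        self.ask = ask       # Callback that returns "once", "always", or "deny".
        self.always = set()  # Sites you've allowed permanently.

    def may_act(self, site):
        if site in self.always:
            return True  # Already allowed for this site, so no prompt.
        choice = self.ask(site)
        if choice == "always":
            self.always.add(site)
        return choice in ("once", "always")


# Simulated answers to two prompts for the same placeholder site.
answers = iter(["once", "always"])
permissions = SitePermissions(lambda site: next(answers))
print(permissions.may_act("example.com"))  # True (prompted, allowed once)
print(permissions.may_act("example.com"))  # True (prompted, allowed always)
print(permissions.may_act("example.com"))  # True (no prompt)
```

Because "always" applies to one site, a different site would still prompt you the first time.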
Things to ask:
- Find the opening hours and phone number on this restaurant's site.
- Fill out this online form using the details in my folder.
- Check whether this part is in stock on the supplier's site.
A task you start on the web or in the desktop app can also work in your own Chrome through the Claude in Chrome browser extension. The same extension opens Claude in Chrome next to the page you're on.
Your screen, through computer use (beta)
For work that isn't in your files, in your connected tools, or on the web, computer use lets Claude operate other apps and programs through your screen, mouse, and keyboard. Claude usually tries a connector first, then the built-in browser, and turns to computer use when neither fits, because clicking through one step at a time is the slowest of the three.
Computer use suits installed software with no connector, like an accounting program, a design tool, or an internal company app, and work that moves between apps, such as taking figures from one program into another.
Once computer use is turned on in Settings, Claude uses it on its own when a task needs it, or when you ask for it directly. While it works, Claude moves the cursor and types.
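The usual order (connector, then built-in browser, then computer use) can be sketched as a simple fallback. The function and its parameters are hypothetical, and reducing "fits" to a yes or no is a simplification; Claude's actual choice depends on the task.

```python
def choose_route(connector_fits, browser_fits, computer_use_on, asked_directly=False):
    """Hypothetical sketch of the usual order; "fits" is simplified to a boolean."""
    if asked_directly and computer_use_on:
        return "computer use"  # You asked for it, so the usual order is skipped.
    if connector_fits:
        return "connector"
    if browser_fits:
        return "built-in browser"
    if computer_use_on:
        return "computer use"  # Slowest of the three, so it comes last.
    return None  # Nothing fits while computer use is off in Settings.


# An installed accounting program: no connector, not a website.
print(choose_route(False, False, True))  # computer use
# A supplier's site with no connector.
print(choose_route(False, True, True))   # built-in browser
```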
Things to ask:
- Enter the receipts in this folder into my accounting app.
- Copy the figures from this spreadsheet into our internal ordering system.
- Resize these images in my photo editor and export them to this folder.
Record a skill
Skills are saved instructions that let Claude repeat a workflow the way you do it, whenever that work comes up. Some workflows are easier to show than to write down, so you can record one instead.
- Start the recording from the plus menu in the message box.
- Do the task once, saying what you're doing as you go.
- Choose Done, then review the skill Claude proposes and save it.
The skill is then available in Claude. While recording, don't type passwords or secrets, and don't show sensitive information or private conversations.
Things to record:
- Pull each store's weekly sales from its dashboard into our shared sheet.
- Copy new leads from the form into the CRM the way I do it.
- File each week's reports into the right folders by client.
All of it together
The desktop app lets a single task draw on your local files, your connectors, and the web together. Uploading and connectors already work everywhere; here they combine with Claude's ability to view, edit, and save files directly on your computer.
Try prompts like:
- Read my resume in my Downloads folder and my project files in Google Drive, then look through job sites for roles that fit and shortlist the best ones.
- Compare the invoices in my Vendors folder against the bills in Gmail, then check each vendor's website for current pricing.
- Read the deck in my Pitch folder, check my calendar for the client meeting, and look up the client's latest news on their website.
3. Claude can keep going while you're away
Start a big task and step away. The task keeps going after you close the window, and you can check on it or answer its questions from the web or the mobile app.
When the task is working in a folder, an app, or the browser on your computer, that computer is part of the task, so keep it on and awake with the desktop app open. The Keep computer awake option in Settings stops the computer from idle-sleeping while the app is open. The display can still turn off, and closing the laptop lid still puts the computer to sleep.
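These conditions can be sketched as a short check for a task that depends on your computer. The function and parameter names are hypothetical, and the sketch covers two ways the computer goes to sleep: idle sleep and a closed lid.

```python
def computer_ready(powered_on, app_open, lid_closed, idle_timeout_hit, keep_awake):
    """Hypothetical check: can a task that needs this computer keep working?"""
    # Keep computer awake blocks idle sleep only while the app is open.
    idle_sleep = idle_timeout_hit and not (keep_awake and app_open)
    # Closing the laptop lid still puts the computer to sleep.
    asleep = lid_closed or idle_sleep
    return powered_on and app_open and not asleep


# Idle for a long time, lid open, Keep computer awake on.
print(computer_ready(True, True, False, True, True))  # True
# Same settings, but the laptop lid is closed.
print(computer_ready(True, True, True, True, True))   # False
```

The display isn't an input here, because it can turn off without the computer going to sleep.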
Get started
Download the desktop app for Mac, Windows, or Linux (beta).