One request, a workflow, or an agent

Test the simplest option first to decide whether your feature on Claude needs a single request, a workflow, or an agent.

10 min · Claude Platform

Say your product gets support tickets, and you want Claude to write a reply to each one. Before you build anything, choose how much to build. A bigger build often gets better results, but it also tends to cost more and keep your customers waiting longer.

You can send a single request, run a workflow of several requests in an order your code sets, or use an agent that picks its own steps. Start with the simplest, and move to the next one only when a test shows the simpler one falls short.

Ask who decides the next step

The three options differ in who decides what happens after Claude answers.

  • With a single request, nothing happens next, and Claude's answer is the result.
  • In a workflow, your code decides. It sends the next request, in an order you wrote ahead of time.
  • With an agent, Claude decides. It chooses each next step and which tools to use.

To choose among the three options, first write down what a good result looks like. For the support tickets, a good reply might be one that answers the customer's question, follows your refund policy, and needs only light edits before it goes out. With that written down, you can test the simplest option against it and see whether it falls short.
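
One way to write it down is as checks your code can run. This is a minimal sketch of those three criteria. The names `Case` and `grade`, the phrase matching, and the 0.9 threshold are all assumptions for illustration, and a person or a model may need to judge the parts that string checks can't.

```python
from dataclasses import dataclass
from difflib import SequenceMatcher

# Assumption: a draft at least 90% similar to the final reply needed "light edits".
LIGHT_EDIT_RATIO = 0.9


@dataclass
class Case:
    """Hypothetical record of what a good reply to one ticket looks like."""
    must_mention: list[str]  # phrases an answer to this ticket should contain
    refund_allowed: bool     # what your refund policy says for this ticket
    sent_reply: str          # the reply a person finally sent


def grade(draft: str, case: Case) -> dict[str, bool]:
    """Return one pass/fail result per criterion."""
    text = draft.lower()
    # Assumption: this phrase is a rough stand-in for "promises a refund".
    promises_refund = "we will refund" in text
    similarity = SequenceMatcher(None, draft, case.sent_reply).ratio()
    return {
        "answers_question": all(p.lower() in text for p in case.must_mention),
        "follows_refund_policy": case.refund_allowed or not promises_refund,
        "needs_light_edits": similarity >= LIGHT_EDIT_RATIO,
    }
```

Keeping one result per criterion, instead of a single score, shows you which part of "good" a reply missed.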

Quick check

You plan a feature that drafts release notes from merged pull requests. You haven't built anything yet. What do you write down before you choose how much to build?

Start with a single request

A single request is one Messages API request, with one answer back. Along with the ticket, it can carry the help articles your code looks up for that ticket and a few past replies you liked, as examples to follow. For many features, a single request built this way is enough.
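
Here is a minimal sketch of how such a request might be put together. The fields `model`, `max_tokens`, `system`, and `messages` are Messages API fields. The `build_request` helper, the prompt wording, the tag names, and the model ID placeholder are assumptions you would replace with your own.

```python
MODEL = "YOUR_MODEL_ID"  # placeholder: set this to the model you use


def build_request(ticket: str, articles: list[str], examples: list[str]) -> dict:
    """Hypothetical helper: pack one ticket and its context into one request."""
    # Tags keep the articles, examples, and ticket apart (tag names are assumed).
    article_text = "\n".join(f"<article>\n{a}\n</article>" for a in articles)
    example_text = "\n".join(f"<example>\n{e}\n</example>" for e in examples)
    system = (
        "Write a reply to the support ticket. Base it on the help articles, "
        "and follow the style of the example replies.\n\n"
        f"{article_text}\n\n{example_text}"
    )
    return {
        "model": MODEL,
        "max_tokens": 1024,  # assumed cap on the length of the reply
        "system": system,
        "messages": [{"role": "user", "content": f"<ticket>\n{ticket}\n</ticket>"}],
    }
```

With the Anthropic Python SDK, you could send it with `client.messages.create(**build_request(ticket, articles, examples))`. Your code does the article lookup before the call, so nothing happens after Claude answers.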

To see whether a single request is enough for your tickets, run it on real tickets from last month. Grade each reply against what you wrote down for a good one. Then read the replies that missed, and look at which kinds of tickets they answered. A test like this, with real inputs and a way to grade what comes back, is called an eval.
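
A small eval can be one loop. In this sketch, `write_reply` stands for your single request and `is_good` for your grading. Both names, and the `text` and `kind` fields on each ticket, are assumptions for illustration.

```python
from collections import Counter
from typing import Callable


def run_eval(
    tickets: list[dict],                   # assumed shape: {"text": ..., "kind": ...}
    write_reply: Callable[[str], str],     # hypothetical: sends the single request
    is_good: Callable[[dict, str], bool],  # hypothetical: grades one reply
) -> dict:
    """Grade a reply for every ticket and group the misses by kind of ticket."""
    if not tickets:
        raise ValueError("an eval needs at least one ticket")
    misses = []
    for ticket in tickets:
        reply = write_reply(ticket["text"])
        if not is_good(ticket, reply):
            # Keep the reply itself so you can read it afterward.
            misses.append({"ticket": ticket, "reply": reply})
    return {
        "pass_rate": (len(tickets) - len(misses)) / len(tickets),
        "misses": misses,
        "misses_by_kind": Counter(m["ticket"]["kind"] for m in misses),
    }
```

The pass rate tells you whether the request falls short, and the misses tell you where.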

If the replies match what you wrote down, ship the single request and stop there. Where they miss, improve the request's instructions, articles, and examples before you move up.

One sign that a single request isn't enough is that a fix for one kind of ticket makes another kind worse. For example, you add your refund rules to the prompt, and the replies to technical questions get worse. When you keep trading one fix for another like this, try a workflow.
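
You can spot this trade by comparing pass rates per kind of ticket before and after a prompt change. This is a minimal sketch. The `compare_runs` helper, the 0.05 margin, and the sample rates are made up for illustration.

```python
def compare_runs(
    before: dict[str, float],
    after: dict[str, float],
    margin: float = 0.05,  # assumption: smaller changes are treated as noise
) -> dict:
    """Hypothetical helper: flag a change that helps one kind and hurts another."""
    better = sorted(k for k in before if after[k] - before[k] > margin)
    worse = sorted(k for k in before if before[k] - after[k] > margin)
    return {"better": better, "worse": worse, "traded": bool(better and worse)}


# Made-up pass rates, before and after adding refund rules to the prompt.
before = {"refund": 0.6, "technical": 0.9, "general": 0.8}
after = {"refund": 0.9, "technical": 0.7, "general": 0.8}
print(compare_runs(before, after))
# {'better': ['refund'], 'worse': ['technical'], 'traded': True}
```

An overall pass rate can hide this pattern, because a gain in one kind of ticket can cancel a loss in another.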

Quick check

A single request drafts release notes from merged pull requests. You run it on last month's releases and grade each note. What result tells you to try a workflow?

Move to a workflow when you can list the steps

Once a single request falls short, choose a workflow if you can write the steps down before the first ticket arrives. A workflow fits a task that splits cleanly into fixed steps.

A workflow for the support tickets could run in two steps:

  1. A first request sorts the ticket into one of three kinds: refund, technical question, or general question.
  2. Your code sends the ticket in a second request, with the prompt and help articles for that kind of ticket.

Each kind of ticket now has its own prompt, so a change to the refund prompt doesn't touch the technical replies.

Splitting a task into requests also lets you see what comes out between steps. Each step is its own request, so you can log it, grade it, and check it before the next one runs. For example, your code can check that the first request returned one of the three kinds, and send any other answer to a person.
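
The two steps and the check between them might look like this minimal sketch. Here `send` stands for one request to Claude and `find_articles` for your article lookup. Those names, the kind labels, and the prompt wording are assumptions.

```python
import logging
from typing import Callable

log = logging.getLogger("tickets")

# Assumed prompt wording: one prompt for sorting, and one per kind of ticket.
SORT_PROMPT = "Sort this ticket. Answer with one word: refund, technical, or general."
PROMPTS = {
    "refund": "Reply to this refund ticket. Follow the refund policy.",
    "technical": "Reply to this technical question with clear steps.",
    "general": "Reply to this general question.",
}


def handle_ticket(
    ticket: str,
    send: Callable[[str, str], str],                 # hypothetical: (prompt, ticket) -> text
    find_articles: Callable[[str, str], list[str]],  # hypothetical: (kind, ticket) -> articles
) -> dict:
    # Step 1: the first request sorts the ticket.
    kind = send(SORT_PROMPT, ticket).strip().lower()
    log.info("sorted ticket as %r", kind)

    # Check between steps: any answer outside the three kinds goes to a person.
    if kind not in PROMPTS:
        return {"route": "person", "kind": kind, "reply": None}

    # Step 2: the second request uses the prompt and articles for that kind.
    prompt = "\n\n".join([PROMPTS[kind], *find_articles(kind, ticket)])
    return {"route": "customer", "kind": kind, "reply": send(prompt, ticket)}
```

The order of the steps is fixed in `handle_ticket`. Claude's first answer picks a branch, but only among branches your code already lists.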

This workflow makes your customers wait longer, because the second request can't start until the first one finishes. You accept that wait to get more accurate replies, and your test has to show that you get them.
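
As a rough sketch, the waits add up because the requests run one after the other. The symbols are assumptions for illustration: t_sort and t_reply are the times for the two kinds of request, the reply is assumed to take about as long in either build, and the time your own code takes is ignored.

```latex
T_{\text{single}} \approx t_{\text{reply}}, \qquad
T_{\text{workflow}} \approx t_{\text{sort}} + t_{\text{reply}}, \qquad
T_{\text{workflow}} - T_{\text{single}} \approx t_{\text{sort}}
```

Under these assumptions, the extra wait is about the time of the sorting request.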

A workflow no longer fits when you can't write the steps down ahead of time. For example, a reply might need Claude to look up the customer's order, and what Claude checks next depends on what it finds there.

Move to an agent only when you can't list the steps

Choose an agent only for an open-ended task, where Claude has to pick each next step with the tools you give it. Open-ended means it's hard or impossible to predict how many steps the task needs, and you can't write the steps down ahead of time.

For example, a customer writes that their parcel never arrived. Claude looks up their order history first and finds that the parcel went to an old address. So Claude reads your policy articles on wrong addresses next. Then it issues a refund or updates the ticket.
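
In code, an agent is a loop in which Claude names the next step. This minimal sketch uses a simplified step format of its own, not the Messages API tool use format. `choose_step` stands for a request to Claude, and the tool names, the step limit, and the scripted stand-in are all assumptions.

```python
from typing import Callable


def run_agent(
    ticket: str,
    choose_step: Callable[[list], dict],  # hypothetical: asks Claude what to do next
    tools: dict[str, Callable[..., str]],
    max_steps: int = 10,                  # assumed limit so the loop always ends
) -> dict:
    history = [("ticket", ticket)]
    for _ in range(max_steps):
        step = choose_step(history)
        if step["type"] == "done":
            return {"status": "done", "reply": step["reply"], "history": history}
        tool = tools.get(step["tool"])
        # Record the result, or the unknown name, so the next choice can use it.
        result = tool(**step["args"]) if tool else "error: unknown tool"
        history.append((step["tool"], result))
    return {"status": "needs_person", "reply": None, "history": history}


# Hypothetical tools with fixed answers.
TOOLS = {
    "look_up_orders": lambda customer: "parcel went to an old address",
    "read_policy": lambda topic: f"policy text about {topic}",
}


def scripted_claude(history: list) -> dict:
    """Stand-in for Claude: picks the next step from the last result."""
    source, content = history[-1]
    if source == "ticket":
        return {"type": "tool", "tool": "look_up_orders", "args": {"customer": "c1"}}
    if source == "look_up_orders" and "old address" in content:
        return {"type": "tool", "tool": "read_policy", "args": {"topic": "wrong addresses"}}
    return {"type": "done", "reply": "We found the problem with your parcel."}


outcome = run_agent("My parcel never arrived", scripted_claude, TOOLS)
print([source for source, _ in outcome["history"]])
# ['ticket', 'look_up_orders', 'read_policy']
```

Nothing in `run_agent` says which tool comes first or how many run. Your code supplies only the tools and the limit.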

An agent costs more, and its mistakes can build on each other. The freedom to choose that makes an agent useful also makes it harder to test. It may run for many steps, so you have to be able to trust its decisions along the way.
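
A rough model shows why more steps raise the risk. It assumes each of n steps is right with the same probability p, independently of the others, and that no wrong step gets corrected. The value p = 0.95 is made up for illustration.

```latex
P(\text{all } n \text{ steps right}) = p^{\,n}, \qquad
0.95^{2} \approx 0.90, \qquad
0.95^{10} \approx 0.60
```

Real steps aren't independent, and an agent can sometimes catch its own mistakes, so treat this as a direction and not a forecast.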

Before you choose an agent, answer these questions about the task:

  • Is a better result worth the higher cost and the longer wait?
  • Does Claude do this kind of task well?
  • Can a wrong step be caught and recovered from, with tests, a review, or a rollback?

If the answer to any of them is no, stay with a workflow or a single request. For the support tickets, that means you keep the workflow for the kinds of tickets whose steps you can list, and send the rest to a person.

An agent fits only the tickets where the order of lookups and refunds changes from ticket to ticket. If a person approves each refund, a wrong step gets caught before any money goes out, so the answer to the third question is yes.
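
One way to set up that approval is to give the agent a tool that can only request a refund. This is a minimal in-memory sketch. `RefundQueue`, its methods, and `pay_out` are hypothetical names, and a real version would likely store pending requests in a database.

```python
from typing import Callable


class RefundQueue:
    """Hypothetical gate: the agent requests refunds, and a person releases them."""

    def __init__(self, pay_out: Callable[[str, int], None]):
        self._pay_out = pay_out  # hypothetical: the call that moves the money
        self._next_id = 1
        self.pending: dict[int, tuple[str, int]] = {}

    def request_refund(self, order_id: str, amount_cents: int) -> str:
        """The tool the agent gets. It records the request and pays nothing."""
        request_id = self._next_id
        self._next_id += 1
        self.pending[request_id] = (order_id, amount_cents)
        return f"refund request {request_id} is waiting for approval"

    def review(self, request_id: int, approved: bool) -> None:
        """Called by a person, never exposed to the agent."""
        # pop() removes the request, so it can't be reviewed or paid twice.
        order_id, amount_cents = self.pending.pop(request_id)
        if approved:
            self._pay_out(order_id, amount_cents)
```

Because the agent has no tool that pays out, the approval is enforced by your code and doesn't depend on the prompt.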

Quick check

Your release-notes workflow handles routine releases, but some need steps you can't list ahead of time. An agent would publish straight to customers, with no review and no way to pull a note back. What do you do for those releases?

Try it on a few feature ideas

Take a few feature ideas and try each one against the three options to see which option fits.
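
This minimal sketch puts the lesson's questions in order, so you can run an idea through them. The `Idea` fields, the `choose_build` helper, and the yes or no answers for the sample ideas are assumptions. Your own answers should come from your tests.

```python
from dataclasses import dataclass


@dataclass
class Idea:
    """Hypothetical summary of what you know about one feature idea."""
    single_request_passes: bool     # your eval shows one request is enough
    steps_listable: bool            # you can write the steps down ahead of time
    worth_cost_and_wait: bool = False
    claude_does_it_well: bool = False
    wrong_step_recoverable: bool = False


def choose_build(idea: Idea) -> str:
    """Return the simplest option that fits, checking from the simplest up."""
    if idea.single_request_passes:
        return "single request"
    if idea.steps_listable:
        return "workflow"
    # An agent needs a yes to all three questions.
    if idea.worth_cost_and_wait and idea.claude_does_it_well and idea.wrong_step_recoverable:
        return "agent"
    return "keep the simpler build and send these cases to a person"


# Made-up answers for three sample ideas.
ideas = {
    "replies that pass the eval": Idea(True, True),
    "tickets sorted by kind": Idea(False, True),
    "lost parcels with refund review": Idea(False, False, True, True, True),
}
for name, idea in ideas.items():
    print(f"{name}: {choose_build(idea)}")
```

Change one answer at a time to see which question moves an idea up or holds it back.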

Where to go next

Before you build any feature on Claude, write down what a good result looks like, start with a single request, and move up only when a test shows it falls short. Make the same choice now for the feature you're planning. To check your choice, name who decides the next step in your feature and the test result that would move you up.

The test that tells you when to move up is an eval. Next, take Introduction to evals to build a small eval on your own data.

Two more pages help once you've chosen. If your feature gives Claude tools, Tool use with the Messages API shows how to make tool use reliable, responsive, and cheaper to run. If you choose an agent, What are managed agents? covers a managed environment that runs the agent and its tools, so you don't build that part yourself.