How context affects Claude's performance and cost

Everything Claude knows about the world was either baked into the model during training or is part of the current context. Learn where Claude's answers come from, where you might be using more tokens than expected, and how to be intentional about the tradeoff between cost and quality.

20 min

Many people use AI chat as an alternative to search. To do this safely, it's important to understand where large language models (LLMs) get their information. When an LLM produces incorrect information, it's usually a side effect of missing, incorrect, or low-quality context.

If you don't know why that happens, it's easy to feel that the model is attempting to deceive you by making up information. But once you understand where a model's knowledge comes from, you can more clearly anticipate where it might make a mistake. You can also see where your tokens are going, and decide when more context is worth paying for.

Where answers come from

This one's a warm-up, so just take a guess.

Quick check

When an AI chat model answers your question, where does the answer come from?

There are three possible sources, and all three come into play. The lesson goes through them in this order: knowledge from training, whatever you put into the conversation, and what the model looks up on its own.

Parametric memory

Models sometimes just... know things. That built-in knowledge is called parametric memory, because it's baked into the model's weights, or parameters.

Nobody set out to build an encyclopedia. The facts that LLMs can recite from memory emerged as a side effect of learning to predict text.
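
A tiny word-counting model (a trigram model) can show the idea in miniature. It's far simpler than a neural network and isn't how Claude works, but it too picks up facts just by learning which word comes next. The training text and function names are made up for illustration.

```python
from collections import Counter, defaultdict

# Hypothetical training text, invented for this example.
TRAINING_TEXT = (
    "the capital of france is paris . "
    "the capital of france is paris . "
    "the capital of japan is tokyo ."
)


def train(text):
    """Count which word follows each pair of words."""
    words = text.split()
    counts = defaultdict(Counter)
    for first, second, following in zip(words, words[1:], words[2:]):
        counts[(first, second)][following] += 1
    return counts


def predict_next(counts, prompt):
    """Return the word most often seen after the prompt's last two words."""
    first, second = prompt.split()[-2:]
    return counts[(first, second)].most_common(1)[0][0]


# The counts stand in for a real model's weights (a loose analogy).
weights = train(TRAINING_TEXT)
print(predict_next(weights, "the capital of france is"))  # paris
print(predict_next(weights, "the capital of japan is"))   # tokyo
```

Nothing in the code stores a table of capitals. The facts live only in the prediction statistics.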

Where parametric memory runs out

Parametric memory is better at some things than others: it tends to be more reliable on widely discussed facts than on obscure or recent ones. Below are sentences a model is in the process of writing by predicting the most likely next word. Click to reveal the next couple of words in each sentence, and then decide for yourself whether the model produced correct information.
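
A next-word predictor always produces something, even when it never saw the fact. Here's a rough sketch using a backoff n-gram model, a toy stand-in rather than how Claude actually predicts text. The training text and function name are hypothetical.

```python
from collections import Counter

# Hypothetical training text: it never mentions Peru.
TRAINING_WORDS = (
    "the capital of france is paris . "
    "the capital of france is paris . "
    "the capital of japan is tokyo ."
).split()


def predict_next(words, prompt):
    """Match the last two prompt words, then back off to the last one."""
    context = prompt.split()
    for n in (2, 1):
        tail = context[-n:]
        followers = Counter(
            words[i + n]
            for i in range(len(words) - n)
            if words[i:i + n] == tail
        )
        if followers:
            return followers.most_common(1)[0][0]
    # Nothing matched: fall back to the most common word overall.
    return Counter(words).most_common(1)[0][0]


print(predict_next(TRAINING_WORDS, "the capital of japan is"))  # tokyo
print(predict_next(TRAINING_WORDS, "the capital of peru is"))   # paris
```

The second answer is wrong but arrives just as smoothly as the first. The model isn't lying; it's returning the most likely word given what it saw.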

Adding context

Take a look at a question Claude can't answer from training alone.

In this widget, if we tweak our question by providing additional context, the task gets noticeably easier for the model.
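
Mechanically, adding context just means putting more text in the request. This minimal sketch compares the same question with and without supporting notes. The question, the notes, the prompt layout, and counting words as a proxy for tokens are all assumptions.

```python
def build_prompt(question, context=None):
    """Hypothetical helper: place optional context ahead of the question."""
    if not context:
        return question
    return f"Context:\n{context}\n\nQuestion: {question}"


# Invented example: training can't tell a model about your team's schedule.
question = "What time does my team's standup start?"
notes = "Team standup moved to 9:30 on weekdays."

bare = build_prompt(question)
grounded = build_prompt(question, notes)

# Only the second prompt contains the answer...
print("9:30" in bare, "9:30" in grounded)  # False True

# ...and it's longer (word count is a rough stand-in for token count).
print(len(bare.split()), len(grounded.split()))  # 7 16
```

The task shifts from recalling a fact to reading one, and you pay for that shift in extra tokens.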

The context window

A language model's context has a maximum size. At the time of writing, current flagship Claude models can hold up to a million tokens.

That's about three copies of Moby-Dick. So how does anyone ever run out of room?
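
Some back-of-the-envelope arithmetic makes the puzzle concrete. The novel's word count and the size of a typical chat are rough assumptions; real token counts depend on the tokenizer and the text.

```python
WINDOW_TOKENS = 1_000_000   # the million-token window described above
MOBY_DICK_WORDS = 210_000   # assumption: approximate length of the novel
TOKENS_PER_WORD = 1.8       # 1M tokens is roughly 555k words on the current tokenizer

novel_tokens = round(MOBY_DICK_WORDS * TOKENS_PER_WORD)
copies = WINDOW_TOKENS / novel_tokens
print(f"{copies:.1f} copies fit")  # 2.6 copies fit

# Assumption: a long chat where you type 50 messages of 40 words each.
typed_tokens = round(50 * 40 * TOKENS_PER_WORD)
print(f"{typed_tokens / WINDOW_TOKENS:.2%} of the window")  # 0.36% of the window
```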

In the early days of AI chat, hitting the limit meant starting over. You may have reached this limit yourself with a chat interface in 2024 or 2025. And yet when it happened, you'd written way less than a novel or three; most of us just aren't that chatty. So where did all those tokens go? Let's explore.

Filling the window

Drive a normal chat interaction and watch your context window fill. To keep this example digestible, we'll imagine a model with a much smaller context window of only 1,000 tokens.
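
The same experiment can be sketched in code. It uses the imaginary 1,000-token window, and the message sizes are invented for illustration. It tracks two numbers: how full the window gets, and how many input tokens are sent in total, since each turn re-sends everything so far.

```python
WINDOW = 1_000      # the imaginary small window
PREPENDED = 150     # assumption: text added before your first message
USER_MESSAGE = 30   # assumption: tokens you type per turn
REPLY = 220         # assumption: tokens in each reply

context = PREPENDED
typed = 0
input_sent = 0
turns = 0

# Keep chatting while another full turn still fits in the window.
while context + USER_MESSAGE + REPLY <= WINDOW:
    context += USER_MESSAGE
    typed += USER_MESSAGE
    input_sent += context  # the whole context so far goes out as input
    context += REPLY       # the reply becomes part of the context too
    turns += 1

print(turns, context)     # 3 900
print(typed, input_sent)  # 90 1290
```

Under these numbers you typed 90 tokens, but the window holds 900 and 1,290 input tokens were sent. The sketch counts tokens only; it ignores pricing details such as caching.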

Compaction

When the context window nears its limit, the app asks Claude to summarize the whole conversation so far, and then that summary replaces the context that was there before.

Compaction allows you to continue your conversation instead of starting a new one. Here's how it works:

  1. First, the app notices. Instead of sending a request that might overload the context window, the app withholds your next turn and initiates compaction.
  2. Next, Claude summarizes. The conversation so far is passed to Claude with a prompt like "attached is a conversation between a human and a model. Please produce a summary of everything that has happened so far."
  3. Finally, the conversation continues from that summary. The summary replaces the conversation history, and then your withheld query from step 1 is passed to Claude for a response.
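
The three steps above can be sketched as follows. This isn't any product's implementation: the threshold, the word-based token count, and the call_model stub (which "summarizes" by truncating each message) are all hypothetical stand-ins.

```python
COMPACT_AT = 25  # assumption: set below the real limit to leave headroom
SUMMARY_PROMPT = (
    "attached is a conversation between a human and a model. "
    "Please produce a summary of everything that has happened so far."
)


def count_tokens(messages):
    """Assumption: treat each word as one token."""
    return sum(len(message.split()) for message in messages)


def call_model(messages):
    """Hypothetical stub standing in for a real model call."""
    if messages[0] == SUMMARY_PROMPT:
        # Fake summary: keep only the first seven words of each message.
        parts = (" ".join(m.split()[:7]) for m in messages[1:])
        return "Summary: " + " / ".join(parts)
    return "Here are a few options."


def send(history, user_message):
    # Step 1: notice the overflow risk and hold back the new message.
    if history and count_tokens(history + [user_message]) > COMPACT_AT:
        # Step 2: ask for a summary of the conversation so far.
        summary = call_model([SUMMARY_PROMPT] + history)
        # Step 3: the summary replaces the history.
        history = [summary]
    history = history + [user_message]
    return history + [call_model(history)]


history = [
    "I am planning a trip to Lisbon in May with two friends",
    "May is a good month to visit, with mild weather",
]
history = send(history, "Which neighborhoods should we look at for a hotel?")
print("Lisbon" in history[0], "two friends" in history[0])  # True False
```

The destination survives but the group size doesn't. A real summary is much smarter than truncation, yet any summary can drop details.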

Written memory

Memory is how a hard-limited window can feel infinite: Claude writes notes in one conversation, and those notes are added back in at the start of the next.

Think of memory as Claude writing things down, Memento style, and reading them back later: Claude starts each conversation with no recollection of the last one, but it can look through the memory files it previously wrote for itself. We'll call this written memory so it doesn't get mixed up with parametric memory.

Compaction is how Claude can continue a single conversation beyond the context limit. Written memory is how Claude keeps important details in context across multiple conversations.

Read the sketch left to right. On Tuesday you state a preference and Claude visibly writes it down. Then, on Thursday, in a fresh conversation, Claude hasn't been told the preference again. But the memory note is quietly inserted into context before your first message. This process enables Claude to remember your preferences over time based on the direct feedback you share.

The memory note makes it into future conversations, even in a brand-new session without Tuesday's full context.
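
Here's a minimal sketch of the Tuesday-to-Thursday handoff, assuming memory is a plain text file. The file name, helper names, note format, and messages are hypothetical, not how any Claude product stores memory.

```python
import tempfile
from pathlib import Path


def save_note(path, note):
    """Hypothetical helper: append one note to the memory file."""
    with path.open("a", encoding="utf-8") as file:
        file.write(note + "\n")


def start_conversation(path, first_message):
    """Build a fresh context, inserting saved notes before the first message."""
    context = []
    if path.exists():
        context.append("Memory:\n" + path.read_text(encoding="utf-8").strip())
    context.append(first_message)
    return context


with tempfile.TemporaryDirectory() as folder:
    memory_file = Path(folder) / "memory.txt"  # assumed file name

    # Tuesday: no notes exist yet, then a preference gets written down.
    tuesday = start_conversation(memory_file, "Please use metric units.")
    save_note(memory_file, "User prefers metric units.")

    # Thursday: a new context that shares nothing with Tuesday but the file.
    thursday = start_conversation(memory_file, "How far is a marathon?")

print(thursday)
# ['Memory:\nUser prefers metric units.', 'How far is a marathon?']
```

Only the note crosses over, and it takes up room in Thursday's window like any other context.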

Different Claude products implement memory differently. Claude Code reads CLAUDE.md files throughout a codebase, whereas claude.ai keeps memory in its settings. But even if the location is different, the process is the same: Claude writes important information down, and then a later instance of Claude reads it back at the start of the next conversation.

A week of memory

Five days with the same assistant. Notice what it writes down, and compare that to what it looks up fresh.

Prepended context

Zooming out, a whole lot is added to the context before Claude sees your first token. The widget below shows what prepended context might be added to a conversation with Claude in a tool like Cowork. The exact contents vary from product to product.
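
To get a feel for the proportions, here's a rough tally of a first request. The categories and token counts are invented for illustration and don't describe Cowork or any other product.

```python
# Hypothetical categories and sizes, in tokens.
prepended = {
    "system prompt": 3_000,
    "tool definitions": 5_000,
    "memory notes": 500,
    "project files": 1_500,
}
first_message = 20  # assumption: a one-sentence request

total = sum(prepended.values()) + first_message
print(total)                           # 10020
print(f"{first_message / total:.1%}")  # 0.2%
```

With numbers like these, almost everything Claude reads on the first turn was written by someone other than you.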

Agentic context

Now that you know how much context augments Claude's capabilities, let's look at agentic context: context that Claude decides to gather for itself before answering. You saw this happen in the earlier example about tomato plants, where Claude used a search tool rather than answering from parametric memory or the context it already had.

In the following widget, imagine you're Claude. The sidebar displays some info that was quietly inserted into context before the user's message. For each prompt, decide whether to answer from what you already know, or reach outside yourself for more context.

Claude makes this same decision on every turn, and how readily it reaches for more context depends partly on the effort setting. At higher effort, Claude is more likely to search, read, and check before answering, which usually means a better answer and a fuller context window. At lower effort, Claude is more likely to answer directly. Learn how to choose an effort level in Cowork and Chat or in Claude Code.
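
One loose way to picture the tradeoff is a loop that keeps searching until it clears a confidence bar. This is only an analogy: the confidence score, the thresholds, and the token costs are all invented, not how the effort setting is implemented.

```python
# All values below are hypothetical.
CONFIDENCE_NEEDED = {"low": 40, "high": 90}  # percent, per effort level
GAIN_PER_SEARCH = 25                         # confidence added by one search
TOKENS_PER_SEARCH = 2_000                    # results added to the context
MAX_SEARCHES = 5                             # stop eventually, no matter what


def gather_context(confidence, effort, context_tokens):
    """Search until confident enough; return (searches, context size)."""
    searches = 0
    while confidence < CONFIDENCE_NEEDED[effort] and searches < MAX_SEARCHES:
        context_tokens += TOKENS_PER_SEARCH
        confidence += GAIN_PER_SEARCH
        searches += 1
    return searches, context_tokens


# Same question, same starting point, different effort.
print(gather_context(50, "low", 500))   # (0, 500)
print(gather_context(50, "high", 500))  # (2, 4500)
```

The window's maximum size is the same in both cases. What changes is how much of it gets filled.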

Tracing context

Take this example reply from Claude in Cowork. Each highlighted section was influenced by some of the prepended context. Click a section and identify where you think it came from.

What you can do now

  • You can name the difference between what's in the weights (parametric memory) and what's in the window (context).
  • You know the window has a ceiling, and that you're not the only author filling it.
  • You know that every turn re-sends the whole window, and you can be intentional about when to start a new session.
  • You understand that compaction is a summarization technique that can make the window feel infinite, but may drop details.
  • You can explain how written memory survives between sessions.
  • You can look at a Claude reply and make some guesses about how the prepended context may have shaped it.
