Prompting strategies for financial analysis

Learn how to write effective prompts for Claude's financial analysis capabilities, with a focus on clarity, specificity, and data management.

15 min · Claude

Effective prompting helps you use Claude's financial analysis capabilities efficiently and accurately. This guide covers strategies for writing clear, specific prompts that produce the results you need and avoid incomplete or overwhelming outputs.

Discovering What Data Claude Can Access

Before starting any financial analysis, find out which data sources Claude has available. Each integration provides different data: Daloopa focuses on SEC filings and fundamentals, while Kensho offers comprehensive S&P Global market data and business relationships. Knowing what's accessible saves you from requesting data Claude can't retrieve.

Start your analysis sessions by confirming data availability:

  • "What S&P Global financial data can you access through Kensho?"

  • "Can you retrieve segment data through Daloopa?"

The answers tell you which analyses are feasible and which integration to name in your prompt for each type of analysis.

Core Prompting Principles

Be Specific and Clear

Claude can access large amounts of financial data through multiple sources. Without specific instructions, you may receive more data than you need or miss critical metrics. A precise request returns what your analysis requires, which saves time and improves accuracy.

Consider these contrasting examples:

Bad prompt

Claude, please analyze Microsoft

This vague request could trigger retrieval of hundreds of data points across multiple years, making it difficult to identify relevant insights. Claude won't know whether you want valuation metrics, operational performance, or competitive positioning.

Good prompt

Using Daloopa, retrieve Microsoft's (MSFT) revenue, operating margin, and free cash flow for Q1 2023 through Q4 2024, then calculate year-over-year growth rates

This request identifies the data source, company ticker, exact metrics, time period, and desired calculation, so Claude knows what to retrieve and how to process it. Include company tickers, exact metric names, specific time periods, and the desired output format in your own prompts.
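If you assemble prompts in a script, one way to enforce this checklist is to make each element a required field. The sketch below does that; `DataRequest`, `build_prompt`, and the field names are hypothetical and not part of any Claude or Daloopa API.

```python
from dataclasses import dataclass


@dataclass(frozen=True)
class DataRequest:
    """Hypothetical container for the elements a specific prompt should name."""
    source: str
    company: str
    ticker: str
    metrics: tuple[str, ...]
    period: str
    calculation: str
    output_format: str


def build_prompt(req: DataRequest) -> str:
    # Reject the request if any element was left empty.
    missing = [name for name, value in vars(req).items() if not value]
    if missing:
        raise ValueError(f"underspecified request, missing: {', '.join(missing)}")
    return (
        f"Using {req.source}, retrieve {req.company}'s ({req.ticker}) "
        f"{', '.join(req.metrics)} for {req.period}, "
        f"then {req.calculation}. Present the results as a {req.output_format}."
    )


msft = DataRequest(
    source="Daloopa",
    company="Microsoft",
    ticker="MSFT",
    metrics=("revenue", "operating margin", "free cash flow"),
    period="Q1 2023 through Q4 2024",
    calculation="calculate year-over-year growth rates",
    output_format="table",  # assumption: the example prompt names no format
)
print(build_prompt(msft))
```

A request like "analyze Microsoft" can't be built this way, because the empty fields raise an error before any prompt is produced.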

Request Only Relevant Information

Financial integrations can pull datasets covering hundreds of metrics across many years. Requesting everything wastes time, adds processing complexity, and buries the figures that matter for your analysis. Targeted requests produce cleaner, more actionable results.

Bad prompt

Pull all financial data for Tesla, Ford, and GM

This request could return thousands of data points, many of them irrelevant, making a focused analysis difficult.

Good prompt

For Tesla (TSLA), Ford (F), and General Motors (GM), retrieve only automotive revenue and gross margins for the last 4 quarters to compare operational efficiency

This request retrieves only the metrics needed for an operational comparison. Decide on your analytical objective first, then ask for only the data that directly supports it. The output will be more manageable and the insights clearer.
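The objective-first habit can be sketched as a lookup from objective to metrics, so the metric list follows from the question being asked. The names `METRICS_BY_OBJECTIVE` and `focused_prompt` are hypothetical, and the "cash generation" entry is an assumption added for contrast.

```python
# Hypothetical mapping from analytical objective to the metrics that support it.
METRICS_BY_OBJECTIVE = {
    "operational efficiency": ["automotive revenue", "gross margins"],
    "cash generation": ["operating cash flow", "free cash flow"],  # assumed example
}


def focused_prompt(objective: str, tickers: list[str], quarters: int) -> str:
    # An objective with no entry raises KeyError, forcing you to choose metrics first.
    metrics = METRICS_BY_OBJECTIVE[objective]
    return (
        f"For {', '.join(tickers)}, retrieve only {' and '.join(metrics)} "
        f"for the last {quarters} quarters to compare {objective}"
    )


print(focused_prompt("operational efficiency", ["TSLA", "F", "GM"], 4))
```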

Control Data Volume

Large data requests slow down analysis and can produce outputs too long to interpret. Limiting scope lets Claude process requests efficiently and present results in a digestible format, especially when you work with multiple companies or long time periods.

Bad prompt

Get all available historical data for the entire S&P 500

This request is likely to fail or produce unusable results due to the sheer volume of data involved.

Good prompt

Retrieve the last 8 quarters of revenue and EBITDA margin for these 5 software companies: CRM, NOW, WDAY, TEAM, and ZM

This request covers a specific peer group, defined metrics, and a reasonable time frame. As a general guideline, limit detailed analysis to 3-5 companies per request, ask for specific line items rather than entire financial statements, and choose date ranges that match your analytical needs instead of all available history.
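A rough way to gauge scope is to multiply companies by metrics by periods. The sketch below compares the two prompts on that basis; the function names are hypothetical, and the 100 metrics and 40 quarters used for the S&P 500 request are assumed figures for illustration only.

```python
def data_points(companies: int, metrics: int, periods: int) -> int:
    """Rough size of a request: one value per company, metric, and period."""
    return companies * metrics * periods


def within_guideline(companies: int, max_companies: int = 5) -> bool:
    # The default of 5 is the upper end of the 3-5 company guideline.
    return companies <= max_companies


# Good prompt: 5 companies, 2 metrics (revenue, EBITDA margin), 8 quarters.
print(data_points(5, 2, 8), within_guideline(5))          # 80 True

# Bad prompt: about 500 companies; 100 metrics and 40 quarters are assumptions.
print(data_points(500, 100, 40), within_guideline(500))   # 2000000 False
```

Because the three factors multiply, halving any one of them halves the whole request.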

Structuring Complex Analyses

Request Analysis Plans First

Complex financial analyses involve multiple steps, data sources, and assumptions. Having Claude outline its approach first lets you catch problems before any calculations run. This is especially valuable for valuations, modeling, and multi-company comparisons, where methodology choices significantly affect results. A plan also confirms that Claude's intended approach matches your expectations.

Bad prompt

Do a complete valuation analysis of Netflix

This open-ended request leaves too many decisions to Claude, potentially resulting in an analysis that doesn't match your requirements or uses inappropriate assumptions.

Good prompt

Create a plan for valuing Netflix (NFLX) using DCF methodology. List the data you'll need, calculations you'll perform, and assumptions you'll make. Let me review before you proceed.

This prompt shows you the methodology before execution begins. You can review the data sources Claude intends to use, verify that key assumptions are reasonable, spot missing components, and adjust the approach before detailed calculations start. The review often catches issues that would be costly to fix once the analysis is complete.
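To see why the assumptions deserve review, consider how much one input moves a DCF result. This is a minimal sketch, assuming annual end-of-year cash flows and a constant-growth (Gordon growth) terminal value; `dcf_value` is hypothetical, and the numbers are placeholders rather than Netflix figures.

```python
def dcf_value(cash_flows: list[float], discount_rate: float, terminal_growth: float) -> float:
    """Present value of forecast cash flows plus a constant-growth terminal value."""
    if discount_rate <= terminal_growth:
        raise ValueError("discount rate must exceed terminal growth")
    # Assumption: each cash flow arrives at the end of its year.
    forecast_pv = sum(
        cf / (1 + discount_rate) ** year
        for year, cf in enumerate(cash_flows, start=1)
    )
    # Terminal value at the end of the forecast, discounted back to today.
    terminal = cash_flows[-1] * (1 + terminal_growth) / (discount_rate - terminal_growth)
    return forecast_pv + terminal / (1 + discount_rate) ** len(cash_flows)


flows = [100.0] * 5  # placeholder cash flows, not company data
print(f"{dcf_value(flows, 0.10, 0.0):.2f}")  # 1000.00
print(f"{dcf_value(flows, 0.08, 0.0):.2f}")  # 1250.00
```

With identical cash flows, lowering the discount rate from 10% to 8% raises the value by 25%, which is the kind of choice worth agreeing on at the planning stage.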

Use Step-by-Step Approaches

Breaking a complex analysis into discrete steps makes Claude's process visible and leaves room for course correction. You can verify data, check calculations, and adjust methodology between steps instead of discovering issues only in the final results. This matters most when you work with multiple data sources or when calculations build on one another.

Bad prompt

Compare these 5 companies and tell me which is best

This request produces a black-box answer whose underlying data and logic you can't verify.

Good prompt

Let's analyze these companies step by step. First, pull their P/E ratios. Show me the results before proceeding to the next metric.

Working incrementally lets you catch errors early, adjust the analysis based on initial findings, follow Claude's reasoning at each stage, and verify data before it feeds into calculations. Each step becomes a checkpoint for confirming the analysis is still on track.
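The checkpoint pattern can be sketched as a loop that stops at the first result you don't approve. Here `ask` and `approve` are hypothetical stand-ins for sending a prompt and reviewing the reply; the canned replies and the steps after P/E are assumptions, and no real API is called.

```python
from typing import Callable


def run_steps(
    steps: list[str],
    ask: Callable[[str], str],            # hypothetical: sends a prompt, returns the reply
    approve: Callable[[str, str], bool],  # hypothetical: your review of each reply
) -> list[tuple[str, str]]:
    accepted = []
    for step in steps:
        result = ask(step)
        if not approve(step, result):
            break  # later steps never run on top of a rejected result
        accepted.append((step, result))
    return accepted


# Canned replies stand in for Claude's responses (assumed for illustration).
replies = {
    "Pull P/E ratios": "5 of 5 companies returned",
    "Pull revenue growth": "missing data for 1 company",
    "Rank the companies": "ranking complete",
}
done = run_steps(
    list(replies),
    ask=lambda step: replies[step],
    approve=lambda step, result: "missing" not in result,
)
print([step for step, _ in done])  # ['Pull P/E ratios']
```

The ranking step is never requested, so the data gap is fixed before it can distort the conclusion.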

Build Incrementally

Retrieve the data before you ask for analysis so you can confirm it is accurate and complete. This avoids running calculations on incomplete data, exposes gaps before they affect conclusions, and lets you adapt the analysis to what is actually available.

A typical incremental workflow might look like this:

First, retrieve Amazon's segment revenue for the last 8 quarters and show me what's available

Now calculate the growth rate for AWS specifically

Finally, compare AWS growth to Azure's growth over the same period

Each step builds on the previous one, so the foundation is in place before you proceed. This method is particularly useful for unfamiliar companies or sectors, where you may not know what data is available until you start.
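The three steps can be mirrored in a short script for spot-checking Claude's numbers. This sketch assumes "growth rate" means year-over-year growth; the function names are hypothetical, and all values are placeholders rather than AWS or Azure figures.

```python
Quarter = tuple[int, int]  # (year, quarter number)


def missing_quarters(series: dict[Quarter, float], expected: list[Quarter]) -> list[Quarter]:
    """Step 1: report the expected quarters that were not retrieved."""
    return [q for q in expected if q not in series]


def yoy_growth(series: dict[Quarter, float]) -> dict[Quarter, float]:
    """Step 2: growth versus the same quarter one year earlier (assumed definition)."""
    return {
        (year, q): value / series[(year - 1, q)] - 1
        for (year, q), value in series.items()
        if (year - 1, q) in series
    }


def growth_gap(a: dict[Quarter, float], b: dict[Quarter, float]) -> dict[Quarter, float]:
    """Step 3: difference in growth for quarters present in both series."""
    return {q: a[q] - b[q] for q in sorted(a.keys() & b.keys())}


expected = [(year, q) for year in (2023, 2024) for q in (1, 2, 3, 4)]
# Placeholder revenue and peer growth rates, not reported data.
segment = dict(zip(expected, [100, 100, 100, 100, 110, 120, 130, 140]))
peer_growth = {(2024, 1): 0.15, (2024, 2): 0.15, (2024, 3): 0.15, (2024, 4): 0.15}

if not missing_quarters(segment, expected):
    for quarter, gap in growth_gap(yoy_growth(segment), peer_growth).items():
        print(quarter, f"{gap:+.0%}")
```

Eight quarters of revenue yield only four year-over-year rates, since the first four quarters have no prior-year comparison. Amazon's fiscal year ends in December and Microsoft's ends in June, so it also helps to state whether you mean calendar or fiscal quarters.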

Common Issues and Solutions

Data Availability Challenges

Issue: Requesting data that doesn't exist or isn't available through current integrations can derail your analysis.

Solution: Start by asking what's available. For example: "What operational metrics does Daloopa have for Spotify?" This preliminary check prevents building analyses around unavailable data.

Companies report different metrics, and historical coverage may be incomplete. Confirming availability upfront saves time and lets you fit your approach to the data you can actually access.
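Once Claude lists what is available, the check reduces to comparing two lists. A minimal sketch follows; `split_by_availability` is hypothetical, and both metric lists are assumed examples, not a statement of what Daloopa holds for Spotify.

```python
def split_by_availability(wanted: list[str], available: list[str]) -> tuple[list[str], list[str]]:
    """Return (metrics you can request, metrics you must drop or source elsewhere)."""
    # Compare case-insensitively so "Revenue" and "revenue" match.
    known = {name.lower() for name in available}
    usable = [m for m in wanted if m.lower() in known]
    gaps = [m for m in wanted if m.lower() not in known]
    return usable, gaps


# Assumed example lists for illustration only.
wanted = ["Revenue", "Monthly active users", "Churn rate"]
available = ["revenue", "monthly active users", "gross margin"]

usable, gaps = split_by_availability(wanted, available)
print(usable)  # ['Revenue', 'Monthly active users']
print(gaps)    # ['Churn rate']
```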

Scope Management

Issue: Requesting analysis of 50+ companies at once can produce overwhelming results or cause the analysis to fail entirely.

Solution: Break large analyses into groups of 5-10 companies (3-5 when each company needs detailed analysis), then combine the results.

For example, instead of "Analyze all REITs," try "Analyze these 5 industrial REITs first: PLD, DRE, FR, TRNO, STAG." After reviewing the initial results, proceed with the next group. Each batch gets a thorough analysis, and you can refine your criteria as findings come in. Check that the tickers in each batch still trade: Duke Realty (DRE), for instance, was acquired by Prologis (PLD) in 2022.
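For a long ticker list, the batching can be scripted. The sketch below assumes a batch size of 5; `batches`, `batch_prompt`, and the `TICKERnn` symbols are hypothetical placeholders.

```python
def batches(tickers: list[str], size: int = 5) -> list[list[str]]:
    """Split tickers into consecutive groups; the last group may be smaller."""
    return [tickers[i:i + size] for i in range(0, len(tickers), size)]


def batch_prompt(group: list[str]) -> str:
    return f"Analyze these {len(group)} industrial REITs: {', '.join(group)}."


universe = [f"TICKER{n:02d}" for n in range(1, 53)]  # 52 placeholder symbols
groups = batches(universe)
print(len(groups))               # 11
print(batch_prompt(groups[-1]))  # Analyze these 2 industrial REITs: TICKER51, TICKER52.
```

Keeping the wording identical across batches makes the results easier to combine afterward.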

Ambiguous Requests

Issue: Terms like "good companies" or "strong performance" mean different things to different analysts and can lead to results that don't match your criteria.

Solution: Define your criteria explicitly using quantitative thresholds.

Here's an example:

Bad prompt

Find me good value stocks

Good prompt

Find companies with P/E below 15, positive free cash flow, and revenue growth above 5%

Explicit criteria let Claude identify companies that match your investment philosophy and screening parameters. This precision matters most when you build screens or identify investment candidates.
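One test of whether criteria are explicit enough is whether they translate directly into a filter. The sketch below encodes the good prompt's thresholds; `Company`, `passes_screen`, and the sample rows are hypothetical, and excluding negative P/E ratios is an added assumption.

```python
from dataclasses import dataclass


@dataclass(frozen=True)
class Company:
    name: str
    pe_ratio: float
    free_cash_flow: float
    revenue_growth: float  # fraction, so 0.05 means 5%


def passes_screen(c: Company) -> bool:
    # Assumption: a negative P/E (loss-making company) should not count as "below 15".
    return 0 < c.pe_ratio < 15 and c.free_cash_flow > 0 and c.revenue_growth > 0.05


# Placeholder rows, not real companies.
candidates = [
    Company("A", 12.0, 50.0, 0.08),   # meets all three criteria
    Company("B", 22.0, 80.0, 0.10),   # P/E too high
    Company("C", -9.0, 10.0, 0.12),   # negative P/E
    Company("D", 11.0, 30.0, 0.03),   # growth too low
]
print([c.name for c in candidates if passes_screen(c)])  # ['A']
```

Writing the filter exposes an edge case: a negative P/E is technically below 15, so state in your prompt whether loss-making companies should be included.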

Tips for Efficient Prompting

  • State your end goal upfront so Claude can suggest appropriate approaches.
  • Use consistent terminology throughout your analysis.
  • Save successful prompt templates for recurring analyses.
  • Start with smaller test requests before scaling up.
  • Name the specific data source in your prompts (Daloopa, Kensho/S&P Global).
  • Consider data freshness: specify whether you need the latest available data or a specific historical period.
  • Include output format preferences (table, bullet points, narrative).
  • Request source citations when accuracy is critical.
  • For recurring analyses, establish a consistent prompt structure you can reuse.
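Several of these tips can be captured in one saved template. This is a minimal sketch using Python's `string.Template`; the `RECURRING` name, its field names, and the sample values are assumptions you would adapt to your own workflow.

```python
from string import Template

# Hypothetical template: goal first, then source, scope, freshness, format, and citations.
RECURRING = Template(
    "Goal: $goal\n"
    "Data source: $source\n"
    "Companies: $tickers\n"
    "Metrics: $metrics\n"
    "Period: $period\n"
    "Output format: $output_format\n"
    "Cite the source for every figure."
)

# substitute() raises KeyError if a field is omitted, so no line is left unfilled.
prompt = RECURRING.substitute(
    goal="compare profitability across a software peer group",
    source="Daloopa",
    tickers="CRM, NOW, WDAY",
    metrics="revenue, EBITDA margin",
    period="latest available 8 quarters",
    output_format="table",
)
print(prompt)
```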

These strategies help you get the most from Claude's financial analysis capabilities while avoiding common pitfalls. With experience, you'll identify the prompt patterns that work best for your analytical needs.