Refining a PowerPoint with Claude

Claude for PowerPoint lets you refine and elevate slides without leaving the app. This video shows how to use Claude's built-in chat interface to add new slides, edit individual sections and elements, and transform text-heavy slides into native PowerPoint visuals and charts.

7 min · Claude for PowerPoint

In a previous video, we used Claude to build a complete presentation from a single prompt. Now let's go further: adding new sections, making targeted edits, transforming bullet-heavy slides into visuals, and even creating native charts.

Our fintech assessment mentions AI multiple times, but no single slide pulls those points together. Let's tell Claude to add one, and end the prompt by inviting it to ask whatever questions it needs to make the new slide fit. That closing request prompts Claude to think before building. Instead of generating the slide immediately, Claude reads the existing content, considers what's missing, and asks clarifying questions first, like which AI-native players to feature, or how technical the slide should be relative to the rest of the deck.

Once you've answered, Claude generates the slide with your input already factored in. It pulls the growth data from the existing slides and organizes the application areas into a structured format. The fonts, colors, and spacing match the rest of the deck, so the new slide fits seamlessly into the flow.

If we want to adjust it, we can select the slide and say, "Add a data point about how AI is reducing fraud losses for neobanks specifically." Claude adds the bullet to the selected slide without touching anything else. It places the new content in the correct text box, matches the existing formatting, and tells you where it sourced the additional data. This is a common workflow: you notice a gap in your argument, and instead of switching to a browser to draft text and then formatting a new slide by hand, you describe what's missing and Claude fills it in.

Claude knows which slide and object you have selected, which makes targeted edits fast. The regulatory landscape slide is the densest in the deck. It has four subsections, each with nested bullets, covering open banking, real-time payments, digital assets, and compliance. That's a lot to process on screen. Let's select just the compliance and data governance section and tell Claude, "Simplify this section. It currently lists DORA, GDPR, the RegTech market figure, and regulatory sandboxes. Condense it into one line that captures the key point." Claude rewrites that section as a single line. Because it modifies only the content we selected, the other three sections on the slide stay untouched.

We can also make precise changes to individual elements. The slide title reads "Regulatory Landscape," which is generic. We can select the title and say, "Make this title more specific to the story we're telling." Claude changes it to "Regulation as a Growth Catalyst." The body content stays the same.

This kind of precision matters when you're polishing a deck for a specific audience. You don't want to regenerate an entire slide to fix one headline or tighten one paragraph. Claude lets you work at the level of individual objects, the same way you'd edit manually, but faster.

Bullet-heavy slides are one of the most common presentation problems, and Claude can convert them into native PowerPoint visuals. The emerging trends slide has four sections, each with nested bullet points. We can tell Claude, "Convert the slide into a visual layout with four blocks, one per trend. Each block should have the trend name, the key metric or growth figure, and one sentence on why it matters." Claude produces a layout with four evenly spaced content blocks using the template's color scheme and fonts. Each block shows the trend name as a subheading, pulls out the most important number, such as AI's growth from 8.4 billion to 69.3 billion by 2032, and adds a concise description.

The dense bullet list is now a scannable visual. These are native PowerPoint shapes and text boxes, not a static image, so you can move, resize, recolor, and edit each element individually. The difference between a slide full of bullets and a slide with a clear visual structure is often the difference between an audience that follows your argument and one that checks its email. Claude makes that conversion fast.
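
If you ever want to check or nudge that even spacing by hand, the arithmetic behind it is simple. Here is a minimal sketch, not how Claude itself lays out the slide. The `even_blocks` function is hypothetical, and the slide width, margin, and gap values are assumptions chosen for illustration.

```python
def even_blocks(slide_width, margin, gap, count):
    """Return (left, width) for `count` equal blocks in one row (hypothetical helper)."""
    # Space left after removing both outer margins and the gaps between blocks.
    usable = slide_width - 2 * margin - gap * (count - 1)
    if count < 1 or usable <= 0:
        raise ValueError("blocks do not fit on the slide")
    width = usable / count
    # Each block starts one block width plus one gap after the previous one.
    return [(margin + i * (width + gap), width) for i in range(count)]


# Assumed values, in points: a 960 pt wide slide, 48 pt margins, 24 pt gaps.
blocks = even_blocks(960, 48, 24, 4)
print(blocks)
# [(48.0, 198.0), (270.0, 198.0), (492.0, 198.0), (714.0, 198.0)]
```

The last block ends at 912 points, which leaves the same 48-point margin on the right as on the left.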

Claude can also generate native PowerPoint charts from data already in your deck or from data you describe. The competitive landscape slide currently presents five companies in a table. Tables are useful for reference, but they don't show relative positioning at a glance. We can ask Claude, "Turn this table into a two-by-two matrix with revenue scale on the x-axis and growth rate on the y-axis. Plot each company based on the data in the table. Create icons for each company." Claude builds a quadrant chart from native shapes and positioned labels. Everything is editable: you can reposition labels, adjust axes, or add a new company without rebuilding the visual.
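
To see how table values could turn into positions on a matrix like this, here is a rough sketch, assuming simple min-max scaling on each axis and quadrant lines at the midpoint. Claude's actual placement method isn't shown in the video. The function names, company names, and numbers are all hypothetical placeholders, not the deck's data.

```python
def scale(value, low, high, length):
    """Min-max scale `value` onto the range 0..length (hypothetical helper)."""
    if high == low:
        return length / 2  # All values are equal, so center the point.
    return (value - low) / (high - low) * length


def place(companies, width, height):
    """Map name -> (revenue, growth) to name -> (x, y, quadrant label)."""
    revenues = [revenue for revenue, _ in companies.values()]
    growths = [growth for _, growth in companies.values()]
    placed = {}
    for name, (revenue, growth) in companies.items():
        x = scale(revenue, min(revenues), max(revenues), width)
        # Slide y-coordinates increase downward, so flip to put high growth on top.
        y = height - scale(growth, min(growths), max(growths), height)
        # Assumption: the quadrant lines sit at the midpoint of each axis.
        size = "high" if x >= width / 2 else "low"
        pace = "high" if y <= height / 2 else "low"
        placed[name] = (x, y, f"{size} revenue, {pace} growth")
    return placed


# Placeholder data, not from the deck: (revenue, growth rate in percent).
sample = {"Company A": (100, 10), "Company B": (500, 50), "Company C": (400, 20)}
positions = place(sample, width=400, height=200)
print(positions["Company C"])
# (300.0, 150.0, 'high revenue, low growth')
```

If one company is far larger than the rest, linear scaling bunches the others together, so a logarithmic revenue axis may read better.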

Now let's look at the regional landscape slide. It currently shows a bar chart with market share percentages and compound annual growth rate (CAGR) figures for four regions. The problem is that the chart visualizes only one dimension, share, while the growth rates sit in the legend text. The most interesting insight, that "rest of world" has the smallest share but the highest growth rate, is hard to spot. Let's tell Claude, "This chart is trying to show two things at once, market share and growth rate. Replace it with a visualization that makes both dimensions clear. I want the audience to immediately see which regions are large today versus which are growing fastest."

Claude replaces the original chart with a clustered horizontal bar chart. The bars are scaled proportionally, so the contrast is immediate, and the audience can see both dimensions at once without reading legend text. The chart is native and editable, so you can reposition elements, adjust colors, or restyle the labels directly in PowerPoint.
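
One way to picture that proportional scaling is to put share and growth on a single percentage axis, so each region gets a pair of bars you can compare directly. This is a minimal sketch under that shared-axis assumption, not a description of how Claude or PowerPoint draws the chart. The `bar_lengths` function, region names, and figures are hypothetical.

```python
def bar_lengths(regions, max_length):
    """Map name -> (share %, CAGR %) to a pair of bar lengths (hypothetical helper)."""
    # Assumption: both series share one axis, so the largest value overall
    # gets the full-length bar and every other bar is proportional to it.
    peak = max(max(pair) for pair in regions.values())
    return {
        name: (share / peak * max_length, cagr / peak * max_length)
        for name, (share, cagr) in regions.items()
    }


# Placeholder data, not from the deck.
sample = {"Region A": (40, 10), "Region B": (10, 20)}
lengths = bar_lengths(sample, max_length=400)
print(lengths)
# {'Region A': (400.0, 100.0), 'Region B': (100.0, 200.0)}
```

In this made-up case, Region B has the shorter share bar but the longer growth bar, which is the kind of contrast the clustered layout is meant to expose.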

From adding sections to reshaping slides to building charts, Claude handles the heavy lifting so you can focus on the story your deck needs to tell.