Scaling workflows with Claude at your organization

A playbook for rolling out Claude across your organization.

15 min · Claude

1. The scaling mindset

Skills, plugins, and connectors compose into an operating model that transforms work across departments. Once Claude is set up and you're ready to roll it out to your teams, the question becomes: "we've deployed Claude, now how do we think about building and governing the workflows that make it valuable?"

The organizations getting the most from AI aren't the ones with the best prompts — they're the ones that treat adoption as an organizational design problem.

A rollout like this runs on one discipline: deciding which steps of each workflow admins own, which champions own, and which Claude runs on its own, then moving that boundary on evidence. Where a workflow's output proves reliable, Claude's share widens; where errors appear, a person takes the step back.
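
One way to make "moving that boundary on evidence" concrete is to write the rule down. Here is a minimal sketch, assuming you log how many of Claude's outputs were reviewed for each step and how many had errors. The Step record, the function name, and all three thresholds are hypothetical, not part of any Claude setting.

```python
from dataclasses import dataclass

# Hypothetical thresholds; tune them to the risk of each workflow.
MIN_REVIEWED = 20    # evidence needed before widening Claude's share
WIDEN_AT = 0.02      # error rate at or below which Claude may run alone
PULL_BACK_AT = 0.10  # error rate at or above which a person takes over


@dataclass
class Step:
    """Hypothetical record of one workflow step."""
    name: str
    owner: str        # accountable human role: "admin" or "champion"
    autonomous: bool  # True if Claude currently runs the step on its own
    reviewed: int     # Claude outputs a person has checked
    errors: int       # checked outputs that needed correction


def stays_autonomous(step: Step) -> bool:
    """Return whether Claude should run this step on its own next period."""
    if step.reviewed == 0:
        return step.autonomous  # no evidence, so the boundary does not move
    rate = step.errors / step.reviewed
    if step.autonomous:
        return rate < PULL_BACK_AT
    return step.reviewed >= MIN_REVIEWED and rate <= WIDEN_AT
```

The rule is deliberately asymmetric: widening needs a minimum sample, while pulling back does not. The owner field never changes to Claude, so a person stays accountable either way.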

You are the director of this rollout, and that ownership does not transfer because the work is automated. When a champion publishes a skill or a scheduled task posts a digest to a shared channel, someone at your org owns that output: they can explain it, defend it, and fix it. AI changes how the work gets produced; accountability for it stays with your people.

Who this is for: Admins, AI Center of Excellence (CoE) leaders, transformation teams, department leads, and anyone else responsible for making Claude work across the org. You won't build every workflow yourself; internal champions and power users build them for their teams. Your job is strategy, champion selection, and enablement.

Building blocks

| Component | What it does | Help center |
| --- | --- | --- |
| Connectors | Make your data accessible to Claude. Give Claude access to tools your teams use: Google Drive, Slack, Salesforce, GitHub, etc. | Connectors |
| Skills | Instructions that tell Claude how to do a specific task. Skills work for simple tasks and multi-step workflows. | Skills |
| Plugins | Packages of skills + connectors, distributed to specific teams or your whole org. | Plugins |
| Scheduled tasks | Save a prompt and Claude runs it on a schedule (hourly, daily, weekly, weekdays, or on-demand) with access to everything a regular task does: connected tools, skills, and installed plugins, plus files on your computer while the Claude desktop app is open. Examples: daily reports, weekly digests, recurring data pulls. | Scheduled tasks |

Connector plus skill equals plugin, an installable bundle; scheduled tasks run any combination on a recurring cadence.
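
As a mental model only, the relationship between the four components might be sketched like this. The classes and their fields are for illustration, not Claude's actual plugin format; the cadence values come from the scheduled tasks description.

```python
from dataclasses import dataclass

CADENCES = {"hourly", "daily", "weekly", "weekdays", "on-demand"}


@dataclass
class Skill:
    """Hypothetical: instructions for a specific task."""
    name: str


@dataclass
class Plugin:
    """Hypothetical: an installable bundle of skills and connectors."""
    name: str
    skills: list[Skill]
    connectors: set[str]


@dataclass
class ScheduledTask:
    """Hypothetical: a saved prompt plus a cadence."""
    prompt: str
    cadence: str

    def __post_init__(self) -> None:
        if self.cadence not in CADENCES:
            raise ValueError(f"unknown cadence: {self.cadence}")


finance = Plugin(
    name="finance",
    skills=[Skill("reconciliation"), Skill("digest")],
    connectors={"data-warehouse"},
)
print(finance)
```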

How the components fit together

Here's how skills, connectors, and plugins combine in a single finance workflow:

A finance team member asks Claude to reconcile the December cash account. The Finance plugin is installed, so Claude loads the reconciliation skill (step-by-step instructions for matching general ledger (GL) entries to bank transactions). The data-warehouse connector retrieves the trial balance and transactions. Claude runs the comparison, flags discrepancies, and writes the workpaper back. One request, three pieces: the connector supplies the data, the skill directs Claude, and the plugin delivers both to the user.
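
To show what the comparison step involves, here is a minimal sketch of exact GL-to-bank matching. It assumes each side arrives as (reference, amount) pairs; the function name and sample entries are made up, and a real reconciliation skill would likely also handle timing differences and partial matches.

```python
from collections import Counter
from decimal import Decimal


def reconcile(gl, bank):
    """Match entries exactly on (reference, amount); hypothetical helper."""
    # Counter keeps multiplicity, so a double-posted entry is still flagged.
    gl_counts, bank_counts = Counter(gl), Counter(bank)
    return {
        "matched": sorted((gl_counts & bank_counts).elements()),
        "gl_only": sorted((gl_counts - bank_counts).elements()),
        "bank_only": sorted((bank_counts - gl_counts).elements()),
    }


# Illustrative data standing in for what the connector would retrieve.
gl = [("INV-1", Decimal("500.00")), ("INV-2", Decimal("120.50")),
      ("INV-2", Decimal("120.50"))]
bank = [("INV-1", Decimal("500.00")), ("INV-2", Decimal("120.50")),
        ("FEE-9", Decimal("-15.00"))]
result = reconcile(gl, bank)
print(result["gl_only"], result["bank_only"])
```

The gl_only and bank_only lists are the discrepancies that would go into the workpaper. Decimal avoids the rounding errors that binary floats introduce for currency.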

Skill flywheel: from individual to the organization

Skills, connectors, and plugins scale beyond one person's workflow. Taking finance as an example, here's how individual expertise typically becomes an organizational capability:

  1. Build: A financial planning and analysis (FP&A) manager drafts and refines a skill that pulls monthly variance reports, including instructions on how to analyze revenue, and shares it with teammates.
  2. Vet: A few FP&A analysts test and screen the skill to confirm it is effective and safe.
  3. Promote: Once the skill is vetted, the finance champion promotes it to the Finance team plugin, which distributes it to every finance teammate. Now every FP&A analyst can run the variance skill or schedule a prompt that runs it on a cadence.
  4. Spread: Across the department, the goal is a mature library of vetted skills: Accounting builds skills for journal entries, Treasury for daily cash management. A department champion or admin screens and approves each one.
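
The vet and promote steps above amount to two gates, which can be sketched as follows. The Skill class, the promote function, and reading "a few" testers as three are assumptions for illustration; this tracks your review process and is not a Claude API.

```python
from dataclasses import dataclass, field

MIN_TESTERS = 3                    # assumption: "a few" means three
APPROVERS = {"champion", "admin"}  # roles that approve skills


@dataclass
class Skill:
    """Hypothetical review record for one skill."""
    name: str
    author: str
    signoffs: set[str] = field(default_factory=set)

    def vet(self, tester: str) -> None:
        # Authors cannot sign off on their own skill.
        if tester != self.author:
            self.signoffs.add(tester)


def promote(skill: Skill, plugin: list[str], approver_role: str) -> None:
    """Add the skill to the team plugin if both gates pass."""
    if approver_role not in APPROVERS:
        raise PermissionError("only a champion or admin can promote")
    if len(skill.signoffs) < MIN_TESTERS:
        raise ValueError("skill needs more testers")
    plugin.append(skill.name)


finance_plugin: list[str] = []
variance = Skill("monthly-variance", author="manager")
for analyst in ("analyst-a", "analyst-b", "analyst-c"):
    variance.vet(analyst)
promote(variance, finance_plugin, approver_role="champion")
```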

Skills and plugins can drive horizontal workflows across your org, too. For example, admins could provision a branding skill from the design team to every Claude user, so that charts the Finance team creates follow the org's brand guidelines. Other cross-department workflows include performance review skills that help managers draft self-reviews or compile peer feedback, and a company wiki built by connecting Claude to your knowledge base and pairing it with skills that search and synthesize it.

That's the flywheel: personal expertise becomes organizational capability, and org capabilities and best practices spread across teams.

2. Choosing a governance posture

Workflows scale when skills get distributed through departments and surface to the rest of the organization. Governance posture is your stance on how freely that movement happens.

Your governance posture determines which distribution paths (admin-provisioned, peer-to-peer, peer-to-org) are open. Decide how your org should manage skills and plugins before you select initial settings.

| Posture | What it means | Skill and plugin policy settings (Organization settings) |
| --- | --- | --- |
| Admin curated | Admins provision; users consume. Users can't create personal skills. Peer-to-peer and peer-to-org sharing are both disabled. Skills and plugins come from admins only. | Skills: On; User-created skills: Off; Skill sharing: Off; Publishing: Off |
| Guided creation | Users create and share skills peer-to-peer; champions promote to plugins. Users can create personal skills and share skills and their own plugins with peers. Peer-to-org sharing is disabled. Champions review and promote the best skills to team plugins. | Skills: On; User-created skills: On; Skill sharing: On; Publishing: Off |
| Fully open | Users create and share with each other and org-wide; admins monitor and curate plugins. Users can create personal skills and share skills and their own plugins with peers and the org. Admins monitor skill adoption and usage. Champions run quarterly skill reviews. | Skills: On; User-created skills: On; Skill sharing: On; Publishing: Open |

Posture isn't one switch. It's three org-level settings in Organization settings > Plugins & skills (Policy tab), plus how you scope plugins:

  • User-created skills: can users build their own?
  • Skill sharing: can users hand a skill or plugin they made to a teammate?
  • Publishing: can users publish to the org library? The options are not at all ("Off"), only after approval ("Requires review"), or freely ("Open"). Under "Requires review", an owner, or anyone whose role has Libraries set to "Can manage", approves each submission.
  • Plugin group access: which groups see or auto-install each plugin?
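
To see how the three org-level settings add up to a posture, here is a small sketch that maps each posture to the paths it opens. The setting values match the postures described above; the Policy type and the path labels are for illustration.

```python
from typing import NamedTuple


class Policy(NamedTuple):
    """Hypothetical view of the three org-level settings."""
    user_created: bool
    sharing: bool
    publishing: str  # "Off", "Requires review", or "Open"


POSTURES = {
    "Admin curated": Policy(False, False, "Off"),
    "Guided creation": Policy(True, True, "Off"),
    "Fully open": Policy(True, True, "Open"),
}


def open_paths(policy: Policy) -> set[str]:
    """List what the policy allows."""
    paths = {"admin-provisioned"}  # included as a baseline for every policy
    if policy.user_created:
        paths.add("personal skills")
    if policy.sharing:
        paths.add("peer-to-peer")
    if policy.publishing == "Requires review":
        paths.add("peer-to-org (after review)")
    elif policy.publishing == "Open":
        paths.add("peer-to-org")
    return paths


for name, policy in POSTURES.items():
    print(name, sorted(open_paths(policy)))
```

Guided creation and Fully open differ only in Publishing, so "Requires review" is a natural intermediate step between them.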

Sharing a plugin to groups lets admins override its org-wide availability for specific groups. For example, make a plugin available only to the Legal group, or auto-install it for Engineering while keeping it hidden from everyone else.
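
A rough sketch of how a group override might resolve for one user is below. The function is hypothetical; the level names, and letting the most permissive level win when a user belongs to several overridden groups, come from the help center.

```python
# Access levels, ordered from least to most permissive.
RANK = {
    "Not available": 0,
    "Available to install": 1,
    "Installed by default": 2,
    "Required": 3,
}


def effective_access(org_default: str, overrides: dict[str, str],
                     user_groups: set[str]) -> str:
    """Apply group overrides, falling back to the org-wide setting."""
    matches = [level for group, level in overrides.items() if group in user_groups]
    if not matches:
        return org_default
    # The most permissive matching override wins.
    return max(matches, key=lambda level: RANK[level])


# Hidden org-wide, auto-installed for Engineering.
overrides = {"Engineering": "Installed by default"}
print(effective_access("Not available", overrides, {"Engineering"}))
print(effective_access("Not available", overrides, {"Sales"}))
```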

Governance posture does not currently control connector access. Connectors are switched on or off org-wide and, on Enterprise plans, scoped per group through custom roles. Role-based access control (RBAC) governs capability access (Cowork, Code, etc.), including who can create and share skills, within the org-level settings above.

For how admins distribute skills and plugins (admin-provisioned skills, group-scoped plugins, GitHub-synced marketplace), see Provision and manage skills for your org, Manage plugins for your organization, and Customize plugin access by group.

3. Champion model

Champions are enthusiastic adopters who drive peer adoption within their departments. They take part in your pilot, if you run one, and play a key role in the rollout: testing workflows, demoing at workshops, and maintaining plugins.

Who makes a good champion:

  • A power user who is already getting value from AI tools, whether Claude or others
  • Willing to build and experiment for their teams
  • Trusted by admins to help gather departmental feedback and surface blockers

How to find champions:

  • Check usage analytics: Anthropic provides per-user activity data that helps you spot power users early
  • Ask function leads to nominate candidates
  • Target a ratio of 1 champion per 25–50 users
  • Mix technical and non-technical users across different departments
  • Include enthusiasts and skeptics; an all-enthusiast pilot gives false positives
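
The 1-per-25–50 ratio translates into a headcount range per department. A quick sketch, assuming every department gets at least one champion; the function name and department sizes are made up.

```python
import math


def champion_range(users: int) -> tuple[int, int]:
    """Return (fewest, most) champions for a 1-per-25-to-50 ratio."""
    # Fewest: no champion covers more than 50 users on average.
    fewest = max(1, math.ceil(users / 50))  # assumption: at least one each
    # Most: each champion still covers at least 25 users, where possible.
    most = max(fewest, users // 25)
    return fewest, most


# Illustrative department sizes.
for dept, size in {"Finance": 60, "Engineering": 600, "Legal": 10}.items():
    print(dept, champion_range(size))
```

Sizing per department rather than across the whole org keeps small teams from being left without a champion.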

What to give champions:

  • Permission to create skills (consider also turning on peer-to-peer skill sharing for the pilot group)
  • A 30-minute orientation on skills, plugins, and the governance model you're using
  • A channel (Slack channel, Teams group) where champions across departments can share what's working
  • Access to Anthropic's pre-built plugins as starting points
  • Recognition for their contributions to the rollout

What to expect from champions:

  • Build 2–3 starter skills for their team
  • Help their teams audit workflows and generate use case ideas
  • Run a skills workshop for their team
  • Own and maintain their department's plugins; identify the need for sub-team plugins (e.g., Marketing vs. Demand Gen)
  • Surface what's working and what's not in the champions channel
  • Do a quarterly curation review of their department's skills

4. Rollout phases

The organizations that see the fastest, deepest value invest in readiness, curate first experiences, and govern deliberately. They follow these five principles:

  • Executive sponsorship: Visible and sustained — not just a kickoff email.
  • Curated first experiences: Guide users to high-value use cases, not blind experimentation.
  • Connectors enabled early: The aha moment arrives faster when Claude reaches existing tools.
  • Champion network first: Every team needs someone who can demo, troubleshoot, and evangelize.
  • Governance defined upfront: Connector approval, skill creation, and access policies from Day 1.

Here's what a typical rollout looks like; adapt the pace to your org. The phases below assume the Setup and Configuration steps from the Claude Enterprise Administrator Guide are complete.

Phase 1: Pilot

Goal: Validate your configuration and produce the first proof points with a small group of champions.

Admins and AI transformation teams own:

  • Recruit 1–2 champions per pilot department, following the criteria in Section 3
  • Enable initial connectors org-wide; sequence security review by risk tier (read-only first is common)
  • Set the initial governance posture for the pilot group based on your org-wide strategy for skill and plugin sharing
  • Define 2–3 success metrics upfront and stand up feedback loops (pulse survey, dashboard review, escalation paths)
  • Announce the launch, initial connectors, and enablement opportunities to the pilot group

Champions own:

  • Install and try Anthropic's pre-built function plugins for their department
  • Build 2–3 starter skills for their own work
  • Report what's working and what's blocked in the champions channel

Exit when:

  • More than 70% of the pilot group are weekly active users (WAU) by week 4
  • Each pilot department has multiple repeatable use cases validated and documented
  • Champions are willing and briefed to run a workshop for their teams
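
The 70% criterion is easy to compute once you fix the definitions. A minimal sketch, assuming you can export activity as (user, date) pairs, that any activity in the week counts as active, and that the denominator is the pilot group; the function name and sample data are hypothetical.

```python
from datetime import date, timedelta


def weekly_active_rate(pilot_users: set[str], events: list[tuple[str, date]],
                       pilot_start: date, week: int) -> float:
    """Share of pilot users with any activity in the given week (1-based)."""
    start = pilot_start + timedelta(weeks=week - 1)
    end = start + timedelta(weeks=1)  # exclusive upper bound
    active = {user for user, day in events if start <= day < end}
    return len(active & pilot_users) / len(pilot_users)


# Illustrative data: week 4 runs from Jan 27 through Feb 2.
pilot = {"a", "b", "c", "d"}
events = [("a", date(2025, 1, 27)), ("b", date(2025, 1, 30)),
          ("c", date(2025, 2, 2)), ("d", date(2025, 1, 10))]
rate = weekly_active_rate(pilot, events, date(2025, 1, 6), week=4)
print(rate, rate > 0.70)
```

Agree on what counts as "active" before the pilot starts, so the exit decision isn't argued after the fact.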

What changes between pilot and broad rollout is usually the governance posture, new connectors cleared by security, and new departments onboarding with their own champions.

Phase 2: Expansion

Goal: Turn pilot proof points into department-level adoption — the skill flywheel starts here.

Admins and AI transformation teams own:

  • Open access to the next wave of departments; onboard their champions
  • Clear the next tier of connectors through security
  • Revisit governance posture with pilot evidence (most orgs loosen here)
  • Stand up self-service resources and a tiered support path (champion → program team → Anthropic)
  • Watch spend patterns and adjust controls

Champions own:

  • Run a skills workshop for their department (see Section 5 for the format)
  • Surface team-built skills; promote the best into the department plugin
  • Share wins cross-department in the champions channel

Exit when:

  • Every onboarded department has a maintained plugin with a named owner
  • Each department has run a workshop, and a majority of attendees built or adopted a skill
  • Connector and governance requests are flowing through a defined process

Phase 3: Scale and Monitor

Goal: Reach remaining departments and shift from launch mode to operating rhythm.

Admins and AI transformation teams own:

  • Roll out skills workshops to the remaining departments
  • Establish cadences: monthly champion check-in, quarterly governance review
  • Stand up (or formalize) an AI Enablement CoE to own the skill library and advanced capabilities
  • Move measurement from activity (WAU, sessions) to outcomes (time saved, use-case ROI); report quarterly

Champions own:

  • Quarterly curation: surface the best skills from their teams, promote winners to plugins, archive stale skills, merge duplicates
  • Onboard replacement champions as people rotate
  • Build plugin and skill enablement into new-hire onboarding
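
Champions could start quarterly curation from a simple usage-based triage like this sketch. It assumes you track each skill's last use and number of users; the record, the 90-day staleness window, and the 10-user promotion bar are hypothetical, and the output is a shortlist for human review rather than a decision.

```python
from dataclasses import dataclass
from datetime import date

STALE_DAYS = 90     # assumption: unused for about a quarter
PROMOTE_USERS = 10  # assumption: enough adoption to consider promoting


@dataclass
class SkillUsage:
    """Hypothetical usage record for one skill."""
    name: str
    last_used: date
    users: int
    in_plugin: bool


def triage(skill: SkillUsage, today: date) -> str:
    """Suggest archive, promote, or keep."""
    if (today - skill.last_used).days > STALE_DAYS:
        return "archive"
    if not skill.in_plugin and skill.users >= PROMOTE_USERS:
        return "promote"
    return "keep"


today = date(2025, 6, 30)
print(triage(SkillUsage("call-prep", date(2025, 6, 27), 14, False), today))
```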

You're in steady state when:

  • Every major department has an owned plugin and an active champion
  • New skills are entering the library faster from champions than from the program team
  • Quarterly ROI reporting is running and based on business value, not just time saved

The habit worth keeping past this rollout is reassignment. Every quarter, and every time a champion moves teams, ask who owns each plugin and each scheduled task now, and move that ownership on purpose. Widen what Claude runs on its own where the output has earned it; pull a task back to a person where it hasn't. The split you drew at pilot is a starting point you'll keep redrawing as the evidence comes in.
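
The ownership question can be checked mechanically if you keep a register of plugins and scheduled tasks. A sketch, assuming a register of (asset, department, owner) rows and a current roster mapping people to departments; both structures and all names are hypothetical.

```python
def needs_reassignment(register, roster):
    """Return {asset: reason} for assets whose ownership has drifted."""
    flagged = {}
    for asset, department, owner in register:
        if owner is None:
            flagged[asset] = "no owner"
        elif owner not in roster:
            flagged[asset] = "owner left"
        elif roster[owner] != department:
            flagged[asset] = "owner moved teams"
    return flagged


# Illustrative register and roster.
register = [("finance-plugin", "Finance", "pat"),
            ("pipeline-digest", "Sales", "sam"),
            ("legal-plugin", "Legal", None)]
roster = {"pat": "Finance", "sam": "Marketing"}
print(needs_reassignment(register, roster))
```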

Pitfalls to avoid:

  • Launch ≠ enablement. IT flipping the switch and sending an email isn't a rollout. Treat a Claude rollout as a program requiring change management.
  • First-impression failure. Unguided experimentation underwhelms — curate starter use cases per role and have champions lead first sessions.
  • The chat trap. Users default to short prompts with no connectors. Enablement must demo delegation side-by-side with chat. Push users to authenticate connectors when they get provisioned.
  • Treating config as permanent. Plan to revisit connectors and posture with usage evidence; a working proof point de-risks the next approval better than another security review.
  • Only measuring time saved or login counts. Consider what ROI on Claude means for your business. Alongside productivity metrics, define outcome-based measures such as net new work completed and qualitative feedback on use cases.

5. Enablement methods

Claude training should be hands-on-keyboard when possible; the value shows up in doing, not watching. But "training" is really three different jobs, depending on where a user is in their journey. Refer to Anthropic's research-backed AI Fluency principles when designing enablement for your teams.

Enablement follows a natural progression: users start by completing a single task with a connector, then build competence with skills and plugins, then reach the point where Claude runs workflows for them automatically.

Phase 1: Activation (first prompt to first skill)

Get every user from zero to their first successful task with a connector.

  • Curated first session per role. Don't hand people a blank page. Share a one-pager or distribute a skill that describes "your first 3 tasks as a [sales rep / PM / analyst]."
  • Connector authentication moment. Until users authenticate their connectors, Claude can't reach the tools and data their work depends on. Don't leave this to chance: put a 10-min hold on calendars for launch day, or keep a rotation of teammates available for setup assistance.
  • Side-by-side demo. The champion shows the same task done as a short prompt with no connectors vs. a delegated task with connectors. Same input, different output.
  • One-to-many Claude training. Introduce skills, connectors, plugins, and scheduled tasks following the curriculum outlined in Introduction to Claude Cowork.

Phase 2: Enablement (connectors, skills, and real workflows)

Shift from first success to repeatable competence. Every user gets at least one skill they rely on and at least one plugin installed.

  • Skills workshop. The centerpiece of enablement: a hands-on session where every attendee builds at least one skill for their actual work. Champions run one per department during rollout Phases 2–3. See What are Skills?
  • Plugin activation push. Users who install a plugin and run its skills early learn Claude faster. Make sure relevant plugins are available coming out of the pilot, and include directions on how to use them in launch comms. See Manage plugins for your organization.
  • Weekly office hours. 30-min drop-in where the champion screen-shares, unblocks stuck users, and demos new skills.
  • Skill of the week. The team posts one skill in its channel with a short video of it running on real work, which also gives cross-functional teams ideas to borrow.
  • Champion demo days. Cross-department show-and-tell on a monthly cadence. A sales champion demos their call-prep skill; an engineer demos their incident postmortem drafter. This is how ideas cross silos.

Phase 3: Habit (automation and steady state)

Lasting adoption means Claude is already running when users sit down in the morning.

  • Get everyone one scheduled task. Once a user has a daily pipeline digest or weekly report landing automatically, Claude comes to them. Run this one yourself before you ask champions to teach it. Ask Claude:

    Set up a scheduled task for every weekday at 8am: pull our open pipeline from the connected CRM, summarize the deals that changed stage yesterday, and post the digest to our team channel.

    A scheduled task runs with the same access as any other task, so whatever it produces lands in your real tools. Before rolling the habit out, check the result the way you'd check a new hire's first report: open the channel after the first run and confirm the digest is there, covers yesterday's changes, and reads the way your team expects. A task that runs on time but posts the wrong summary is one your team will quietly stop trusting. See Scheduled tasks.

  • Embed in existing rituals. The standard for a weekly pipeline review becomes the Claude-generated digest. The standard for a monthly board deck becomes a Claude-assembled first draft. Attach Claude to existing working rhythms.

  • Bake into new-hire onboarding. Include Claude in the Day-1 checklist: install the desktop app (if the new hire's work needs files and applications on their computer, or if your organization requires it), authenticate 3 connectors, install the department plugin, and run its flagship skill. See Installing Claude Desktop.
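
For the first-run check on the pipeline digest, part of "covers yesterday's changes" can be verified against a CRM export. A minimal sketch, assuming the export gives (deal name, date of stage change) pairs and that a deal counts as covered if its name appears in the posted text; the function and data are hypothetical.

```python
from datetime import date, timedelta


def missing_from_digest(changes: list[tuple[str, date]], digest: str,
                        run_day: date) -> list[str]:
    """Deals that changed stage the day before run_day but are not mentioned."""
    yesterday = run_day - timedelta(days=1)
    expected = {deal for deal, day in changes if day == yesterday}
    text = digest.lower()  # case-insensitive substring match
    return sorted(deal for deal in expected if deal.lower() not in text)


# Illustrative CRM export and posted digest.
changes = [("Acme renewal", date(2025, 3, 4)), ("Globex pilot", date(2025, 3, 4)),
           ("Initech upsell", date(2025, 3, 3))]
digest = "Stage changes: Acme renewal moved to negotiation."
print(missing_from_digest(changes, digest, run_day=date(2025, 3, 5)))
```

A name match doesn't prove the summary is right, so still read the digest. Also note that on a weekday schedule, Monday's literal "yesterday" is Sunday; if Friday's changes matter, ask for the previous business day in the prompt.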

6. FAQ

Can I control which connectors specific users see? Yes, on Enterprise plans. Users on a custom role see only the connectors their roles include; users on a built-in role see every connector enabled org-wide.

If I enable a connector, does Claude automatically access everyone's data? No. Connectors use a three-gate model: an admin enables the connector org-wide, the user's role includes it, and each user links their own account, unless you set up managed authorization through your identity provider. Claude can only access data within that user's existing permissions.
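
The three gates can be read as one condition that must hold in full. This sketch is a mental model rather than Claude's implementation; the function and its parameters are hypothetical, and it assumes managed authorization simply stands in for the account-linking gate.

```python
from typing import Optional


def can_use_connector(connector: str, org_enabled: set[str],
                      role_connectors: Optional[set[str]],
                      linked: set[str], managed_auth: bool = False) -> bool:
    """Hypothetical check; role_connectors is None for a built-in role."""
    gate_org = connector in org_enabled
    # Built-in roles see every connector enabled org-wide.
    gate_role = role_connectors is None or connector in role_connectors
    # Assumption: managed authorization replaces per-user linking.
    gate_link = managed_auth or connector in linked
    return gate_org and gate_role and gate_link


org = {"Slack", "Salesforce"}
print(can_use_connector("Slack", org, None, {"Slack"}))
print(can_use_connector("Salesforce", org, {"Slack"}, {"Salesforce"}))
```

Passing all three gates grants use of the connector only; the source system's own permissions still decide which records Claude can see.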

Can users share skills that include API keys or credentials? Skills should never contain credentials. If a skill needs authenticated access, it should use a connector. Include this in your champion training and skill-vetting process. We recommend creating a skill-audit skill that runs standard checks before approving skills for org-wide distribution or inclusion in plugins.
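
One standard check a skill audit could include is a pattern scan for credentials. A minimal sketch, assuming the skill's text is available as a string; the function name and the pattern list are illustrative and far from exhaustive, so treat a clean result as necessary rather than sufficient.

```python
import re

# Illustrative patterns only; extend them for the services your org uses.
PATTERNS = {
    "AWS access key ID": re.compile(r"\bAKIA[0-9A-Z]{16}\b"),
    "private key": re.compile(r"-----BEGIN [A-Z ]*PRIVATE KEY-----"),
    "credential assignment": re.compile(
        r"\b(api[_-]?key|secret|token|password)\b\s*[:=]\s*['\"]?[^\s'\"]{8,}",
        re.IGNORECASE,
    ),
}


def find_credentials(text: str) -> list[tuple[int, str]]:
    """Return (line number, pattern label) for each suspicious line."""
    return [(number, label)
            for number, line in enumerate(text.splitlines(), start=1)
            for label, pattern in PATTERNS.items()
            if pattern.search(line)]


skill_text = 'Step 1: pull the report\napi_key = "abcd1234efgh"'
print(find_credentials(skill_text))
```

Reporting the line number and label, not the matched value, keeps the audit output from leaking the secret it found.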

How do I prevent people from creating duplicate or low-quality skills? Namespace by department, run quarterly curation reviews, and use the champion model. The guided-creation posture is the best balance for most teams — people can create freely, but promotion to org level goes through a review.
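
Both namespacing and duplicate detection lend themselves to a quick automated pass before review. A sketch, assuming a department-prefix naming scheme and using character-level text similarity (difflib) on descriptions; the prefixes, the 0.8 cutoff, and the sample skills are hypothetical.

```python
import re
from difflib import SequenceMatcher
from itertools import combinations

# Assumed convention: <department>-<lowercase-words>.
NAME = re.compile(r"(finance|sales|legal)(-[a-z0-9]+)+")


def badly_named(skills: dict[str, str]) -> list[str]:
    """Skill names that lack a known department prefix."""
    return [name for name in skills if not NAME.fullmatch(name)]


def near_duplicates(skills: dict[str, str], cutoff: float = 0.8):
    """Pairs of skills whose descriptions are nearly identical."""
    return [(a, b) for a, b in combinations(skills, 2)
            if SequenceMatcher(None, skills[a].lower(), skills[b].lower()).ratio() >= cutoff]


skills = {
    "finance-variance": "Pull the monthly variance report and analyze revenue",
    "Variance v2": "Pull the monthly variance report and analyze revenues",
    "sales-call-prep": "Draft notes before a customer meeting",
}
print(badly_named(skills), near_duplicates(skills))
```

Text similarity misses duplicates that are worded differently, so champions still need to read the library.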

How do plugins sync with version control? Plugins support GitHub sync. Connect a private GitHub repo as a plugin marketplace. Changes merge through your normal PR process and auto-sync to users. See Manage plugins for your organization for repo structure details.

What's the difference between a skill and a scheduled task? A skill runs when someone triggers it. A scheduled task is a saved prompt that Claude runs automatically on a schedule, with the same access as any other task. Users set one up by giving a prompt and picking a schedule under Scheduled in the sidebar, or by asking Claude. A natural-language request like "every day at 6am" is enough to create one, and most scheduled tasks get created that way. Common use: a daily pipeline digest that runs every morning at 8am and posts to Slack.

Where do I go for help with desktop app installation or connector setup? See the Claude Enterprise Administrator Guide, which links to the desktop app deployment and connector setup articles.

Further reading: Claude Cowork Enterprise Admin Guide · Provision and manage Skills for your organization · Manage plugins for your organization · Schedule recurring tasks in Claude Cowork · Deploying Claude Enterprise with confidence