Send Claude the whole conversation with each new message

Save every message in a list and send Claude the whole list, so Claude always knows what's been said.

5 min · Claude Platform

When people chat with Claude in your app, they expect Claude to remember what they've said. But the Claude API doesn't remember earlier messages. So your app needs to send Claude the whole conversation with each new message.

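For example, an online clothing shop's app lets customers ask Claude about returns. A customer named Leo wants to return a rain jacket. He first writes, "My rain jacket from order 4821 was delivered on November 2. It's unworn, but a size too small." After Claude replies, he asks, "Can I still return it?"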

If the app sent only Leo's question, Claude wouldn't know what "it" means.

To help Claude remember a conversation, save every message in a list. Send Claude the whole list with each new message, and don't change what's already in the list.
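As a rough sketch, here are the two message lists the app could send when Leo asks his question. The variable names are hypothetical, and Claude's reply is made up and shortened to a plain string:

```python
# Each message has a role ("user" or "assistant") and its content.
only_the_question = [
    {"role": "user", "content": "Can I still return it?"},
]

whole_conversation = [
    {"role": "user",
     "content": "My rain jacket from order 4821 was delivered on November 2. "
                "It's unworn, but a size too small."},
    # Made-up reply for illustration, shortened to a plain string.
    {"role": "assistant", "content": "Sorry about the fit. How can I help?"},
    {"role": "user", "content": "Can I still return it?"},
]


def mentions_jacket(messages):
    """Hypothetical helper: does any message say what "it" is?"""
    return any("jacket" in message["content"] for message in messages)


print(mentions_jacket(only_the_question))   # False
print(mentions_jacket(whole_conversation))  # True
```

Both lists end with the same question, but only the second one tells Claude which item Leo means.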

Save the conversation in a list

Your app keeps one list of messages for each conversation. When someone writes a new message, your app does two things. Here's what the shop's app does when Leo asks, "Can I still return it?"

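  • It adds Leo's question to the end of the list and sends Claude the whole list.
  • It adds Claude's reply to the end of the list.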

In the shop's app, the list is named history, and a function named ask does both things.

To try the ask function, put these setup lines at the top of your file:

python
import anthropic

client = anthropic.Anthropic()
SYSTEM_PROMPT = ("You answer questions about returns for a clothing shop. "
                 "Unworn items can be returned within 30 days of delivery.")

Leo's conversation starts with an empty list. Then the app calls ask each time Leo writes:

python
history = []

ask(history, "My rain jacket from order 4821 was delivered on November 2. "
             "It's unworn, but a size too small.")
response = ask(history, "Can I still return it?")
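A shop with many customers needs a separate list for each conversation. A minimal sketch, assuming the lists live in memory, keeps them in a dictionary. The names histories and history_for, the conversation IDs, and the second customer's message are hypothetical:

```python
from collections import defaultdict

# Assumption: lists are kept in memory. A real app might use a database.
histories = defaultdict(list)


def history_for(conversation_id):
    """Hypothetical helper: return this conversation's list, empty if it's new."""
    return histories[conversation_id]


# Hypothetical conversation IDs and messages.
history_for("chat-1").append({"role": "user", "content": "Can I still return it?"})
history_for("chat-2").append({"role": "user", "content": "Where do I send returns?"})

print(len(history_for("chat-1")))  # 1
print(len(history_for("chat-3")))  # 0
```

Passing history_for(conversation_id) to ask keeps one customer's messages out of another customer's conversation.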

If you don't want to send the whole conversation every time, try message threads, a beta feature.

Save all of Claude's reply

Claude's reply can include more than the answer that people read. The reply comes in pieces called blocks, and two kinds are common:

  • Thinking blocks contain Claude's thinking before the answer. With Claude Opus 5.6, the blocks look empty by default, but they still contain the full thinking in encrypted form.
  • Text blocks contain the answer.

Save every block exactly as Claude sent it, even the blocks that look empty. When your app sends the thinking blocks back with the next message, Claude can build on that thinking.
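This small sketch shows how an empty-looking block can get lost. It assumes the blocks are already plain dictionaries and that the encrypted thinking is in a signature field. The signature value and the answer text are made up:

```python
import json

# Assumption: blocks as plain dicts. Both values below are made up.
reply_blocks = [
    {"type": "thinking", "thinking": "", "signature": "made-up-encrypted-value"},
    {"type": "text", "text": "Unworn items can be returned within 30 days."},
]

# Avoid this: keeping only blocks with visible text drops the thinking block.
trimmed = [b for b in reply_blocks if b.get("thinking") or b.get("text")]
print([b["type"] for b in trimmed])  # ['text']

# Do this instead: store every block and load it back unchanged.
saved = json.dumps(reply_blocks)
restored = json.loads(saved)
print(restored == reply_blocks)  # True
```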

The ask function saves every block, because it adds response.content, Claude's whole reply, to the list. To show people only the answer, pick out the text blocks:

python
for block in response.content:
    if block.type == "text":
        print(block.text)

Don't change what you've already sent

During a conversation, keep three things the same:

  • Every message in the list, including Claude's replies
  • The system prompt
  • Any tools, which are functions that Claude can use

If your app changes one of these, Claude's saved thinking no longer matches the conversation. On some models, including Claude Opus 5.6, the API can then return a 400 error instead of a reply. If your app needs to change one of these, see what to do instead.
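One way to catch an accidental change before the API does is to compare each request with the previous one. ConversationGuard is a hypothetical helper, not part of the Claude API or SDK, and this sketch assumes one guard per conversation:

```python
import copy


class ConversationGuard:
    """Hypothetical helper: allow new messages, reject changes to sent ones."""

    def __init__(self):
        self.last_request = None

    def check(self, system, tools, messages):
        if self.last_request is not None:
            old_system, old_tools, old_messages = self.last_request
            if system != old_system:
                raise ValueError("The system prompt changed.")
            if tools != old_tools:
                raise ValueError("The tools changed.")
            # The new list must start with everything sent last time.
            if messages[:len(old_messages)] != old_messages:
                raise ValueError("An earlier message changed.")
        # Keep a deep copy so later edits to the originals are detected.
        self.last_request = copy.deepcopy((system, tools, messages))


guard = ConversationGuard()
messages = [{"role": "user", "content": "Can I still return it?"}]
guard.check("Answer questions about returns.", [], messages)

messages[0]["content"] = "Can I exchange it?"  # Edits a message already sent.
try:
    guard.check("Answer questions about returns.", [], messages)
except ValueError as error:
    print(error)  # An earlier message changed.
```

The guard only knows about messages it has already checked, so it won't notice an edit to Claude's newest reply made before the next check.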

If an earlier message is wrong, put the correction in the next message. For example, Leo might realize that he gave the wrong order number. The app keeps Leo's first message as it is, and Leo gives the right number in his next message.
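As a sketch, the list might look like this after the correction. Claude's reply (shortened to a plain string) and the corrected order number 4812 are made up for illustration:

```python
history = [
    {"role": "user",
     "content": "My rain jacket from order 4821 was delivered on November 2. "
                "It's unworn, but a size too small."},
    # Made-up reply, shortened to a plain string.
    {"role": "assistant", "content": "Sorry about the fit. How can I help?"},
]

# Add the correction as a new message. 4812 is a hypothetical order number.
history.append({"role": "user",
                "content": "Sorry, the order number is 4812, not 4821."})

print("4821" in history[0]["content"])  # True: the first message is unchanged
print(len(history))                     # 3
```

In the app, passing Leo's correction to ask adds it to the list in the same way.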