Set up Claude in Amazon Bedrock

Get a first reply from Claude in Amazon Bedrock, with the usage billed to your own AWS account.

25 min · Claude Platform

With Claude in Amazon Bedrock, you call Claude from your own AWS account. You use your AWS sign-in, and the usage goes on your AWS bill. One short Python file gets you a first reply from Claude. You don't need an Anthropic API key.

Amazon Bedrock gives your code two web addresses for reaching Claude, called endpoints. This page uses the one named bedrock-mantle. If you're building a new app, consider the other one, bedrock-runtime, first. AWS recommends it for most new apps, and some Claude models are available only there.

Before you start, you need an AWS account, Python 3.10 or later, and the AWS CLI. The AWS CLI is the tool for using AWS from a terminal.
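
If you're not sure what's installed, a short script can check the two local tools. This is a minimal sketch: the function missing_prerequisites is a hypothetical name, and it assumes the AWS CLI is installed as a command named aws on your PATH. It doesn't check your AWS account or which version of the CLI you have.

```python
import shutil
import sys


# Hypothetical helper, not part of any SDK.
def missing_prerequisites(version=sys.version_info, find=shutil.which):
    """Return the local tools that still need installing."""
    missing = []
    # Compare only the major and minor version numbers.
    if tuple(version[:2]) < (3, 10):
        missing.append("Python 3.10 or later")
    # Assumption: the CLI is on your PATH under the name "aws".
    if find("aws") is None:
        missing.append("the AWS CLI")
    return missing


print(missing_prerequisites() or "Python and the AWS CLI are ready")
```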

Get permission to call Claude

On this page, you sign in as a role to call Claude. A role is a set of permissions in an AWS account. The role is created through IAM Identity Center, AWS's sign-in service, which is also where you sign in as that role.

The steps below are for whoever administers your AWS account. If that isn't you, send them to your admin. If you've never set up IAM Identity Center, start with AWS's getting started guide for IAM Identity Center.

  1. Create a permission set. A permission set holds the policies that list what a role may do. Follow AWS's steps to create a permission set, then add the AWS managed policy AmazonBedrockMantleInferenceAccess to it. AWS provides this policy to allow calls to Claude in Amazon Bedrock.

  2. Add these permissions for AWS Marketplace, AWS's software store, to the same permission set:

    • aws-marketplace:Subscribe
    • aws-marketplace:Unsubscribe
    • aws-marketplace:ViewSubscriptions

    The first call to each Claude model in an account can start a subscription to that model through AWS Marketplace, and that call needs these permissions. The account also needs a payment method set up for AWS Marketplace purchases. These permissions are needed only for a model's first use in an account. Once the account is subscribed to every model it will use, you can remove them from the permission set.

  3. Assign the permission set to the person who will call Claude. Do this in the AWS account they'll call Claude from, following AWS's steps to assign access to AWS accounts. Assigning it creates the role in that account, named after the permission set.
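
One way to add the three AWS Marketplace permissions from step 2 is as the permission set's inline policy. This minimal sketch prints such a policy as JSON. The three actions come from step 2. The function name marketplace_policy is hypothetical, and the "*" resource is an assumption, so check it against your organization's rules before you use it.

```python
import json


# Hypothetical helper that builds an IAM policy document.
def marketplace_policy():
    """Return a policy that allows the three AWS Marketplace actions."""
    return {
        "Version": "2012-10-17",  # IAM policy language version
        "Statement": [{
            "Effect": "Allow",
            "Action": [
                "aws-marketplace:Subscribe",
                "aws-marketplace:Unsubscribe",
                "aws-marketplace:ViewSubscriptions",
            ],
            # Assumption: the actions aren't narrowed to specific resources.
            "Resource": "*",
        }],
    }


print(json.dumps(marketplace_policy(), indent=2))
```

Keeping these actions in their own policy makes them easy to remove once the subscriptions are complete.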

Sign in from your terminal

Ask your admin for the details you need to sign in:

  • The AWS account to use.
  • The name of the role.
  • The IAM Identity Center start URL, the web address where you sign in.
  • The AWS Region that hosts IAM Identity Center. A Region is one of the places where AWS runs its services.

You sign in as the role with the AWS CLI. If you don't have it yet, install the AWS CLI first. Then work through these steps in order.

  1. Set up a sign-in profile. A profile is a named set of sign-in settings that the CLI saves. Run this command:

    bash
    aws configure sso

    It asks its questions one at a time. Answer the first ones like this:

    1. For the session name, enter any short name, such as my-sso.
    2. For the start URL, enter the one your admin gave you.
    3. For the Region that hosts IAM Identity Center, enter the one your admin gave you.
    4. For the registration scopes, enter sso:account:access.

    Next the command opens your browser, and you sign in there. If the browser doesn't open, follow the instructions the command prints. When the command lists AWS accounts and then roles, pick the account and the role your admin named.

    At the end it asks for these settings:

    1. For the profile's Region, enter us-east-1, which is US East (N. Virginia).
    2. For the output format, enter json.
    3. For the profile name, enter default. The CLI uses the default profile when a command doesn't name one, so the commands below run as written.

  2. Sign in.

    bash
    aws sso login

    Your browser opens. Finish signing in there, and the terminal prints a line that starts "Successfully logged into Start URL". The CLI now holds your credentials. Credentials are short-lived keys that prove to AWS who you are. When they expire, run this command again.

  3. Check which account and role you're signed in as.

    bash
    aws sts get-caller-identity

    In the output, Account should be the ID of your AWS account. Arn is AWS's full name for the role you're signed in as, and it should include the name of the role you picked. If either is wrong, run aws configure sso again and pick the right account and role.
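
The CLI saves your answers from step 1 in the file .aws/config in your home folder. This minimal sketch checks text in that format against the answers this page asks for. The function check_profile is hypothetical, the account ID, role name, and start URL in the sample are placeholders, and the sample's layout is an assumption about what your version of the CLI writes.

```python
import configparser

# Assumed layout of the config file. The account ID, role name,
# and start URL are placeholders, not real values.
SAMPLE = """
[default]
sso_session = my-sso
sso_account_id = 111122223333
sso_role_name = ExampleRole
region = us-east-1
output = json

[sso-session my-sso]
sso_start_url = https://example.com/start
sso_region = us-east-1
sso_registration_scopes = sso:account:access
"""


# Hypothetical helper, not part of the AWS CLI.
def check_profile(config_text):
    """Return a list of settings that don't match this page's answers."""
    config = configparser.ConfigParser(interpolation=None)
    config.read_string(config_text)
    if not config.has_section("default"):
        return ["no default profile"]

    profile = config["default"]
    problems = []
    for key, expected in (("region", "us-east-1"), ("output", "json")):
        if profile.get(key) != expected:
            problems.append(f"{key} should be {expected}")

    # The profile points to a session section by name.
    session = f"sso-session {profile.get('sso_session')}"
    if not config.has_section(session):
        problems.append("no session for the default profile")
    elif config[session].get("sso_registration_scopes") != "sso:account:access":
        problems.append("scopes should be sso:account:access")
    return problems


print(check_profile(SAMPLE))  # prints []
```

To check your own setup, pass in the contents of your config file instead of SAMPLE. An empty list means the settings match.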

Get a first reply

Now send Claude one request from Python.

  1. Install Anthropic's Python SDK, with its Amazon Bedrock support. The SDK is Anthropic's library for calling Claude from code.

    bash
    pip install -U "anthropic[bedrock]"

  2. Save this file as first_reply.py.

    python
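    from anthropic import AnthropicBedrockMantle
    
    # The client finds your AWS credentials itself, so no key goes here.
    client = AnthropicBedrockMantle(
        aws_region="us-east-1",
    )
    
    # Send one user message to Claude Sonnet 5.
    message = client.messages.create(
        model="anthropic.claude-sonnet-5",
        max_tokens=1024,  # upper limit on the length of the reply
        messages=[{
            "role": "user",
            "content": "Hello, Claude",
        }],
    )
    
    # The reply is a list of content blocks. Print the text ones.
    for block in message.content:
        if block.type == "text":
            print(block.text)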

    The file creates a client, the object your code sends requests through. The client is for Claude in Amazon Bedrock in us-east-1, the Region you gave your profile.

    The client finds your AWS credentials by itself, including the ones from your IAM Identity Center sign-in, so no key goes in the file.

    The file then sends one message, "Hello, Claude", to Claude Sonnet 5. The model line names that model by its model ID. Last, the file prints the text of Claude's reply.

  3. Run the file.

    bash
    python first_reply.py

    Claude's reply prints in your terminal. If Python stops with an error instead, go to "If the request fails" below.

  4. Check the account again. In the same terminal, run aws sts get-caller-identity. It shows which account and role you're signed in as. The usage goes on your AWS bill, so make sure the account is the one your admin named.
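
You can also make this check from Python before sending requests. This minimal sketch runs the same command and compares its Account and Arn fields with the values your admin gave you. The function names are hypothetical, and the account ID, role name, and Arn in the sample are placeholders.

```python
import json
import subprocess


# Hypothetical helper that runs the AWS CLI and parses its JSON output.
def get_identity():
    result = subprocess.run(
        ["aws", "sts", "get-caller-identity", "--output", "json"],
        capture_output=True,
        text=True,
        check=True,  # raise an error if the command fails
    )
    return json.loads(result.stdout)


# Hypothetical helper: the account must match exactly,
# and the Arn must include the role's name.
def identity_matches(identity, account_id, role_name):
    return identity["Account"] == account_id and role_name in identity["Arn"]


# Placeholder values standing in for real command output.
sample = {
    "Account": "111122223333",
    "Arn": "arn:aws:sts::111122223333:assumed-role/ExampleRole/example-user",
}
print(identity_matches(sample, "111122223333", "ExampleRole"))  # prints True
```

For a real check, pass get_identity() in place of sample, along with your own account ID and role name.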

If the request fails

When a request fails, the SDK raises an error, which Python prints in the terminal. Look in that output for PermissionDeniedError or NotFoundError.
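
Your code can also catch these errors and print a hint. This minimal sketch catches APIStatusError, the SDK's parent class for both errors, and reads its status. The function names and hint wording are hypothetical. It only covers requests that AWS answered, so an error raised before the request is sent isn't caught here.

```python
# Hypothetical hints that summarize the fixes on this page.
HINTS = {
    403: "Run aws sso login, then check the role's permissions.",
    404: "Check the model ID.",
}


def hint_for_status(status):
    """Return a next step for the status AWS sent back."""
    return HINTS.get(status, "Look up the Amazon Bedrock error code.")


def send_hello():
    """Send the request from first_reply.py and print a hint if it fails."""
    # Imported here so hint_for_status can be used without the SDK.
    from anthropic import AnthropicBedrockMantle, APIStatusError

    client = AnthropicBedrockMantle(aws_region="us-east-1")
    try:
        return client.messages.create(
            model="anthropic.claude-sonnet-5",
            max_tokens=1024,
            messages=[{"role": "user", "content": "Hello, Claude"}],
        )
    except APIStatusError as error:
        print(f"Status {error.status_code}: {hint_for_status(error.status_code)}")
        raise  # keep the full error visible too
```

Call send_hello() to send the request. Raising the error again after the hint keeps AWS's own message in the output.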

A permission error

PermissionDeniedError means AWS refused the request with status 403. A status is the number a server sends back to say how a request went. The credentials you sent aren't allowed to make this request. Try these fixes in order:

  1. Sign in again, because your sign-in may have expired. Run aws sso login, then run first_reply.py again.
  2. Ask your admin to check that the role and the account have everything listed under "Get permission to call Claude."
  3. If this is the first call to Claude Sonnet 5 in your account, wait 2 minutes after the permissions are in place, then run first_reply.py again. The subscription to the model can take up to 2 minutes to complete, and calls may be refused until it's done.
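
Instead of waiting by hand in fix 3, you can retry the request for those 2 minutes. This is a minimal sketch. The function names are hypothetical, and five attempts 30 seconds apart is an assumed schedule chosen to span 2 minutes.

```python
import time


# Hypothetical helper. The default schedule is an assumption:
# 5 attempts with 4 waits of 30 seconds covers 2 minutes.
def retry_when_refused(send, refused_error, attempts=5, wait_seconds=30):
    """Call send(), retrying while it raises refused_error."""
    for attempt in range(1, attempts + 1):
        try:
            return send()
        except refused_error:
            if attempt == attempts:
                raise  # still refused, so waiting isn't the fix
            time.sleep(wait_seconds)


def first_reply_with_retries():
    """Send the request from first_reply.py, retrying on a 403."""
    # Imported here so retry_when_refused can be used without the SDK.
    from anthropic import AnthropicBedrockMantle, PermissionDeniedError

    client = AnthropicBedrockMantle(aws_region="us-east-1")
    return retry_when_refused(
        lambda: client.messages.create(
            model="anthropic.claude-sonnet-5",
            max_tokens=1024,
            messages=[{"role": "user", "content": "Hello, Claude"}],
        ),
        PermissionDeniedError,
    )
```

Call first_reply_with_retries() to send the request. Retrying helps only while a subscription is finishing. If the error remains after the last attempt, go back to fixes 1 and 2.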

A not-found error

NotFoundError means AWS answered with status 404 because it couldn't find something the request named. Check the model ID in first_reply.py. Model IDs for Claude in Amazon Bedrock start with the prefix "anthropic.", and this one must read exactly anthropic.claude-sonnet-5.

Any other error

Look up any other error on AWS's page of Amazon Bedrock error codes.

Where to go next

Next, take the course Claude Platform 101, which teaches you how to build on the Claude Platform. Several of its lessons have Python samples that create their client with anthropic.Anthropic().

In those samples, use the import, the client line, and the model ID from first_reply.py instead. Some of the course's samples use features that Claude in Amazon Bedrock doesn't support. The Claude in Amazon Bedrock docs page lists those features.
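
To avoid making the same three changes in every sample, you could keep them in one small file. This is a minimal sketch: the file name bedrock_setup.py and the names MODEL, make_client, and ask are hypothetical, while the client, Region, and model ID come from first_reply.py.

```python
# bedrock_setup.py (hypothetical file name and helper names)

MODEL = "anthropic.claude-sonnet-5"  # model ID from first_reply.py


def make_client():
    """Use this where a sample calls anthropic.Anthropic()."""
    # Imported here so the SDK loads only when a client is created.
    from anthropic import AnthropicBedrockMantle

    return AnthropicBedrockMantle(aws_region="us-east-1")


def ask(client, prompt):
    """Send one user message and return the text of Claude's reply."""
    message = client.messages.create(
        model=MODEL,
        max_tokens=1024,
        messages=[{"role": "user", "content": prompt}],
    )
    # Join the text blocks and skip any other block types.
    return "".join(
        block.text for block in message.content if block.type == "text"
    )
```

In a course sample saved in the same folder, import MODEL and make_client from bedrock_setup, create the client with make_client(), and pass MODEL as the model.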