Claude Models on Google Cloud (Anthropic managed) lets you call Claude through your own Google Cloud project. Anthropic operates the Claude API. Google Cloud handles access, so you sign in with your Google credentials. Once the project is set up and your account has access, a first reply takes a few lines of Python. Claude Code can use the same project too, with three variables in its settings file.
Check which service you have
Google Cloud offers Claude as two services, and each has its own setup. The steps here are for Anthropic managed. The other service is Google managed, where Google operates Claude models as part of Google Cloud's Agent Platform. To tell which service you have, look in this table for something you already use.

| What you already have | Your service |
|---|---|
| The Python SDK client `AnthropicGoogleCloud` in your code | Anthropic managed |
| The host `claude.googleapis.com` in your request URLs | Anthropic managed |
| The option labeled Anthropic managed, on the Claude Platform page of the Google Cloud console | Anthropic managed |
| The Python SDK client `AnthropicVertex` in your code | Google managed |
| An Agent Platform host, such as `aiplatform.googleapis.com`, in your request URLs | Google managed |
| Claude models, on the Model Garden page of the Google Cloud console | Google managed |

If what you have points to Google managed, follow Set up Claude on Google Cloud (Google managed) instead.
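
If you have existing code, the client and host rows of the table can be checked with a text search. This is a minimal sketch: `detect_services` is a hypothetical helper, and it can't see the two console-page rows.

```python
# Client names and hosts taken from the table.
MARKERS = {
    "Anthropic managed": ("AnthropicGoogleCloud", "claude.googleapis.com"),
    "Google managed": ("AnthropicVertex", "aiplatform.googleapis.com"),
}


def detect_services(source: str) -> list[str]:
    """Hypothetical helper: list each service whose markers appear in source."""
    return sorted(
        service
        for service, markers in MARKERS.items()
        if any(marker in source for marker in markers)
    )


print(detect_services("from anthropic import AnthropicVertex"))  # ['Google managed']
```

It returns a list because one codebase can call both services.
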
What you need, and what it costs
You need these before you start:
- A Google Cloud project.
- The gcloud CLI, installed.
- Python 3.10 or later, if you'll call Claude from Python.
- Claude Code, version 2.1.307 or later, if you'll use it. To check your version, run `claude --version`, and to update, run `claude update`.

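
Compare versions as numbers, not as text: 2.1.99 is older than 2.1.307, even though it sorts later as a string. A minimal sketch of both version checks follows. The helper names are hypothetical, and it assumes the output of `claude --version` contains a three-part number.

```python
import re
import sys

MIN_PYTHON = (3, 10)
MIN_CLAUDE_CODE = (2, 1, 307)


def parse_version(text):
    """Hypothetical helper: return the first X.Y.Z in text as integers."""
    # Assumption: the version output contains a three-part number.
    match = re.search(r"(\d+)\.(\d+)\.(\d+)", text)
    if match is None:
        raise ValueError("no version number found")
    return tuple(int(part) for part in match.groups())


def claude_code_ok(version_output):
    """Tuples compare element by element, so 99 correctly sorts below 307."""
    return parse_version(version_output) >= MIN_CLAUDE_CODE


print("Python is new enough:", sys.version_info[:2] >= MIN_PYTHON)
print("2.1.99 is new enough:", claude_code_ok("2.1.99"))  # False
```
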
If you've just installed the gcloud CLI, sign it in with `gcloud auth login` or `gcloud init`. That's the gcloud CLI's own login, and step 2 of "Give yourself access" needs it. Application Default Credentials, which the SDK client uses, are a separate sign-in that comes in step 3.
You don't need an Anthropic API key, because this service doesn't use API keys.
Usage is billed. Billing goes through Google Cloud Marketplace, so the charges appear on your Google Cloud bill and Anthropic doesn't send a separate invoice. What you use while you follow this page is billed too, including your Claude Code prompts.
The commands below use placeholder values. Replace `my-project-id` with your project ID, `you@example.com` with your Google account, and `wrkspc_01AbCdEf23GhIj` with your workspace ID, which the next section explains.
Get the project ready, once
Setup creates a new Anthropic organization for your Google Cloud project. It's separate from any Anthropic organization your company already has. The new organization starts with one workspace, the Default Workspace, and everyone who calls this service needs that workspace's ID.
An admin usually does this part. If yours already has, ask them for the workspace ID and go on to "Give yourself access."
If you have an existing discount, contact your Anthropic or Google Cloud account representative before you start. Discounts can't be applied to past usage.
Then follow the steps in Set up your account in the docs. That section lists the permissions you need. The steps take you from subscribing in Google Cloud Marketplace to copying the workspace ID, which starts with `wrkspc_`. Pass the ID on to your developers.
You subscribe in Marketplace only once. To add another project, repeat the steps in that project, starting from step 2. If a step fails, see troubleshooting account setup.
Give yourself access
Each developer who calls Claude does these steps in their own terminal, in order. If you only want Claude Code, do steps 1 to 3, then go on to "Connect Claude Code." Claude Code reads your project ID and workspace ID from its own settings file.

1. Set your project in gcloud.

   ```bash
   gcloud config set project my-project-id
   ```

   To see the project gcloud is using, run `gcloud config get-value project`.

2. Grant your account `roles/claude.user`. The identity that makes the calls needs this role on the project.

   ```bash
   gcloud projects add-iam-policy-binding \
     my-project-id \
     --member="user:you@example.com" \
     --role="roles/claude.user"
   ```

   You need permission to change the project's IAM policy to run this command. Without it, ask your admin to run the command for your account.

3. Sign in with Application Default Credentials (ADC). The SDK client gets its Google access token from ADC. For local development, run this command:

   ```bash
   gcloud auth application-default login
   ```

   To check that ADC works, run `gcloud auth application-default print-access-token`.

4. Set two environment variables. The SDK client needs your project ID and your workspace ID.

   ```bash
   export ANTHROPIC_GOOGLE_CLOUD_PROJECT="my-project-id"
   export ANTHROPIC_GOOGLE_CLOUD_WORKSPACE_ID="wrkspc_01AbCdEf23GhIj"
   ```

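
A quick check can catch a missing variable or a placeholder you forgot to replace before you send a billed request. This is a minimal sketch: `env_problems` is a hypothetical helper, and it checks only the shape of the values, not whether they're valid on Google Cloud.

```python
import os
from collections.abc import Mapping

PROJECT_VAR = "ANTHROPIC_GOOGLE_CLOUD_PROJECT"
WORKSPACE_VAR = "ANTHROPIC_GOOGLE_CLOUD_WORKSPACE_ID"
PLACEHOLDERS = {"my-project-id", "wrkspc_01AbCdEf23GhIj"}


def env_problems(env: Mapping[str, str]) -> list[str]:
    """Hypothetical helper: describe what looks wrong with the two variables."""
    problems = []
    for name in (PROJECT_VAR, WORKSPACE_VAR):
        value = env.get(name, "")
        if not value:
            problems.append(f"{name} is not set")
        elif value in PLACEHOLDERS:
            problems.append(f"{name} still holds the placeholder value")
    # Workspace IDs start with wrkspc_; a project ID pasted here won't.
    workspace = env.get(WORKSPACE_VAR, "")
    if workspace and not workspace.startswith("wrkspc_"):
        problems.append(f"{WORKSPACE_VAR} doesn't start with wrkspc_")
    return problems


for problem in env_problems(os.environ):
    print(problem)
```

Run it in the terminal where you exported the variables. No output means it found nothing wrong.
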
Get a first reply
One request from Python shows that the whole setup works. Stay in the terminal where you set the two variables.

1. Install the SDK with its Google Cloud extra.

   ```bash
   pip install -U "anthropic[google_cloud]"
   ```

2. Save this file as `first_reply.py`. It creates the client, which resolves your Google credentials itself. Then it sends one request and prints what comes back.

   ```python
   from anthropic import AnthropicGoogleCloud

   client = AnthropicGoogleCloud()

   message = client.messages.create(
       model="claude-opus-5-5",
       max_tokens=1024,
       messages=[{
           "role": "user",
           "content": "Hello, Claude",
       }],
   )
   print(message)
   ```

3. Run the file.

   ```bash
   python first_reply.py
   ```

   The whole message prints in your terminal, with Claude's reply in its `content`. If you get an error instead, go to the next section.

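
To print only the reply, read it out of the message's content. This minimal sketch assumes `content` is a list of blocks, as on the Claude API, where text blocks have `type` set to `"text"` and a `text` field. `reply_text` is a hypothetical helper, and the sample message is a stand-in so the snippet runs without a request.

```python
from types import SimpleNamespace


def reply_text(message) -> str:
    """Hypothetical helper: join the text blocks of a message."""
    # Assumption: content is a list of blocks, and text blocks carry .text.
    return "".join(
        block.text for block in message.content if block.type == "text"
    )


# Stand-in for the object that client.messages.create returns.
sample = SimpleNamespace(content=[SimpleNamespace(type="text", text="Hello!")])
print(reply_text(sample))  # Hello!
```

To use it, copy the function into `first_reply.py` and change the last line to `print(reply_text(message))`.
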
Check that the reply came through the project you meant. The client reads the project ID from `ANTHROPIC_GOOGLE_CLOUD_PROJECT`. Run `echo "$ANTHROPIC_GOOGLE_CLOUD_PROJECT"` in the same terminal. The value should be the ID of the project that you or your admin got ready. The project set in gcloud can be a different one, so check the variable.
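
To see both projects side by side, a short script can read the variable and ask gcloud for its own setting. This is a minimal sketch with hypothetical helper names, assuming `gcloud` is on your `PATH`.

```python
import os
import subprocess


def gcloud_project() -> str:
    """Return the project that gcloud is configured to use."""
    # Assumption: gcloud is installed and on PATH.
    result = subprocess.run(
        ["gcloud", "config", "get-value", "project"],
        capture_output=True, text=True, check=True,
    )
    return result.stdout.strip()


def describe_projects(sdk_project: str, cli_project: str) -> str:
    """Hypothetical helper: say which project the SDK client will use."""
    if not sdk_project:
        return "ANTHROPIC_GOOGLE_CLOUD_PROJECT is not set"
    if sdk_project == cli_project:
        return f"SDK client and gcloud both use {sdk_project}"
    return f"SDK client uses {sdk_project}, gcloud uses {cli_project}"


def report() -> str:
    """Compare this terminal's variable with the gcloud setting."""
    sdk_project = os.environ.get("ANTHROPIC_GOOGLE_CLOUD_PROJECT", "")
    return describe_projects(sdk_project, gcloud_project())
```

Call `print(report())` from the same terminal. A mismatch isn't an error on its own, but it's worth confirming that the role from step 2 is on the project the SDK client uses.
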
To see the same request without the SDK, read the cURL sample.
If the first request fails
Two common errors are a permission error and a model that isn't available.
If the client says the workspace ID is missing, set both variables again in this terminal, as in step 4 of "Give yourself access." For rate limits, contact Anthropic Support.
A permission error
Google Cloud returns an HTTP 403 error when the caller lacks permission. Check two things on the project you're calling:
- `claude.googleapis.com` is enabled. Run `gcloud services list --enabled --project=my-project-id` and look for its name.
- Your account has `roles/claude.user` or `roles/claude.admin`.

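
Both checks can be scripted. This minimal sketch uses hypothetical helper names and reads the policy with `gcloud projects get-iam-policy`, which assumes you're allowed to view it. It finds only roles granted directly to your account on the project, so a role you hold through a group, folder, or organization won't show up.

```python
import json
import subprocess

CLAUDE_ROLES = {"roles/claude.user", "roles/claude.admin"}


def gcloud(*args: str) -> str:
    """Run a gcloud command and return its output. Assumes gcloud is on PATH."""
    result = subprocess.run(
        ["gcloud", *args], capture_output=True, text=True, check=True
    )
    return result.stdout


def service_enabled(listing: str) -> bool:
    """Look for the service name as a whole word in the services listing."""
    return "claude.googleapis.com" in listing.split()


def has_claude_role(policy: dict, member: str) -> bool:
    """Check direct bindings only; group and inherited grants are not seen."""
    return any(
        binding["role"] in CLAUDE_ROLES and member in binding.get("members", [])
        for binding in policy.get("bindings", [])
    )


def check_project(project: str, account: str) -> tuple[bool, bool]:
    """Hypothetical helper: return (service enabled, role granted)."""
    listing = gcloud("services", "list", "--enabled", f"--project={project}")
    policy = json.loads(
        gcloud("projects", "get-iam-policy", project, "--format=json")
    )
    return service_enabled(listing), has_claude_role(policy, f"user:{account}")
```

For example, call `check_project("my-project-id", "you@example.com")` with your own values.
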
A new grant or a newly enabled service can take a moment to apply. If both checks pass, wait a moment and run `first_reply.py` again.
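
The wait can also happen in code, with a fixed-delay retry. This is a minimal sketch: `retry_on` is a hypothetical helper, and three attempts 20 seconds apart is an arbitrary choice, not a documented propagation time.

```python
import time


def retry_on(call, error_type, attempts=3, delay_s=20.0, sleep=time.sleep):
    """Hypothetical helper: retry call() while it raises error_type."""
    # Assumption: 3 attempts and 20 s are illustrative values only.
    for attempt in range(1, attempts + 1):
        try:
            return call()
        except error_type:
            if attempt == attempts:
                raise  # Out of attempts: let the caller see the real error.
            sleep(delay_s)
```

Pass the request as a function with no arguments, and the exception to retry on. Assuming the client raises a 403 as `anthropic.PermissionDeniedError`, as it does for the Claude API, that class is the one to pass. Keep the attempt count small, because a missing grant never fixes itself.
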
A model that isn't available
You get an HTTP 404 `not_found_error` when you request a model that your Anthropic organization doesn't have access to. The SDK client raises it as `NotFoundError`. A model ID that doesn't exist gets the same error, so start by checking the `model` value in `first_reply.py`. You can look up the models and their IDs in the docs, and Anthropic Support handles Claude itself, including models and API errors.
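
A script can turn these status codes into a next step. This minimal sketch assumes SDK errors carry a `status_code` attribute, as `anthropic.APIStatusError` does for the Claude API, and that rate limits arrive as HTTP 429. `hint_for` is a hypothetical helper.

```python
HINTS = {
    403: "Check that claude.googleapis.com is enabled and that you have "
         "roles/claude.user or roles/claude.admin.",
    404: "Check the model ID, then whether your organization has access to it.",
    # Assumption: rate limits are reported as HTTP 429.
    429: "Contact Anthropic Support about rate limits.",
}


def hint_for(error: Exception) -> str:
    """Hypothetical helper: suggest a next step for a failed request."""
    # Assumption: the error exposes the HTTP status as status_code.
    status = getattr(error, "status_code", None)
    return HINTS.get(status, "No hint for this error; read its message.")
```

To use it, add `import anthropic`, wrap the request in `try`, catch `anthropic.APIStatusError`, and print the hint next to the error itself.
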
Run any Claude API sample
To run a Claude API sample on this service, replace its import and its client constructor. The model ID stays the same, because this service uses the same model IDs as the Claude API. A sample that uses a feature this service doesn't support won't run, so check the short list of features not supported first.
Say a sample written for the Claude API looks like this:

```python
import anthropic

client = anthropic.Anthropic()

message = client.messages.create(
    model="claude-opus-5-5",
    max_tokens=1024,
    messages=[{
        "role": "user",
        "content": "Hello, Claude",
    }],
)
print(message)
```

After the swap, only the import and the client have changed:

```python
from anthropic import AnthropicGoogleCloud

client = AnthropicGoogleCloud()

message = client.messages.create(
    model="claude-opus-5-5",
    max_tokens=1024,
    messages=[{
        "role": "user",
        "content": "Hello, Claude",
    }],
)
print(message)
```

The swap is enough because the new client takes care of what differs. A request to this service differs from a Claude API request in three ways.

| What differs | On Anthropic managed |
|---|---|
| Base URL | A project-scoped URL, in place of `https://api.anthropic.com` |
| Authentication | An `Authorization: Bearer` header with a Google access token. Don't send an `x-api-key` header. |
| Workspace | The workspace ID is part of the URL. Don't send an `anthropic-workspace-id` header. |

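
The three differences can be sketched as plain functions, which may help if you write your own HTTP code. This is an illustration, not the SDK client's implementation: both function names are hypothetical, the URL shape is the one this page gives for the service, and keeping all other headers unchanged is an assumption.

```python
# The two headers the table says not to send.
DROPPED_HEADERS = {"x-api-key", "anthropic-workspace-id"}


def base_url(project: str, workspace: str) -> str:
    """Hypothetical helper: put the project and workspace ID in the URL."""
    return (
        f"https://claude.googleapis.com/v1/projects/{project}"
        f"/locations/global/workspaces/{workspace}/invoke"
    )


def managed_headers(headers: dict[str, str], token: str) -> dict[str, str]:
    """Hypothetical helper: swap API-key auth for a Google access token."""
    # Assumption: every other header carries over unchanged.
    kept = {
        name: value
        for name, value in headers.items()
        if name.lower() not in DROPPED_HEADERS
    }
    kept["Authorization"] = f"Bearer {token}"
    return kept


print(base_url("my-project-id", "wrkspc_01AbCdEf23GhIj"))
print(managed_headers({"x-api-key": "unused"}, "ACCESS_TOKEN"))
```

Header names are compared in lowercase because HTTP treats them as case-insensitive.
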
The client builds the base URL from your project, location, and workspace ID, in this shape:

```text
https://claude.googleapis.com/v1/projects/{project}/locations/global/workspaces/{workspace}/invoke
```

Connect Claude Code
Claude Code can reach Claude models through the same project. Its usage is billed through Google Cloud Marketplace, like any other request to this service. You don't need to log in to an Anthropic account, or to log out of one. To connect it, follow these steps in order.

1. Check your Google sign-in. Make sure that at step 3 of "Give yourself access" you signed in with the account that has `roles/claude.user`, because Claude Code uses those Application Default Credentials. If you used another account, run that step's command again and sign in with the right one.

2. Add three variables to your settings file. They go in the `env` block of your user settings file, `~/.claude/settings.json`. If the file already exists, keep its other settings and put the three variables in its `env` block, adding the block if it has none. If the file doesn't exist, create it with this content, using your own project ID and workspace ID:

   ```json
   {
     "env": {
       "CLAUDE_CODE_USE_ANTHROPIC_GOOGLE_CLOUD": "1",
       "ANTHROPIC_GOOGLE_CLOUD_PROJECT": "my-project-id",
       "ANTHROPIC_GOOGLE_CLOUD_WORKSPACE_ID": "wrkspc_01AbCdEf23GhIj"
     }
   }
   ```

   The first variable sends Claude Code's model requests to this service, and the other two name your project and workspace. For a team, put the same `env` block in a managed settings file on each developer's machine, as the docs on setting up Claude Code for a team explain.

3. Start Claude Code and check the provider. Run `claude`, then run `/status` at the Claude Code prompt. The `API provider` line contains `on Google Cloud`. Check that the `GCP project` and `Workspace ID` lines show the IDs you just saved. If Claude Code asks you to log in, or `/status` shows another provider or no `API provider` line, make the checks after these steps before you go on.

4. Send Claude Code a prompt. A short one, such as `Hello, Claude`, is enough. A reply confirms that your credentials and IAM role work. If you get an error instead, look up its message and fix in the Claude Code troubleshooting docs. If `GOOGLE_APPLICATION_CREDENTIALS` is set, Claude Code uses the file it names and ignores your sign-in, even when a reply comes back. In that case, exit Claude Code, run `unset GOOGLE_APPLICATION_CREDENTIALS` in the same terminal, and start it again.

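
The settings edit in step 2 can be scripted so that existing settings survive. This is a minimal sketch: `add_claude_env` is a hypothetical helper, and it assumes the file, if it exists, holds a plain JSON object.

```python
import json
from pathlib import Path


def add_claude_env(path: Path, project: str, workspace: str) -> None:
    """Hypothetical helper: merge the three variables into a settings file."""
    # Assumption: an existing file is a valid JSON object.
    settings = json.loads(path.read_text(encoding="utf-8")) if path.exists() else {}
    # Create the env block if it's missing, and keep any variables already in it.
    settings.setdefault("env", {}).update({
        "CLAUDE_CODE_USE_ANTHROPIC_GOOGLE_CLOUD": "1",
        "ANTHROPIC_GOOGLE_CLOUD_PROJECT": project,
        "ANTHROPIC_GOOGLE_CLOUD_WORKSPACE_ID": workspace,
    })
    path.parent.mkdir(parents=True, exist_ok=True)
    path.write_text(json.dumps(settings, indent=2) + "\n", encoding="utf-8")
```

Call it as `add_claude_env(Path.home() / ".claude" / "settings.json", "my-project-id", "wrkspc_01AbCdEf23GhIj")` with your own IDs. It rewrites the whole file, so keep a copy first.
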
If step 3 asked you to log in, or `/status` showed another provider or no `API provider` line, check these things:
- `CLAUDE_CODE_USE_ANTHROPIC_GOOGLE_CLOUD` is `1`.
- `claude --version` prints 2.1.307 or later. If it's older, run `claude update`.
- `CLAUDE_CODE_USE_BEDROCK`, `CLAUDE_CODE_USE_FOUNDRY`, and `CLAUDE_CODE_USE_ANTHROPIC_AWS` aren't set. Remove them from your shell and your settings files. `CLAUDE_CODE_USE_VERTEX`, the Google managed switch, can stay set.

After you change a variable, restart Claude Code.
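
The variable checks can be run against both places a variable can live. This is a minimal sketch: `provider_problems` is a hypothetical helper, and it looks at one settings `env` block.

```python
from collections.abc import Mapping

SWITCH = "CLAUDE_CODE_USE_ANTHROPIC_GOOGLE_CLOUD"
# CLAUDE_CODE_USE_VERTEX is left out on purpose: it can stay set.
CONFLICTS = (
    "CLAUDE_CODE_USE_BEDROCK",
    "CLAUDE_CODE_USE_FOUNDRY",
    "CLAUDE_CODE_USE_ANTHROPIC_AWS",
)


def provider_problems(
    shell_env: Mapping[str, str], settings_env: Mapping[str, str]
) -> list[str]:
    """Hypothetical helper: list variables that may pick the wrong provider."""
    problems = []
    # Flag the switch if it's unset, or set to anything but 1 in either place.
    values = [env[SWITCH] for env in (shell_env, settings_env) if SWITCH in env]
    if not values or any(value != "1" for value in values):
        problems.append(f"{SWITCH} is not 1")
    for place, env in (("shell", shell_env), ("settings", settings_env)):
        problems += [f"remove {name} from {place}" for name in CONFLICTS if name in env]
    return problems


print(provider_problems({"CLAUDE_CODE_USE_BEDROCK": "1"}, {SWITCH: "1"}))
# ['remove CLAUDE_CODE_USE_BEDROCK from shell']
```

For a real check, pass `os.environ` and the `env` block you load from `~/.claude/settings.json`.
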
When you need them, these topics are in the Claude Code docs:
- Pinning model versions
- Which Claude Code features work on this service
Where to go next
Take Claude Platform 101 next. It teaches what `messages`, `max_tokens`, and models are. Then take Tool use with the Messages API.
Whenever a sample, in these courses or in the docs, creates an `anthropic.Anthropic()` client, swap its import and client before you run it. Skip any step that gets or stores an API key or checks for credit, because this service doesn't use API keys and bills through Google Cloud. Some lessons use TypeScript, and the docs list the package and client for each language.
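
For Python samples, the swap can be done with a text replacement. This is a minimal sketch: `swap_client` is a hypothetical helper, and it handles only a bare `import anthropic` line and a constructor with no arguments.

```python
import re


def swap_client(source: str) -> str:
    """Hypothetical helper: point a Claude API sample at this service."""
    # Assumption: the sample calls anthropic.Anthropic() with no arguments.
    swapped = source.replace("anthropic.Anthropic()", "AnthropicGoogleCloud()")
    new_import = "from anthropic import AnthropicGoogleCloud"
    # Keep the old import too if the sample still uses names like anthropic.X.
    if re.search(r"\banthropic\.", swapped):
        new_import = "import anthropic\n" + new_import
    return re.sub(
        r"^import anthropic$", new_import, swapped, count=1, flags=re.MULTILINE
    )


print(swap_client("import anthropic\nclient = anthropic.Anthropic()"))
```

The old import stays when needed so that a line such as `except anthropic.NotFoundError:` keeps working.
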
For Claude Code, take Claude Code 101, then Claude Code in action. Skip any step that logs in to an Anthropic account, because Claude Code reaches Claude through your project.
When you need them, these topics are in the docs: