When your company buys Claude through Google Cloud, Claude Code and Claude Desktop reach Claude through your own Google Cloud project. You sign in with Google Cloud credentials, so you don't need an Anthropic API key, and Google Cloud bills the usage.
Setup has three parts. Someone gets the project ready once, then each person gives themselves access. After that, you point the app you use at the project. You're done when Claude Code answers you and `/status` shows your project ID.
Google Cloud sells Claude as two services, and they're set up differently. So the first job is to check which one you have.
Check which service you have
The two services differ in who operates Claude. On Claude Models on Google Cloud (Google managed), Google operates the Claude models as part of Google Cloud's Agent Platform, formerly Vertex AI. Agent Platform is the part of Google Cloud that these steps work in: you turn on its API, you get one of its roles, and your usage is billed as Agent Platform usage. On the Anthropic managed service, Anthropic operates the Claude API.
To tell which one is yours, look at something you already have. The table shows what to look for.
| Where to look | Google managed | Anthropic managed |
|---|---|---|
| The Google Cloud console | Claude models in Model Garden | The option labeled Anthropic managed |
| The SDK client in your code | Its name contains `Vertex`, as in `AnthropicVertex` | Its name contains `GoogleCloud` |
Model Garden is the part of the Google Cloud console where each model has its own card.
Request URLs are a third sign. On Google managed, they point at an Agent Platform host, and the URL path contains `.../publishers/anthropic/models/{model}`. The overview of the two services lists the hosts.
If you have Anthropic managed, follow the Anthropic managed docs page instead. If you call `api.anthropic.com` with an API key, you use neither service.
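
The client-name and URL checks can be written as a small shell function. This is a minimal sketch: `which_service` is a hypothetical name, and it only matches the signs described in this section, so anything else comes back as unknown.

```bash
# Hypothetical helper: guess the service from an SDK client name or a request URL.
which_service() {
  case "$1" in
    */publishers/anthropic/models/*|*Vertex*)
      # Agent Platform URL path, or a client name such as AnthropicVertex
      echo "Google managed" ;;
    *GoogleCloud*)
      # Client name used with the Anthropic managed service
      echo "Anthropic managed" ;;
    *api.anthropic.com*)
      # Direct calls to Anthropic with an API key
      echo "neither service" ;;
    *)
      echo "unknown" ;;
  esac
}
```

For example, `which_service AnthropicVertex` prints `Google managed`. If you get `unknown`, check the Google Cloud console instead.
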
What you need, and what it costs
Have these ready before you start:
- A Google Cloud project with billing on, and its project ID
- The gcloud CLI, Google Cloud's command-line tool
- Claude Code, installed
Wherever a command below shows `YOUR-PROJECT-ID` or `PROJECT_ID`, replace it with your project ID.
If you've just installed the gcloud CLI, sign it in with `gcloud auth login` or `gcloud init`. That's the gcloud CLI's own login. Application Default Credentials, which Claude Code uses, are a separate sign-in that comes under "Give yourself access."
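
To confirm the two tools and the gcloud CLI's own login in one go, you could use something like this sketch. `check_prereqs` is a hypothetical name, and it assumes `gcloud auth list` reports your signed-in account as active. It doesn't check Application Default Credentials.

```bash
# Hypothetical helper: check that both tools are installed and gcloud is signed in.
check_prereqs() {
  for tool in gcloud claude; do
    if ! command -v "$tool" >/dev/null 2>&1; then
      echo "missing: $tool"
      return 1
    fi
  done

  # Assumption: the output is empty when no account is active.
  account=$(gcloud auth list --filter=status:ACTIVE --format="value(account)" 2>/dev/null)
  if [ -z "$account" ]; then
    echo "not signed in: run gcloud auth login"
    return 1
  fi
  echo "signed in as $account"
}
```

Run `check_prereqs` with no arguments. It stops at the first problem and names it.
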
Google Cloud bills the usage as Agent Platform usage. That includes what you send from Claude Code or Claude Desktop. To look up prices, start from the billing section of this service's docs page.
Get the project ready, once
Before anyone can call Claude from a project, the project needs the Agent Platform API turned on and a Claude model enabled. These steps are done once per Google Cloud project, usually by an admin. If someone has already done them for yours, go on to "Give yourself access."
- Turn on the Agent Platform API. Point gcloud at the project, then enable the service `aiplatform.googleapis.com`.

  ```bash
  gcloud config set project YOUR-PROJECT-ID
  gcloud services enable aiplatform.googleapis.com
  ```

  Google's "Before you begin" steps for Claude models cover this step and the billing check.
- Enable the Claude models you'll use, in Model Garden. Google lists the Claude model cards. Open the card for each model and click Enable. With no model pinned, Claude Code's primary model is `claude-opus-5-5`, and it uses its default Claude Sonnet model for background tasks. The list of default models gives both IDs, so enable those two.

  Whoever clicks Enable must have the Consumer Procurement Entitlement Manager role in Identity and Access Management (IAM). Its ID is `roles/consumerprocurement.entitlementManager`.
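
If you aren't sure whether someone has already prepared the project, a read-only check like this sketch can cover billing and the API. `check_project` is a hypothetical name. It assumes you're allowed to view the project's billing info and services, and that gcloud prints the billing flag as `True` when billing is on.

```bash
# Hypothetical helper: check billing and the Agent Platform API for a project.
check_project() {
  project="$1"

  # Assumption: billingEnabled prints as "True" when billing is on.
  billing=$(gcloud billing projects describe "$project" \
    --format="value(billingEnabled)")
  if [ "$billing" != "True" ]; then
    echo "billing is off or couldn't be read"
    return 1
  fi

  # List enabled services, keeping only the Agent Platform API.
  api=$(gcloud services list --enabled --project="$project" \
    --filter="config.name=aiplatform.googleapis.com" \
    --format="value(config.name)")
  if [ -z "$api" ]; then
    echo "aiplatform.googleapis.com is not enabled"
    return 1
  fi
  echo "billing and API are on"
}
```

Run it as `check_project YOUR-PROJECT-ID`. It doesn't show which models are enabled, so confirm those in Model Garden.
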
Give yourself access
The project is ready, but your own account still needs permission to call Claude and a sign-in Claude Code can use. Each person does these steps for their own account.
- Point gcloud at the project.

  ```bash
  gcloud config set project YOUR-PROJECT-ID
  ```

- Get a role that lets you call Claude. The identity making the calls needs an IAM role that includes the `aiplatform.endpoints.predict` permission, such as Agent Platform User (`roles/aiplatform.user`). This command grants that role:

  ```bash
  gcloud projects add-iam-policy-binding PROJECT_ID --member=PRINCIPAL --role=roles/aiplatform.user
  ```

  Replace `PRINCIPAL` with `user:` and then your email address, for example, `user:you@example.com`. Google's page on granting access shows the other forms `PRINCIPAL` can take. If you aren't allowed to change the project's IAM policy, ask an admin to run the command for you.
- Sign in with Application Default Credentials. These are the Google Cloud credentials Claude Code uses when it calls Claude.

  ```bash
  gcloud auth application-default login
  ```
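
One way to confirm the role and the sign-in is sketched here. `check_access` is a hypothetical name, and it assumes you're allowed to read the project's IAM policy. It only sees `roles/aiplatform.user` granted directly to you on the project, so a role that comes through a group, or a different role with the same permission, won't show up.

```bash
# Hypothetical helper: check the direct role grant and Application Default Credentials.
check_access() {
  project="$1"
  principal="$2"   # for example, user:you@example.com

  # Flatten the policy to one row per member, then keep this principal's roles.
  roles=$(gcloud projects get-iam-policy "$project" \
    --flatten="bindings[].members" \
    --filter="bindings.members:$principal" \
    --format="value(bindings.role)")
  if printf '%s\n' "$roles" | grep -Fqx "roles/aiplatform.user"; then
    echo "role: granted directly"
  else
    echo "role: no direct grant found"
  fi

  # Getting a token succeeds only if Application Default Credentials work.
  if gcloud auth application-default print-access-token >/dev/null 2>&1; then
    echo "credentials: ok"
  else
    echo "credentials: run gcloud auth application-default login"
  fi
}
```

Run it as `check_access YOUR-PROJECT-ID user:you@example.com`. The token is discarded, so it never appears in your terminal.
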
Connect Claude Code or Claude Desktop
With the project ready and your access in place, point the app you use at the project. Both apps ask for the same two values: your project ID and a region. The steps below use the region `global`.
Claude Code
The login wizard handles the Claude Code side.
- Start Claude Code.

  ```bash
  claude
  ```

- Choose Agent Platform. At the login prompt, select 3rd-party platform, then Google Vertex AI. That's the label the login prompt still uses for Google Cloud's Agent Platform. If you're already signed in, run `/login` to open the same menu.
- Follow the wizard's prompts. When it asks how you authenticate to Google Cloud, choose Application Default Credentials from `gcloud`, which you set up in "Give yourself access." Then give it your project ID and the region `global`. The wizard verifies which Claude models your project can invoke and lets you pin them. It saves the result to your user settings file, so you don't need to export environment variables yourself.
- Send Claude Code a message. When it answers, Claude Code is reaching Claude through Google Cloud.
Check that it's using the project you meant. Run `/status`. The API provider line shows Google Vertex AI. The GCP project, Default region, and Model lines show your project ID, your region, and the resolved model. Compare the project ID with the project from "Get the project ready, once."
Claude Opus models have a higher per-token price than Sonnet models. If you don't pin a primary model, Claude Code defaults to an Opus model, so primary-model usage is billed at the Opus rate. To change your model pins, project, region, or credentials later, run `/setup-vertex` to reopen the wizard.
To set Claude Code up without the wizard, for example, in CI or a scripted rollout, set these environment variables in the shell where you start `claude`:

```bash
export CLAUDE_CODE_USE_VERTEX=1
export CLOUD_ML_REGION=global
export ANTHROPIC_VERTEX_PROJECT_ID=YOUR-PROJECT-ID
```

If `/status` then shows no API provider line, the variables aren't reaching the process. The manual setup steps cover the rest, including how to pin model versions for a team.
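
In a script, you can set the three variables and start `claude` in the same place, so they always reach the process. A minimal sketch, assuming the region `global`; `claude_on_project` is a hypothetical name.

```bash
# Hypothetical wrapper: start claude against one Google Cloud project.
# The body is a subshell, so the exports don't leak into the calling shell.
claude_on_project() (
  if [ -z "${1:-}" ]; then
    echo "usage: claude_on_project PROJECT_ID [claude arguments]" >&2
    exit 2
  fi
  export CLAUDE_CODE_USE_VERTEX=1
  export CLOUD_ML_REGION=global
  export ANTHROPIC_VERTEX_PROJECT_ID="$1"
  shift

  # Pass any remaining arguments straight through to Claude Code.
  claude "$@"
)
```

Run `claude_on_project YOUR-PROJECT-ID` to start a session. The wrapper fails early when the project ID is missing, instead of starting Claude Code with an empty value.
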
Claude Desktop
Claude Desktop can use Claude models through the same project, and Claude Cowork sessions run in that app. An IT administrator usually deploys it to every device, so ask whether yours already has. To try it on one device, fill in the same values by hand.
- Open the in-app configuration window. It's under Developer → Configure Third-Party Inference….
- Choose the provider. In the Connection section, set Inference provider to Vertex AI.
- Fill in the Vertex AI credentials card. Put your project ID in GCP project ID and a region in GCP region. The region can be `global`. Then provide exactly one credential source. GCP credentials file path accepts the file that `gcloud auth application-default login` produces.
- Add a model. Under Models, add at least one Model list entry, using the publisher model ID of a model you enabled.
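
To fill in GCP credentials file path, you need to know where that file is. This sketch assumes gcloud's usual macOS and Linux location, `~/.config/gcloud`, and that `CLOUDSDK_CONFIG` overrides it when set. `adc_path` is a hypothetical name.

```bash
# Hypothetical helper: print the path of the Application Default Credentials file.
adc_path() {
  # Assumption: gcloud's default config directory on macOS and Linux.
  config_dir="${CLOUDSDK_CONFIG:-$HOME/.config/gcloud}"
  file="$config_dir/application_default_credentials.json"

  if [ -f "$file" ]; then
    echo "$file"
  else
    echo "not found: run gcloud auth application-default login" >&2
    return 1
  fi
}
```

Run `adc_path` and paste the result into the field. On Windows, the file is usually under `%APPDATA%\gcloud` instead.
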
"Deploy Claude Desktop on 3P with Google Cloud's Agent Platform" covers the other ways to sign in and how to push the settings to every device.
If it doesn't work
These errors can stop Claude Code from reaching Claude. Find yours in the table, then apply its fix.
| What you see | What to do |
|---|---|
| "Could not load the default credentials" | Run `gcloud auth application-default login` to set up Application Default Credentials. |
| "model not found", a 404 error | Confirm that the model is enabled in Model Garden. Then verify that the model is available in the location you specified. With the region `global`, check in Model Garden, under "Supported features", that your models support global endpoints. |
| A quota issue | Check your current quotas or request a quota increase through the Cloud Console. |
| A 429 error | On a regional endpoint, make sure that the primary model and the small, fast model are supported in your region. Consider switching to the region `global` for better availability. |
A model can be missing from a location. Some models are offered only on `global` or multi-region locations such as `eu` and `us`, not in specific regions. If you change your region, verify that your models are available there.
These fixes come from Troubleshooting in Claude Code on Google Cloud's Agent Platform, which goes further. For Claude Desktop, start from its own Troubleshoot section.
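
To tell a project problem from a Claude Code problem, you can send one tiny request yourself and read the status code. This is a sketch: `probe_model` is a hypothetical name. It skips the multi-region locations, so look up their hosts in the docs.

```bash
# Hypothetical helper: send a one-token request and explain the HTTP status.
probe_model() {
  project="$1"
  location="$2"
  model="$3"

  # Host patterns for global and regional endpoints.
  case "$location" in
    global) host="aiplatform.googleapis.com" ;;
    eu|us)  echo "multi-region: look up the host in the docs"; return 2 ;;
    *)      host="${location}-aiplatform.googleapis.com" ;;
  esac

  # Use Application Default Credentials, as Claude Code does.
  token=$(gcloud auth application-default print-access-token) || return 1

  # Call the rawPredict method, with anthropic_version in the request body.
  url="https://${host}/v1/projects/${project}/locations/${location}/publishers/anthropic/models/${model}:rawPredict"
  http_code=$(curl -s -o /dev/null -w '%{http_code}' -X POST \
    -H "Authorization: Bearer $token" \
    -H "Content-Type: application/json" \
    -d '{"anthropic_version":"2026-10-21","max_tokens":1,"messages":[{"role":"user","content":"hi"}]}' \
    "$url")

  case "$http_code" in
    200) echo "ok" ;;
    404) echo "404: check Model Garden and the location" ;;
    429) echo "429: check quotas, or try the region global" ;;
    *)   echo "unexpected status: $http_code" ;;
  esac
}
```

Run it as `probe_model YOUR-PROJECT-ID global claude-opus-5-5`. A successful request is billed like any other usage, which is why it asks for only one output token.
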
Where to go next
Keep your project ID and your region where you can find them. Claude Code, Claude Desktop, and the SDK clients all ask for them.
- To learn Claude Code, take Claude Code 101, then Claude Code in action.
- To learn Claude Cowork, take Introduction to Claude Cowork.
- To call Claude from your own code, follow the Google managed docs page. It shows how to install an SDK and make a request with the `AnthropicVertex` client.
For more on the service itself, the docs have a section on each of these: