Stream Claude's replies into your app

Stream Claude's replies from the Messages API so your users can start reading while Claude is still writing.

10 min · Claude Platform

Streaming lets your user start reading a reply while Claude is still writing. The reply reaches your app a few words at a time, and your app can show the words as they arrive.

If you save text as it arrives, you can resume the reply after an interruption.

Suppose your app answers questions about networking. Your app sends a user's question with client.messages.create(): "Explain what a load balancer does, in three short paragraphs." The call returns once Claude has written the whole reply, so your app shows a spinner until then. That wait can last several seconds.

In the animation below, streaming shows the first words in less than half the time that client.messages.create() takes to return. The exact timing varies from request to request.

[Animation: a streamed reply compared with a client.messages.create() call]

To stream a reply, ask the API for a stream, then show the text as it arrives. These two steps work the same way in any language, and the examples on this page use the Python SDK:

  1. Ask for a stream. In Python, call client.messages.stream() with the same arguments you gave client.messages.create(), inside a with block.
  2. Show the text as it arrives. In Python, loop over stream.text_stream, which gives you the reply a few words at a time.

Here is the Python code for both steps. client reads your API key from the ANTHROPIC_API_KEY environment variable, and question holds the user's question:

python
import anthropic

client = anthropic.Anthropic()
question = (
    "Explain what a load balancer does, "
    "in three short paragraphs."
)

# Step 1: ask for a stream.
with client.messages.stream(
    model="claude-opus-5-5",
    max_tokens=1024,
    messages=[{"role": "user", "content": question}],
) as stream:
    # Step 2: show the text as it arrives.
    for text in stream.text_stream:
        print(text, end="", flush=True)

Each time through the loop, text holds the next few words of Claude's reply. The print call on the last line shows those words and takes two extra arguments. The end="" argument leaves out the newline after text, so the pieces join up into one reply. The flush=True argument puts the words on screen right away instead of leaving them in an output buffer. In your app, you can replace print with the call that puts text on your user's screen.
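Here is a minimal sketch of that swap, which also times how soon the first words appear. It runs without an API key because fake_text_stream is a hypothetical stand-in for stream.text_stream, with made-up text and delays. The show_reply helper and the screen list are hypothetical too:

```python
import time


def fake_text_stream():
    """Hypothetical stand-in for stream.text_stream."""
    for text in ["A load ", "balancer ", "spreads ", "traffic."]:
        time.sleep(0.05)  # made-up delay before each piece
        yield text


def show_reply(text_stream, show):
    """Hypothetical helper: pass each piece of text to show().

    Returns seconds until the first text and until the last text.
    """
    start = time.perf_counter()
    first = None
    for text in text_stream:
        if first is None:
            first = time.perf_counter() - start
        show(text)
    return first, time.perf_counter() - start


screen = []  # stands in for your user's screen
first, total = show_reply(fake_text_stream(), screen.append)
print("".join(screen))
print(f"first text: {first:.2f}s, whole reply: {total:.2f}s")
```

To time a real request, start the clock before the with block, so the measurement includes the time the request takes to start.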

See what a stream is made of

A streamed reply reaches your app as a series of events, and only some of those events carry text. The other events describe the reply, such as where it starts, where it ends, and why Claude stopped. The events of each reply come in this order:

  1. The reply begins with message_start, and its content is still empty.
  2. A content block begins with content_block_start. A content block holds one kind of content in the reply, such as text.
  3. The text of a text block arrives a few words at a time, in one or more content_block_delta events.
  4. The content block ends with content_block_stop. If the reply has another content block, that block begins and ends the same way.
  5. Details about the whole reply, such as the stop reason and the token count, arrive in one or more message_delta events.
  6. The reply ends with message_stop. Once message_stop arrives, you have everything Claude sent.

The API can also send ping events along the way, and these carry no text. stream.text_stream reads all of the events and gives your code only the text. The text in one content_block_delta event can end partway through a word.
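The sketch below shows roughly what that filtering involves. It is not the SDK's own code. The events are hand-written samples, trimmed to a few fields, and text_only is a hypothetical helper. It assumes that the text arrives in deltas whose type is text_delta:

```python
# Hand-written sample events, not real API output.
events = [
    {"type": "message_start"},
    {"type": "content_block_start"},
    {
        "type": "content_block_delta",
        "delta": {"type": "text_delta", "text": "A load bal"},
    },
    {
        "type": "content_block_delta",
        "delta": {"type": "text_delta", "text": "ancer helps."},
    },
    {"type": "content_block_stop"},
    {"type": "message_delta", "delta": {"stop_reason": "end_turn"}},
    {"type": "message_stop"},
]


def text_only(events):
    """Hypothetical helper: yield only the text in the events."""
    for event in events:
        if event["type"] != "content_block_delta":
            continue  # this event describes the reply
        if event["delta"]["type"] == "text_delta":
            yield event["delta"]["text"]


pieces = list(text_only(events))
print(pieces)  # ['A load bal', 'ancer helps.']
print("".join(pieces))  # A load balancer helps.
```

The first piece ends inside the word "balancer", which is why the pieces join with nothing between them.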

A row of 35 marks, one for each event of a streamed reply, labeled with the event names. It opens with a tall dark bar, message_start, then a gray bar, content_block_start. Next come 30 short highlighted marks, the content_block_delta events. It closes with three bars: content_block_stop in gray, then message_delta and a tall message_stop in dark. A shaded band, labeled as the text that goes to the screen, leads from the highlighted marks alone down to a screen that is filling with lines of text.

Each mark is one event of a streamed reply, in order from left to right.

The last event, message_stop, tells you the stream is over. To learn why Claude stopped writing, your code can read the reply's stop_reason from stream.get_final_message() once the loop ends.

One reason Claude might stop is length. The max_tokens value in your request limits how many tokens a reply can use. A reply that reaches that limit still ends with message_stop, even though the reply is incomplete.
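The sketch below shows why message_stop alone doesn't prove that a reply is complete. The two event lists are hand-written samples that keep only the closing events, and read_ending is a hypothetical helper. It assumes that the stop reason sits in the delta field of a message_delta event:

```python
def read_ending(events):
    """Hypothetical helper: return (stream_ended, stop_reason)."""
    ended, stop_reason = False, None
    for event in events:
        if event["type"] == "message_delta":
            # Keep the latest stop reason that has a value.
            found = event["delta"].get("stop_reason")
            stop_reason = found or stop_reason
        elif event["type"] == "message_stop":
            ended = True
    return ended, stop_reason


# Hand-written samples of the last events of two replies.
finished = [
    {"type": "message_delta", "delta": {"stop_reason": "end_turn"}},
    {"type": "message_stop"},
]
cut_off = [
    {"type": "message_delta", "delta": {"stop_reason": "max_tokens"}},
    {"type": "message_stop"},
]

print(read_ending(finished))  # (True, 'end_turn')
print(read_ending(cut_off))  # (True, 'max_tokens')
```

Both streams end the same way, and only the stop reason tells them apart.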

On Claude Opus 5.5, max_tokens also covers any thinking Claude does before it answers, so the value needs to leave room for both the thinking and the reply.

Quick check

Your app logs the events of a streamed reply, and the last event in the log is "content_block_stop". Can your app treat the reply as complete?

What to do if a stream breaks

Occasionally, a stream is interrupted before the reply is complete, so it's worth planning for that case. The connection might drop, for example, or the API might send an error event during periods of high usage.

You can choose what your user sees after an interruption. If you save the reply's text as it arrives, your app can keep that text on screen and ask Claude to finish the reply.

Planning for an interruption takes two steps, in any language:

  1. Save the text as it arrives. In the code below, the loop adds text to a variable named partial.
  2. Catch the errors that an interruption raises. In the code below, the stream goes inside a try block.

Here is the Python code for both steps. The ... stands for the model, max_tokens, and messages arguments from the first example:

python
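import anthropic
import httpx2

client = anthropic.Anthropic()
partial = ""  # the text that has arrived so far

try:
    with client.messages.stream(...) as stream:
        for text in stream.text_stream:
            partial += text  # save the text as it arrives
            print(text, end="", flush=True)
except (anthropic.APIError, httpx2.TransportError) as error:
    # partial still holds the text from before the interruption.
    print(f"\n[interrupted: {error}]")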

The except line catches the two kinds of error that an interruption can raise:

  • anthropic.APIError comes from an error event, or from a request that fails before streaming starts.
  • httpx2.TransportError comes from a dropped connection. The httpx2 library installs with version 1.0 and later of the SDK, and earlier versions use httpx instead.

Your code needs to catch these errors because the HTTP status won't show an interruption. The API returns a 200 success status as soon as a stream starts, before any text arrives.
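A small simulation can make this concrete. FakeStream is a hypothetical stand-in for a streamed response, and Python's built-in ConnectionError stands in for httpx2.TransportError so the sketch runs without a network:

```python
class FakeStream:
    """Hypothetical stand-in for a streamed response."""

    status = 200  # set when the stream starts, before any text

    @property
    def text_stream(self):
        yield "A load balancer "
        yield "spreads traf"
        # Stands in for a dropped connection.
        raise ConnectionError("connection dropped")


stream = FakeStream()
partial = ""
interrupted = False

try:
    for text in stream.text_stream:
        partial += text
except ConnectionError:
    interrupted = True

print(stream.status)  # 200
print(interrupted)  # True
print(partial)  # A load balancer spreads traf
```

The status still reads 200 after the drop, so only the caught error reveals the interruption.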

A stream can also end without an error and still leave the reply incomplete. After the loop, the reply's stop_reason tells your app what happened. These four values matter most here:

  • end_turn means Claude finished the reply.
  • max_tokens means the reply reached your length limit and is incomplete.
  • refusal means Claude declined to respond, so your app should discard the text and clear it from the screen.
  • None means the stream ended early, so your app should treat it as an interruption.

The full script later on this page handles all four of these values.
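One way to keep that decision in one place is a small lookup. In this sketch, next_step and the action names it returns are hypothetical labels that your app would map to its own behavior:

```python
def next_step(stop_reason):
    """Hypothetical helper: pick an action for a stop_reason."""
    actions = {
        "end_turn": "keep",  # Claude finished the reply
        "max_tokens": "mark_incomplete",  # hit the length limit
        "refusal": "clear",  # discard the text on screen
        None: "resume",  # the stream ended early
    }
    # Other values, such as tool_use, need their own handling.
    return actions.get(stop_reason, "review")


for reason in ("end_turn", "max_tokens", "refusal", None):
    print(reason, "->", next_step(reason))
```

The fallback value keeps an unexpected stop reason from passing as a finished reply.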

Quick check

Your app looks only at the HTTP status to decide whether a streamed reply succeeded. The connection drops halfway through a reply. Will your app notice the interruption?

How to resume a reply

To resume an interrupted reply, send Claude the text you saved and ask Claude to continue. The process has four steps:

  1. Keep the text that arrived before the interruption.
  2. Send a new request with two user messages. The first message holds the user's original question. The second message holds the saved text and asks Claude to continue.
  3. Stream the rest of the reply.
  4. Join the saved text and the resumed text into one reply.
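Step 2 can be sketched as a function that builds the messages argument for the new request. The resume_messages name and the sample saved text are hypothetical, and the prompt wording matches the full script on this page:

```python
def resume_messages(question, saved):
    """Hypothetical helper: build messages for a resume request."""
    follow_up = (
        "Your previous response was interrupted and ended with "
        f"{saved} Continue from where you left off."
    )
    return [
        {"role": "user", "content": question},  # original question
        {"role": "user", "content": follow_up},  # saved text
    ]


messages = resume_messages(
    "Explain what a load balancer does, in three short paragraphs.",
    "A load balancer sits in front of",  # made-up saved text
)
for message in messages:
    print(message["role"], "|", message["content"])
```

You can pass the result as messages to client.messages.stream() to stream the rest of the reply.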

How you join the two texts depends on where the interruption fell. If it fell between two words, the texts need a space between them. If it fell inside a word, a space would split that word.

Two examples of joining saved text and resumed text. In the first, the stream was interrupted between two words. The saved text ends with "appears as", the resumed text begins with "a single", and adding a space gives "appears as a single". In the second, the stream was interrupted inside a word. The saved text ends with "and distri", the resumed text begins with "butes", and adding nothing gives "and distributes".

The right join depends on where the interruption fell.

Quick check

A stream is interrupted after the text "take the cab". Your app resumes the reply, and the resumed text begins with "le car up the hill". How should your app join the saved text and the resumed text?

To avoid guessing whether to add a space, your app can remove the last word of the saved text before it resumes. The saved text then ends with a whole word. When your app joins the texts, it can put back the space that came before the removed word, unless the resumed text starts with a space or punctuation. This approach works in languages that put spaces between words.

The removed word is still on your user's screen, and Claude may continue with that word or a different one. So your app should replace the text on screen with the joined reply.
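Here is a minimal sketch of the trim and the join on their own. The drop_last_word and join_reply names are hypothetical, the resumed text is made up, and the sketch assumes that partial holds at least two words:

```python
def drop_last_word(partial):
    """Hypothetical helper: return (saved, gap).

    Assumes partial holds at least two words.
    """
    saved, last = partial.rsplit(maxsplit=1)
    # gap: the space or line break before the removed word
    gap = partial.rstrip()[len(saved) : -len(last)]
    return saved, gap


def join_reply(saved, gap, rest):
    """Hypothetical helper: join saved text and resumed text."""
    if not rest or rest[0].isspace() or rest[0] in ".,;:!?)":
        return saved + rest  # no gap needed
    return saved + gap + rest


saved, gap = drop_last_word("take the cab")
reply = join_reply(saved, gap, "cable car up the hill")
print(repr(saved), repr(gap))  # 'take the' ' '
print(reply)  # take the cable car up the hill
```

Keeping gap instead of always adding a space also preserves a paragraph break when the removed word started a new paragraph.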

See the full script

This script interrupts the stream on purpose after 300 characters, resumes the reply, and prints the joined reply. The variable names are only examples, and the comments say what each one holds:

python
import anthropic
import httpx2


class Interrupted(Exception):
    """An error this script raises itself."""


client = anthropic.Anthropic()
question = (
    "Explain what a load balancer does, "
    "in three short paragraphs."
)
partial = ""  # text that arrived before an interruption

try:
    with client.messages.stream(
        model="claude-opus-5-5",
        max_tokens=1024,
        messages=[{"role": "user", "content": question}],
    ) as stream:
        for text in stream.text_stream:
            partial += text
            print(text, end="", flush=True)
            # Remove the next two lines in your app.
            if len(partial) > 300:
                raise Interrupted("on purpose")
        final = stream.get_final_message()
        if final.stop_reason is None:
            raise Interrupted("ended early")
except (
    anthropic.APIError,
    httpx2.TransportError,
    Interrupted,
) as error:
    # With one word or less, there is nothing to resume.
    parts = partial.rsplit(maxsplit=1)
    if len(parts) < 2:
        raise
    print(f"\n[interrupted: {error}]")

    # saved: the text without its last word
    # gap: the space or line break before that word
    saved, last = parts
    gap = partial.rstrip()[len(saved) : -len(last)]

    with client.messages.stream(
        model="claude-opus-5-5",
        max_tokens=1024,
        messages=[
            {"role": "user", "content": question},
            {
                "role": "user",
                "content": (
                    "Your previous response "
                    "was interrupted and ended with "
                    f"{saved} Continue from where "
                    "you left off."
                ),
            },
        ],
    ) as stream:
        rest = ""  # the resumed text
        for text in stream.text_stream:
            rest += text
            print(text, end="", flush=True)
        end = stream.get_final_message().stop_reason
        if end != "end_turn":
            raise RuntimeError(f"incomplete: {end}")

    if not rest:
        reply = partial
    elif rest[0].isspace() or rest[0] in ".,;:!?)":
        reply = saved + rest
    else:
        reply = saved + gap + rest
else:
    # No interruption: check why Claude stopped.
    if final.stop_reason != "end_turn":
        print(f"\n[incomplete: {final.stop_reason}]")
    # Discard the text after a refusal.
    refused = final.stop_reason == "refusal"
    reply = "" if refused else partial

# Redraw your user's screen from reply.
print(f"\n\n[reply]\n{reply}")

If the script can't resume the reply, or the resumed stream doesn't finish, the script stops with an error. Your app can then offer to send the user's question again. After a refusal, your app should also clear the text from the screen.

Keep three things in mind when you adapt the script:

  • In a longer chat, the new request also needs the earlier messages.
  • The resumed text sometimes repeats a phrase, so it's worth testing with the kinds of questions your users ask.
  • Resuming this way works for text only, on Claude 4.6 and later models. For earlier models, see error recovery in the streaming docs.
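To look for repeated phrases during that testing, you could check whether the resumed text starts with the words that end the saved text. This sketch is one possible check and isn't part of the script. The repeated_words name and the sample texts are hypothetical:

```python
def repeated_words(saved, rest):
    """Hypothetical helper: return the longest run of words
    that ends saved and also starts rest."""
    tail, head = saved.split(), rest.split()
    # Try the longest possible overlap first.
    for size in range(min(len(tail), len(head)), 0, -1):
        if tail[-size:] == head[:size]:
            return head[:size]
    return []


# Made-up texts in which the resumed text repeats two words.
overlap = repeated_words(
    "A load balancer spreads traffic across",
    "traffic across several servers.",
)
print(overlap)  # ['traffic', 'across']
```

The check finds exact repeats at the join only, so a reworded phrase won't show up.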

Try interrupting a stream

In the explorer below, you can send a question and interrupt the reply while it streams. You can then choose what your code sends next and how it joins the saved and resumed text, and see what your user sees. As in the script, partial is the text that arrived before the interruption, and rest is the resumed text.

[Interactive explorer: interrupt a streamed reply, then resume it]

Where to go next

You can now stream Claude's replies so your users start reading sooner, and resume a reply if a stream is interrupted. A good next step is to pick a request in your own app where users wait for a long reply, and stream that reply.

You can also stream tool calls when your app gives Claude tools. The lesson "Streaming tool calls: No more frozen spinners," in the course Tool use with the Messages API, shows how.