Structure a prompt with XML tags

Wrap each part of your prompt in a descriptive XML tag to help Claude tell the parts apart.

7 min · Claude Platform

A prompt often has several parts, such as your instructions and a document for Claude to read. XML tags are labels in angle brackets, such as <new_policy>, that show Claude what each part is.

To see why tags help, pretend you're Claude. An online shop's app sends you this prompt:

```text
Summarize the new text of our returns policy in two sentences for
the help center. The old text is there for background.

Returns are accepted within 30 days. Sale items can be returned for
store credit. Return shipping is free for members.
Returns are accepted within 45 days. Opened electronics can't be
returned. Refunds go to the original payment method.
```

Which policy is new? The prompt doesn't say, so you'd have to guess.

Claude can't tell either, so Claude might summarize both policies to be safe. Then customers who visit the help center would see two different deadlines for returning an item.

Now suppose the app wraps the old policy in <old_policy> tags and the new policy in <new_policy> tags. The tags tell Claude which policy is new, so Claude can summarize the right one.

Wrap each part of your prompt in its own XML tag, and name the tag for what's inside.

Add XML tags to a prompt

XML tags come in pairs. The opening tag, such as <new_policy>, goes before a part of your prompt. The closing tag, </new_policy>, goes after that part and has a slash before the name. Together, the two tags show Claude where that part starts and ends.
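
Here's a minimal Python sketch of that pairing. The wrap function is a hypothetical helper made up for this example, not part of any library.

```python
def wrap(tag: str, text: str) -> str:
    """Hypothetical helper: put text between a matching pair of tags."""
    # The closing tag repeats the name, with a slash before it.
    return f"<{tag}>\n{text}\n</{tag}>"


print(wrap("new_policy", "Returns are accepted within 45 days."))
# <new_policy>
# Returns are accepted within 45 days.
# </new_policy>
```

Because both tags come from one name, the closing tag always matches the opening tag.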

Tags are plain text, so you type them right into the prompt in your app's code. Here's how the online shop's app does that in Python:

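```python
# The two versions of the returns policy, each in its own variable.
old_policy = """Returns are accepted within 30 days. Sale items can be returned for
store credit. Return shipping is free for members."""
new_policy = """Returns are accepted within 45 days. Opened electronics can't be
returned. Refunds go to the original payment method."""

# Each part of the prompt sits inside its own pair of tags.
prompt = f"""<instructions>
Summarize the new text of our returns policy in two sentences
for the help center. The old text is there for background.
</instructions>

<old_policy>
{old_policy}
</old_policy>

<new_policy>
{new_policy}
</new_policy>"""
```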

This prompt has three parts: the instructions, the old policy, and the new policy. Each part gets its own pair of tags. The f before the opening quotes tells Python to replace {old_policy} and {new_policy} with the text of the two policies, so the prompt is complete before the app sends it.
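
The tags need no special setting, because the tagged prompt is sent as ordinary message text. Here's a minimal sketch of that step, assuming the app uses a client from Anthropic's Python SDK. The send_prompt function is a hypothetical helper, and you supply the model name yourself.

```python
def send_prompt(client, model: str, prompt: str) -> str:
    """Hypothetical helper: send one prompt and return the reply text.

    Assumes client is an Anthropic SDK client, such as anthropic.Anthropic().
    """
    response = client.messages.create(
        model=model,
        max_tokens=1024,  # Thinking counts toward this limit, so leave room for it.
        # The tags travel inside the message as plain text.
        messages=[{"role": "user", "content": prompt}],
    )
    # A reply is a list of content blocks, so keep only the text blocks.
    return "".join(
        block.text for block in response.content if block.type == "text"
    )
```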

With the tags in place, Claude summarizes only the new policy:

```text
You can return most items within 45 days of purchase, and refunds go
back to your original payment method. Opened electronics can't be
returned.
```

Try the prompt with tags and without them. Then swap the order of the policies to see whether Claude still summarizes the new one.
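
Two tag choices and two orders give four prompts to try. This sketch shows one way to build all four. The names build_prompt, POLICIES, and variants are hypothetical, and the policies are shortened to one sentence each.

```python
from itertools import product

INSTRUCTIONS = (
    "Summarize the new text of our returns policy in two sentences "
    "for the help center. The old text is there for background."
)

# Hypothetical lookup from tag name to shortened policy text.
POLICIES = {
    "old_policy": "Returns are accepted within 30 days.",
    "new_policy": "Returns are accepted within 45 days.",
}


def build_prompt(order: tuple, use_tags: bool) -> str:
    """Hypothetical helper: list the policies in the given order."""
    if not use_tags:
        # Without tags, the policies run together with no labels.
        body = "\n".join(POLICIES[name] for name in order)
        return f"{INSTRUCTIONS}\n\n{body}"
    parts = [f"<instructions>\n{INSTRUCTIONS}\n</instructions>"]
    parts += [f"<{name}>\n{POLICIES[name]}\n</{name}>" for name in order]
    return "\n\n".join(parts)


orders = [("old_policy", "new_policy"), ("new_policy", "old_policy")]

# Key each prompt by which policy comes first and whether tags are used.
variants = {
    (order[0], use_tags): build_prompt(order, use_tags)
    for order, use_tags in product(orders, [True, False])
}
```

In the two prompts without tags, order is the only hint about which policy is new. In the two with tags, the names say so in either order.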

Choose names for your tags

There's no official list of tag names, so you choose your own. Each name should say what's inside the tag, so Claude knows what that part of the prompt is.

A name such as text_2 doesn't tell Claude much. Suppose the online shop's app puts the old policy in <text_1> tags and the new policy in <text_2> tags. Those tags show where each policy starts and ends, but the names don't say which policy is new. Claude has to guess again, and might start a reply with "I'm assuming Text 2 is the new policy." That guess is correct, but Claude's next guess might be wrong.
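
If your app builds tags in code, a rough check might catch names like these before they reach Claude. This sketch assumes that a single word followed by a number usually marks a position instead of describing the content. That rule and the looks_numbered function are hypothetical, not an official naming rule.

```python
import re


def looks_numbered(tag: str) -> bool:
    """Hypothetical check: True for one word followed by a number."""
    # Assumed rule: letters, an optional underscore, then digits.
    return re.fullmatch(r"[a-z]+_?\d+", tag.lower()) is not None


for tag in ["text_1", "text_2", "old_policy", "new_policy"]:
    print(tag, looks_numbered(tag))
# text_1 True
# text_2 True
# old_policy False
# new_policy False
```

The check also flags useful names such as report_2024, so treat a match as a reason to look again.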

Quick check

A school's app asks Claude to give feedback on a student's essay. The prompt includes the student's essay and a sample essay that the teacher wrote. Which tags should the app put around the two essays?

Where to go next

Now you can add tags to a prompt of your own. Choose a prompt with at least two parts, such as your instructions and a document.

  1. Send the prompt without tags, and save Claude's reply.
  2. Wrap each part of the prompt in a tag that says what the part is. Leave the rest of the prompt as it is.
  3. Send the prompt again with the same text filled in, and compare the two replies. Check whether Claude mixed up any parts, such as by summarizing the wrong document.
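
The three steps can be sketched in Python as follows. The compare_replies function is a hypothetical helper, and it assumes you have your own ask function that sends a prompt to Claude and returns the reply as a string.

```python
from typing import Callable


def compare_replies(ask: Callable[[str], str], parts: dict) -> dict:
    """Hypothetical helper: get one reply without tags and one with tags.

    ask is assumed to send a prompt to Claude and return the reply text.
    parts maps each tag name to the text of that part, in prompt order.
    """
    # Step 1: the parts with no tags.
    plain = "\n\n".join(parts.values())
    # Step 2: the same parts, each wrapped in its own tag.
    tagged = "\n\n".join(
        f"<{name}>\n{text}\n</{name}>" for name, text in parts.items()
    )
    # Steps 1 and 3: send both prompts and keep both replies to compare.
    return {"without_tags": ask(plain), "with_tags": ask(tagged)}
```

Both prompts come from the same parts, so the tags are the only difference between them.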

If Claude doesn't mix up any parts in either reply, try a prompt with parts that are easier to confuse, such as two versions of the same document.

Claude's replies vary, so one comparison is only a start. To test your prompt many times, use an eval, which is a test that measures Claude's replies against goals you set. The Introduction to evals course shows you how.
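
As a first taste, here's a minimal sketch of a repeated test for the returns policy prompt. It assumes one simple goal: the reply mentions the new 45-day deadline and leaves out the old 30-day one. The functions uses_new_policy and pass_rate are hypothetical, and ask stands for your own function that sends a prompt to Claude and returns the reply.

```python
from typing import Callable


def uses_new_policy(reply: str) -> bool:
    """Hypothetical goal: new deadline present, old deadline absent."""
    # Assumes the reply writes the deadlines as digits.
    return "45" in reply and "30" not in reply


def pass_rate(ask: Callable[[str], str], prompt: str, runs: int = 10) -> float:
    """Hypothetical helper: share of replies that meet the goal."""
    # ask is assumed to return a fresh reply from Claude on each call.
    passes = sum(uses_new_policy(ask(prompt)) for _ in range(runs))
    return passes / runs
```

Run pass_rate once on the prompt with tags and once on the prompt without them, then compare the two numbers.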