Tag Claude in a thread and tell it what you want. It reads what it needs (the messages and files in that channel, plus any tools your team has connected), does the task, and posts the result in the same thread. Claude tags you back so you stay in the conversation: read what it sent, reply with a change, or hand the thread to a teammate. Most tasks start with a tag, but once Claude is active in a channel, it can also pitch in on its own when it sees a way to help.
Claude answers most questions in a few seconds. Bigger tasks, like drafting a doc or fixing a bug, take longer. Claude acknowledges those right away, often with a quick reaction, then works in the background and shows you its progress, so you don't have to sit and wait.
What to expect from Claude Tag
What you can ask for
Claude replies in whatever form fits the task:
- A reply: A message in the thread, the same as any teammate's.
- A file or chart: Attached to the thread, with a note on the sources behind it.
- An interactive page: A page anyone with access to the channel can open; reply with a change and Claude updates the page at the same link.
- Something Claude keeps current: Any of the above, updated in place over time without anyone asking; good for a digest, an index, or a standing report.
- Work done in a connected tool: A pull request opened, a ticket filed, or a record updated, with the result posted back in the thread.
Where you work with Claude
In a channel, you're working in the open: everyone in the channel can read whatever Claude posts. In your DM, you're working privately: only you see what Claude sends, and Claude can also use the tools you've connected to your own account, like your calendar, email, or docs. Learn more about what Claude can access in each place.
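The difference comes down to two questions: who sees the reply, and which tools are in reach. Here is a minimal sketch of those rules as a mental model, not how the product is built. The function names, people, and tool names are hypothetical.

```python
# Mental model only: every name here is hypothetical, not a product API.

def audience(place: str, requester: str, channel_members: set[str]) -> set[str]:
    """Return who can read Claude's reply."""
    # A DM is private to the requester; a channel reply is visible to all members.
    return {requester} if place == "dm" else set(channel_members)


def usable_tools(place: str, place_tools: set[str], personal_tools: set[str], approved: bool = False) -> set[str]:
    """Return the tools in reach for a request made in this place."""
    if place == "dm":
        # A DM runs on your own account, with the tools you've connected to it.
        return set(personal_tools)
    # In a channel, an admin connects the channel's tools; your own connectors
    # can additionally serve your own task, with your approval.
    return set(place_tools) | (set(personal_tools) if approved else set())


team = {"ana", "ben"}
mine = {"calendar", "email"}
print(sorted(audience("channel", "ana", team)))
print(sorted(usable_tools("channel", {"tracker"}, mine)))
print(sorted(usable_tools("dm", set(), mine)))
```

In this model, a request that needs your calendar works in your DM, or in a channel with your approval, and a result the team should see belongs in the channel.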
How you steer it
You or anyone on the team can shape how Claude works just by asking. Put a task on a schedule so it runs on its own, like a recap every Monday morning. On a bigger task, Claude shows you its plan first, so you can adjust the approach up front and redirect it as it works. Tell it to do something differently and it remembers for next time, so it fits your channel better the longer you work with it. How proactive Claude is, from replying only when tagged to acting on its own, is a per-channel setting; ask Claude in the channel to change it, unless an admin has locked it.
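The proactivity setting follows a simple rule: each channel has its own value, and an admin lock overrides a request to change it. A minimal sketch of that rule, using just the two ends of the range; the class, level names, and channel names are hypothetical.

```python
from dataclasses import dataclass

# Hypothetical level names for the two ends of the range.
LEVELS = {"tagged_only", "acts_on_its_own"}


@dataclass
class ChannelSettings:
    proactivity: str
    admin_locked: bool = False

    def request_change(self, level: str) -> bool:
        """Apply the requested level and report whether the request was accepted."""
        if level not in LEVELS:
            raise ValueError(f"unknown level: {level}")
        if self.admin_locked:
            return False  # the lock wins, so the setting stays as it is
        self.proactivity = level
        return True


# Each (hypothetical) channel keeps its own settings.
channels = {"eng": ChannelSettings("tagged_only"), "legal": ChannelSettings("tagged_only", admin_locked=True)}
accepted = {name: s.request_change("acts_on_its_own") for name, s in channels.items()}
print(accepted)
```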
What works with no setup
The tasks below work the moment Claude is in your workspace, before you connect a single tool. Claude uses what's already in the channel (the messages, the files, the discussion) to complete your task. Start here to see what Claude already understands about your work.
Keep up with busy channels
Claude reads through a thread or across channels and tells you what matters, or finds the specific thing you need and shows where it came from.
Turn a discussion into real work
Claude turns the channel's discussion into something concrete to work from, such as a draft doc. Take it from there yourself, or keep working on it with Claude in the thread.
Hand off the ongoing work
Set up an ongoing task once, and Claude runs it on its own until you stop it.
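You only describe the schedule in words, but it can help to see what a request like "every Monday at 9am" resolves to. A minimal sketch, ignoring time zones; the helper name is hypothetical, and this is not Claude's scheduler.

```python
from datetime import datetime, timedelta


def next_weekly_run(now: datetime, weekday: int = 0, hour: int = 9) -> datetime:
    """Hypothetical helper: next run strictly after `now` (weekday 0 is Monday)."""
    days_ahead = (weekday - now.weekday()) % 7
    # Time zones are ignored in this sketch.
    run = (now + timedelta(days=days_ahead)).replace(
        hour=hour, minute=0, second=0, microsecond=0
    )
    if run <= now:
        # Today's slot has already arrived, so wait for next week's.
        run += timedelta(days=7)
    return run


# Set up on a Wednesday, the first recap lands the following Monday.
first = next_weekly_run(datetime(2024, 1, 3, 12, 0))
second = next_weekly_run(first)
print(first, second)
```

The task repeats until you stop it.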
Connect the tools you already work in
So far, Claude has worked from what's in the channel. When your admin connects a tool (your codebase, your CRM, your data warehouse, your tracker) to a channel, Claude can read from that tool and act in it from the same thread.
Drawing on both your channel's past work and your connected tools, Claude works with your team's context rather than as a generic assistant. To see what it can reach at any time, just ask: "@Claude what tools can you use in this channel?"
In an engineering channel
With your codebase connected, Claude reads code, writes fixes, and opens pull requests under its own account, reporting each step back into the thread where the bug came up.
In a customer or feedback channel
With your CRM and support tools connected, Claude pulls from account notes, support tickets, and feedback channels at once, and shows the messages and accounts behind every claim.
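Showing the evidence behind a claim means keeping a pointer to each source while combining them. A minimal sketch, assuming the records are already tagged with a theme; the fields, IDs, account names, and helper are hypothetical placeholders.

```python
# Hypothetical records from three sources, assumed to be tagged by theme already.
records = [
    {"source": "crm_note", "id": "N-1", "account": "account_a", "theme": "export"},
    {"source": "ticket", "id": "T-7", "account": "account_b", "theme": "export"},
    {"source": "message", "id": "M-3", "account": "account_a", "theme": "login"},
]


def evidence_by_theme(items: list[dict]) -> dict[str, dict]:
    """Group records by theme, keeping the accounts and source references."""
    grouped: dict[str, dict] = {}
    for item in items:
        entry = grouped.setdefault(item["theme"], {"accounts": set(), "refs": []})
        entry["accounts"].add(item["account"])  # a set counts each account once
        entry["refs"].append(f"{item['source']}:{item['id']}")
    return grouped


summary = evidence_by_theme(records)
for theme, entry in summary.items():
    print(theme, sorted(entry["accounts"]), entry["refs"])
```

A claim like "two accounts raised exports" then carries the note and ticket a teammate would check.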
In a data or metrics channel
With your warehouse connected, Claude writes the query, runs it, and posts the chart with the SQL right there in the thread.
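A minimal sketch of that query, run, and post loop, with an in-memory SQLite database standing in for the warehouse and a text bar chart standing in for the attached chart. The table, rows, and helper are hypothetical.

```python
import sqlite3

# SQLite stands in for the warehouse; the table and rows are made-up placeholders.
conn = sqlite3.connect(":memory:")
conn.execute("CREATE TABLE signups (day TEXT, plan TEXT)")
conn.executemany(
    "INSERT INTO signups VALUES (?, ?)",
    [("2024-01-01", "free"), ("2024-01-01", "team"), ("2024-01-02", "free")],
)

SQL = "SELECT day, COUNT(*) FROM signups GROUP BY day ORDER BY day"


def chart_with_sql(db: sqlite3.Connection, sql: str) -> str:
    """Hypothetical helper: run a (label, count) query, return chart plus SQL."""
    rows = db.execute(sql).fetchall()
    chart = "\n".join(f"{label} {'#' * count} {count}" for label, count in rows)
    return f"{chart}\n\nSQL: {sql}"


post = chart_with_sql(conn, SQL)
print(post)
```

Keeping the SQL next to the chart lets anyone in the thread check how the numbers were counted.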
In a docs or policy channel
With your document store connected, Claude reads the current version and answers from it, quoting the section and linking to it.
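A minimal sketch of an answer that quotes and links its source. Plain keyword overlap is swapped in here for however Claude actually finds the right section, and the policy text, URLs, and helper names are hypothetical.

```python
import re

# Made-up policy text and placeholder URLs.
sections = [
    {"url": "https://example.com/handbook#remote",
     "text": "Employees may work remotely up to three days per week."},
    {"url": "https://example.com/handbook#expenses",
     "text": "Submit expense receipts within 30 days of purchase."},
]


def keywords(text: str) -> set[str]:
    # Keep words of four or more letters to skip short filler like "of".
    return set(re.findall(r"[a-z]{4,}", text.lower()))


def quote_section(question: str, docs: list[dict]) -> str:
    """Quote and link the section sharing the most keywords with the question."""
    asked = keywords(question)
    best = max(docs, key=lambda s: len(asked & keywords(s["text"])))
    if not asked & keywords(best["text"]):
        return "No matching section found."
    return f'"{best["text"]}" ({best["url"]})'


answer = quote_section("How many days of remote work are allowed?", sections)
print(answer)
```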
In your team's working channel
With your ticket or project tracker connected, Claude reads the tracker and the channel discussion together and tells you who's blocked, on what, and for how long.
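Reading the two together helps because each may hold only part of the answer. A minimal sketch, assuming the tracker records who is blocked and since when, while the channel explains why; the fields, tickets, messages, and helper are hypothetical.

```python
from datetime import date

# Hypothetical tracker rows and channel messages (oldest message first).
tickets = [
    {"id": "T-1", "owner": "ana", "status": "blocked", "since": date(2024, 1, 3)},
    {"id": "T-2", "owner": "ben", "status": "blocked", "since": date(2024, 1, 8)},
    {"id": "T-3", "owner": "cam", "status": "in_progress", "since": date(2024, 1, 2)},
]
messages = [
    {"ticket": "T-1", "text": "waiting on design"},
    {"ticket": "T-1", "text": "waiting on security review"},
]


def blocked_report(rows: list[dict], chat: list[dict], today: date) -> list[tuple]:
    """Return (owner, reason, days blocked), longest-blocked first."""
    # Later messages overwrite earlier ones, leaving the latest per ticket.
    latest = {m["ticket"]: m["text"] for m in chat}
    report = [
        (t["owner"], latest.get(t["id"], "reason not stated"), (today - t["since"]).days)
        for t in rows
        if t["status"] == "blocked"
    ]
    return sorted(report, key=lambda row: row[2], reverse=True)


report = blocked_report(tickets, messages, date(2024, 1, 10))
for owner, reason, days in report:
    print(f"{owner}: {reason} ({days} days)")
```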
Learn more
- Best practices for working with Claude Tag: How to tag, review results, and build habits in the first weeks.
- How Claude Tag works: The product docs, including memory, identity, and what Claude can access in each place.
- Admin setup guide: Connecting tools, scoping access per channel, spend controls.
- Security and data handling: How Claude's access is scoped and what stays in your workspace.
- Help center: Troubleshooting and account questions.