Teach Claude your way of working using skills

Learn how Claude Skills let you package proven work approaches so Claude automatically applies them across conversations.

10 min · Claude

What are skills?

Think about the last time you created something with Claude that turned out really well. Maybe it was a presentation, an analysis, or a report. What made it work? Claude brought intelligence and capability, but you also played a crucial part: you explained your standards, described the structure you needed, provided examples of what you wanted, and caught and fixed things that weren't quite right.

Skills let you package what you've learned, so you don't have to repeat this process the next time a similar task comes up. Whenever the context matches, Claude applies that expertise automatically. You're not explaining the same standards repeatedly. You're not hunting for that document with your guidelines. You're not fixing generic output to match what you know works. Claude recognizes the situation, loads your approach, and applies it.

Creating a skill is an act of description. By the time you've built one, you can name the format a task needs, the tone that fits your voice, and an example of what a good result looks like, and hand all three to Claude in one move.

Why skills matter for your work

You have tasks where you've figured out what works: a way of structuring reports, a framework for analysis, a style for client communication. But every time you start a new conversation with Claude, you explain it all over again or fix the output to match your standards.

Skills solve this. Package your approach once, and Claude applies it automatically in any chat.

What you get out of Claude is mostly decided by what you put in. Your format, your standards, and your examples are the most valuable context you can give it, so they're worth writing down once, properly, instead of reconstructing from memory in every chat.

Before skills: You ask Claude to create a quarterly business review (QBR). Claude can already build presentations, but making them match your standards means explaining your preferences each time. You could document guidelines in a Project, but they apply only inside that Project, not everywhere you need them.

With skills: After creating a QBR skill, you ask for the same presentation. When you mention a task related to an existing skill’s name or purpose, Claude can recognize the match, so in this case it loads your QBR skill. In Claude’s thinking you’ll see “Reading QBR skill”. Claude then applies your brand guidelines and preferred structure automatically, generating a deck that matches your standards from the start.

Where Skills fit into how you work with Claude

Projects

You might already use Projects for certain work. Projects make sense when context accumulates over time. Think: a product launch with evolving plans, research that builds on previous findings, a campaign that unfolds over weeks. You can upload documents, build conversation history, and keep everything organized in one workspace. But Projects are bounded: whatever context you upload to a Project exists only there.

Skills work everywhere. Create a skill once, and it's available in any conversation, whether that's a regular chat or a chat inside a Project. Skills activate automatically when you reference them, regardless of where you're working.

Use Skills for repeatable procedures you want applied automatically: your brand guidelines, your analysis framework, your report format. Use Projects for work that needs accumulated context: a product launch, a research project, an ongoing campaign. Use both when your work benefits from persistent context and standardized procedures.

Custom instructions

You might also use custom instructions. These are preferences about how Claude works with you in general, like "ask clarifying questions before starting" or "keep explanations concise." They apply universally to everything Claude does for you.

Skills can hold far more detail than custom instructions, including extensive guidance, complete reference libraries, and detailed frameworks that would otherwise clutter them. Skills are also specific to certain types of work and activate only when relevant. For example, "When creating financial models, use this validation framework" belongs in a skill because it applies only to financial modeling work, not to everything.

Regular prompting

When you need Claude to do something once, just prompt well. Explain what you want, provide context, refine the output. This works perfectly for one-off tasks or exploratory work.

Skills work differently. They are available everywhere you work with Claude, so you’re not re-uploading materials or re-explaining standards. When work requires multiple areas of expertise, Claude also combines the relevant skills automatically, without you specifying each one.

Skills also unlock higher-quality outputs that would be difficult to achieve through prompting alone. They can package complete reference libraries, validation frameworks, quality standards, and proven methodologies. This built-in expertise produces results that would otherwise require extensive explanation and several rounds of prompting.
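
The comparison of Projects, custom instructions, prompting, and Skills can be condensed into a small decision rule. This is a minimal sketch, assuming three yes-or-no questions are enough to describe a piece of work; the function and its parameter names are hypothetical.

```python
from typing import List


def pick_tools(*, applies_to_everything: bool = False,
               accumulates_context: bool = False,
               repeatable_procedure: bool = False) -> List[str]:
    """Hypothetical helper: suggest where guidance for Claude should live."""
    tools = []
    if applies_to_everything:
        # General preferences, such as "keep explanations concise".
        tools.append("custom instructions")
    if accumulates_context:
        # Work whose documents and history build up over time.
        tools.append("Project")
    if repeatable_procedure:
        # A procedure that should apply to one type of work.
        tools.append("skill")
    # One-off or exploratory work needs only a good prompt.
    return tools or ["prompt"]


# An ongoing campaign that also follows brand guidelines.
print(pick_tools(accumulates_context=True, repeatable_procedure=True))
# ['Project', 'skill']
```

The function returns a list because the options aren't exclusive: the same piece of work can call for a Project and a skill together.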

Recognizing when a skill will help your work

Skills range from simple formatting rules to complete workflows that pull data from multiple sources, analyze it, and generate reports. Create a skill when you've figured out how you want a task done and want Claude to follow that approach consistently. Three situations are good signals:

You've refined an approach through experience

While working with Claude, you've figured out how something should be done, and you find yourself explaining it again and again. If you'd rather have Claude follow that refined approach automatically, that's a good opportunity for a skill.

  • Weekly team update skill: structures updates with wins, blockers, and priorities in the format that keeps meetings focused
  • Customer feedback analysis skill: categorizes responses, identifies patterns, and surfaces priority requests using your framework for making feedback actionable
  • Sales call prep skill: researches accounts, summarizes recent interactions, and generates talking points for effective calls
  • Research synthesis skill: evaluates sources, extracts key findings, identifies contradictions, and organizes by theme

Quality depends on having specific materials

Some work needs specific examples, templates, domain knowledge, or assets to meet your standards. A skill packages these materials together so quality stays consistent.

  • Brand compliance skill: bundles logo files, color codes, approved fonts, and layout templates for consistent company standards
  • Technical documentation skill: references notation guides and terminology standards, and uses diagram templates to keep documentation consistent
  • Legal contract skill: checks against standard terms, validates regulatory requirements, and applies clause libraries and approval checklists
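
As a rough picture of what packaging these materials means, the sketch below bundles a brand compliance skill into one archive. It assumes a skill is a folder with a main instruction file named SKILL.md plus supporting files, shared as a ZIP; check the current documentation for the exact layout. The helper name, subfolder names, and file contents are hypothetical placeholders.

```python
import io
import zipfile
from typing import Dict


def bundle_skill(folder: str, files: Dict[str, str]) -> bytes:
    """Hypothetical helper: zip a skill's files under one top-level folder."""
    # Assumption: the main instruction file is named SKILL.md.
    if "SKILL.md" not in files:
        raise ValueError("a skill bundle needs a SKILL.md file")
    buffer = io.BytesIO()
    with zipfile.ZipFile(buffer, "w", zipfile.ZIP_DEFLATED) as archive:
        # Sorting keeps the archive order predictable.
        for path, content in sorted(files.items()):
            archive.writestr(f"{folder}/{path}", content)
    return buffer.getvalue()


# Hypothetical paths and placeholder contents.
brand_files = {
    "SKILL.md": "[instructions that point to the files below]",
    "assets/colors.txt": "[your color codes]",
    "assets/fonts.txt": "[your approved fonts]",
    "templates/slide-layout.md": "[your layout template]",
}

bundle = bundle_skill("brand-compliance", brand_files)

# Read the archive back and list what it contains.
with zipfile.ZipFile(io.BytesIO(bundle)) as archive:
    for name in archive.namelist():
        print(name)
```

Keeping each material in its own file means you can update a color code or template without rewriting the instructions.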

Setup normally requires assembling multiple pieces

Even occasional work might require gathering multiple files or tools, explaining how they work together, and coordinating different requirements. Skills remove that setup burden: package everything once, and it's available whenever the situation arises.

  • Product launch skill: follows your messaging framework, generates contracts from your templates, and creates tasks in your project tracker
  • Market analysis skill: combines research frameworks, competitive benchmarks, and regulatory context into evaluations
  • Board presentation skill: pulls financial data, operational metrics, and strategic updates into quarterly reviews

Ready to create a skill?

Skills are available on Free, Pro, Max, Ultra, Team, and Enterprise plans. They also need Code execution and file creation turned on, since Skills run in Claude’s secure sandboxed computing environment. On Free, Pro, Max, and Ultra plans, check that this setting is enabled in Settings > Capabilities. On Team and Enterprise plans, an organization Owner controls both this setting and Skills in Organization settings > Plugins & skills, on the Policy tab.

To get started, open Customize > Skills and add a pre-built skill from Discover. From there, when you describe a task to Claude that references a skill’s name or description, Claude recognizes it and loads the skill automatically.

When you're ready to write your own custom skills, use our skills best practices to understand the principles that make skills most effective.

You don’t have to be technical to start creating skills, because Claude can build them for you. Identify a well-suited task and describe it, and Claude will structure your description into a properly formatted skill file.
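
If you're curious what such a file might look like, here is a minimal sketch that assembles one. It assumes the skill file is Markdown with a short YAML header holding a name and a description; confirm the required fields in the current documentation. The helper function, the section headings, and the sample values are hypothetical.

```python
import json


def render_skill_file(name: str, description: str,
                      fmt: str, tone: str, example: str) -> str:
    """Hypothetical helper: return the text of a skill file."""
    # Assumption: a YAML header with `name` and `description` comes first.
    # json.dumps yields a double-quoted string, so a colon in the
    # description can't break the YAML.
    header = [
        "---",
        f"name: {name}",
        f"description: {json.dumps(description, ensure_ascii=False)}",
        "---",
    ]
    # Hypothetical headings: one each for format, tone, and example.
    body = [
        "## Format", fmt, "",
        "## Tone", tone, "",
        "## Example", example,
    ]
    return "\n".join(header + [""] + body) + "\n"


skill_text = render_skill_file(
    name="weekly-team-update",
    description="Use when drafting the weekly team update",
    fmt="Three sections (wins, blockers, priorities), at most three bullets each.",
    tone="Direct and factual, written for a manager to skim.",
    example="[paste one you were happy with]",
)
print(skill_text)
```

The description says when to use the skill rather than how to do the work, since the name and description are what your request gets matched against.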

Practice: turn one task into a skill

Pick a task you've explained to Claude more than once. The description you give Claude does most of the work, and three moves carry it:

  • Name the format. "Three sections (wins, blockers, and priorities), each with at most three bullets" hands Claude the exact shape to fill in.
  • Set the tone. Say who the output is for and how it should read, like "direct and factual, written for a manager to skim".
  • Paste one good example. A real output you were happy with tells Claude more about your quality bar than any description of it.

Then describe the skill to Claude in one message, with your own details in place of the team-update ones:

Create a skill for my weekly team update. The format: three sections (wins, blockers, and priorities), each with at most three bullets. The tone: direct and factual, written for my manager to skim. Here's an example of an update that worked well: [paste one you were happy with].
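
The message follows a reusable pattern, which this minimal sketch turns into a template with one slot for the task and one for each of the three moves. The function name, its parameters, and the customer feedback details are hypothetical.

```python
def skill_request(task: str, fmt: str, tone: str, example: str) -> str:
    """Hypothetical helper: build the message asking Claude to create a skill."""
    parts = {"task": task, "format": fmt, "tone": tone, "example": example}
    # Refuse to build the message if any part is blank.
    missing = [label for label, text in parts.items() if not text.strip()]
    if missing:
        raise ValueError("missing: " + ", ".join(missing))
    return (
        f"Create a skill for {task}. "
        f"The format: {fmt}. "
        f"The tone: {tone}. "
        f"Here's an example that worked well: {example}"
    )


# Hypothetical details for a different task.
message = skill_request(
    task="my customer feedback analysis",
    fmt="categories first, then patterns, then priority requests",
    tone="neutral and specific, written for the product team",
    example="[paste one you were happy with]",
)
print(message)
```

The blank check is a reminder that skipping any one move, especially the example, leaves Claude to guess at it.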

Check that your skill holds up

A skill starts saving you time once you've tested it. Open a new conversation and ask for the task the way you normally would, such as "draft this week's team update from these notes". Two checks tell you whether it worked:

  1. In Claude's thinking, look for "Reading [your skill's name]". If it isn't there, the task you described didn't match your skill's name or description, so adjust one of them, or mention the skill by name, and try again.
  2. Put the result next to the example you pasted into the skill. Same structure? Same register? Anything you'd still fix by hand is a line worth sharpening in the skill itself.
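
The structural half of the second check can be made concrete. This is a minimal sketch for the team update format, assuming each section heading sits on its own line and bullets start with a dash, asterisk, or bullet character. The function name and the sample draft are hypothetical.

```python
from typing import Dict, List

EXPECTED = ["wins", "blockers", "priorities"]
MAX_BULLETS = 3


def check_update(text: str) -> List[str]:
    """Hypothetical helper: list the ways a draft breaks the format."""
    counts: Dict[str, int] = {}
    current = None
    for raw in text.splitlines():
        line = raw.strip()
        # Assumption: headings may carry '#', '*', or ':' decoration.
        heading = line.strip("#*: ").lower()
        if heading in EXPECTED:
            current = heading
            counts.setdefault(current, 0)
        elif current is not None and line.startswith(("- ", "* ", "• ")):
            counts[current] += 1

    problems = []
    # Dicts keep insertion order, so this checks presence and order together.
    if list(counts) != EXPECTED:
        problems.append(f"expected sections {EXPECTED}, found {list(counts)}")
    for section, count in counts.items():
        if count > MAX_BULLETS:
            problems.append(f"{section} has {count} bullets, limit is {MAX_BULLETS}")
    return problems


# Hypothetical draft with one bullet too many under priorities.
draft = """Wins
- First win
Blockers
- First blocker
Priorities
- One
- Two
- Three
- Four
"""
print(check_update(draft))  # ['priorities has 4 bullets, limit is 3']
```

A check like this covers structure only. Register still takes a side-by-side read against your example.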

The habit worth keeping goes beyond skills themselves: whenever you hand Claude work that matters, name the format, the tone, and an example of what good looks like. When you catch yourself naming the same three things for the same task twice, that's your cue to package them into a skill.
