This tutorial offers a full list of the AI fluency behaviors cited in the Anthropic Education Report: The AI Fluency Index. It's a quick reference that shows what each behavior looks like and pairs it with specific tactics you can try in your day-to-day work.