Anthropic Education Report: The AI Fluency Index

Anthropic's AI Fluency Index measures 11 observable behaviors across thousands of Claude.ai conversations to understand how people develop AI collaboration skills.

Originally published February 23, 2026.

People are integrating AI tools into their daily routines at a pace that would have been difficult to predict even a year ago. But adoption alone doesn't tell us much about the impact of these tools. A further, equally important question is: as AI becomes part of everyday life, are individuals developing the skills to use it well?

Previous Anthropic Education Reports have studied how university students and educators use Claude. We found that students use it to create reports and analyze lab results; educators use it to build lesson materials and automate routine work. But we know that any person who uses AI is likely to improve at what they do. We wanted to explore this further, and to understand how people using AI develop "fluency" with this technology over time.

In this report, we begin answering that question. Across a large sample of anonymized conversations, we track the presence or absence of each behavior in a taxonomy that we take to represent AI fluency.

In line with our recent Economic Index, we find that the most common expression of AI fluency is augmentative: treating AI as a thought partner, rather than delegating work entirely. In fact, these conversations exhibit more than twice as many AI fluency behaviors as quick, back-and-forth chats.

But we also find that when AI produces artifacts (including apps, code, documents, or interactive tools), users are less likely to question its reasoning (-3.1 percentage points, or pp) or identify missing context (-5.2pp). This aligns with patterns we observed in our recent study on coding skills.

These initial findings present us with a baseline that we can use to study the development of AI fluency over time.

Measuring AI fluency

To quantify AI fluency, we use the 4D AI Fluency Framework, developed by Professors Rick Dakan and Joseph Feller in collaboration with Anthropic. This framework helps us define 24 specific behaviors that we take to exemplify safe and effective human-AI collaboration.

Of these 24 behaviors, 11 (listed in the graph below) are directly observable when humans interact with Claude on Claude.ai or Claude Code. The other 13 (such as being honest about AI's role in work, or considering the consequences of sharing AI-generated output) happen outside Claude.ai's chat interface, so they're much harder for us to track. These unobservable behaviors are arguably some of the most consequential dimensions of AI fluency, so in future work we plan to use qualitative methods to assess them.

For this study, we focused on the 11 directly observable behaviors. We used our privacy-preserving analysis tool to study 9,830 conversations that included several back-and-forths with Claude on Claude.ai during a 7-day window in January 2026.[1] We then measured the presence or absence of the 11 behaviors; each conversation could display evidence of multiple behaviors. We assessed the reliability of our sample by checking whether our results were consistent across each day of the week, and across the different languages in our sample (we found that they were).[2] This, finally, gave us the AI Fluency Index: a baseline measurement of how people collaborate with AI today, and a foundation for tracking how those behaviors evolve over time as models change.

Horizontal bar chart titled 'Behavioral indicator prevalence' showing the share of 9,830 Claude.ai conversations that exhibit each of the 11 AI fluency behaviors, ranked from most to least common and color-coded by competency (Description, Delegation, Discernment):

  • Iterates and refines: 85.7%
  • Clarifies goal before asking for help: 51.1%
  • Provides examples of what good looks like: 41.1%
  • Specifies format and structure needed: 30%
  • Sets interaction mode: 30%
  • Communicates tone and style preferences: 22.7%
  • Identifies when AI might be missing context: 20.3%
  • Defines audience for the output: 17.6%
  • Questions when AI reasoning doesn't hold up: 15.8%
  • Consults AI on approach before execution: 10.1%
  • Checks facts and claims that matter: 8.7%

Prevalence of each AI fluency behavioral indicator across 9,830 Claude.ai conversations, ranked from most to least common and color-coded by competency.
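
To make the measure concrete, here is a minimal sketch of how prevalence could be computed from present-or-absent labels, assuming each conversation is represented as the set of behaviors it displays. The label names, the prevalence function, and the four toy conversations are hypothetical illustrations, not our analysis code or data.

```python
from collections import Counter


def prevalence(
    conversations: list[set[str]], behaviors: list[str]
) -> list[tuple[str, float]]:
    """Hypothetical helper: percent of conversations showing each behavior."""
    # Sets guarantee a behavior counts at most once per conversation.
    counts = Counter(label for labels in conversations for label in labels)
    total = len(conversations)
    rates = [(name, 100 * counts[name] / total) for name in behaviors]
    # Rank from most to least common.
    return sorted(rates, key=lambda pair: pair[1], reverse=True)


# Hypothetical label names and toy data, for illustration only.
BEHAVIORS = ["checks_facts", "iterates", "clarifies_goal"]
toy_conversations = [
    {"iterates", "clarifies_goal"},
    {"iterates"},
    {"iterates", "clarifies_goal", "checks_facts"},
    set(),  # a conversation may show none of the behaviors
]

index = prevalence(toy_conversations, BEHAVIORS)
for name, rate in index:
    print(f"{name}: {rate:.1f}%")
# iterates: 75.0%
# clarifies_goal: 50.0%
# checks_facts: 25.0%
```

Because one conversation can carry several labels, the rates need not sum to 100%. The 11 rates in the chart sum to about 333%, or roughly 3.3 behaviors per conversation.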

Results

This first study surfaced two main patterns in Claude use: AI fluency is strongly associated with iterating and refining over longer conversations, and users' fluency behaviors shift when they're coding or building other outputs.

Fluency is strongly associated with conversations that exhibit iteration and refinement

One of the strongest patterns in the data is the relationship between iteration and refinement and every other AI fluency behavior. In our sample, 85.7% of conversations exhibited iteration and refinement: building on previous exchanges to refine the user's work, rather than accepting the first response and moving to a new task. These conversations showed substantially higher rates of other fluency behaviors, as the chart below shows:

Grouped bar chart titled 'Iteration and refinement' comparing behavior rates in conversations with iteration versus without iteration:

  • Clarifies goal: 54.5% vs 30.9% (+23.6pp)
  • Provides examples: 44.4% vs 21.8% (+22.6pp)
  • Identifies missing context: 22.8% vs 5.7% (+17.1pp)
  • Specifies format: 32.4% vs 16.1% (+16.3pp)
  • Questions reasoning: 17.9% vs 3.2% (+14.7pp)

Behavioral indicator prevalence in conversations where the user iterates and refines (n=8,424) versus conversations without iteration and refinement (n=1,406). All behaviors are substantially more prevalent in conversations with iteration and refinement.
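
The comparison in this chart amounts to splitting the sample on one behavior and measuring another behavior's rate in each half. A minimal sketch follows, assuming each conversation is stored as a set of behavior labels; the compare_by function, the label names, and the toy data are all hypothetical.

```python
def compare_by(
    conversations: list[set[str]], split_on: str, behavior: str
) -> tuple[float, float, float]:
    """Hypothetical helper: (rate with, rate without, difference in pp)."""
    with_group = [c for c in conversations if split_on in c]
    without_group = [c for c in conversations if split_on not in c]
    if not with_group or not without_group:
        raise ValueError("both groups need at least one conversation")

    def rate(group: list[set[str]]) -> float:
        # True counts as 1, so the sum is the number of matches.
        return 100 * sum(behavior in c for c in group) / len(group)

    rate_with, rate_without = rate(with_group), rate(without_group)
    return rate_with, rate_without, rate_with - rate_without


# Hypothetical toy data: four iterative conversations, two non-iterative.
toy = [
    {"iterates", "clarifies_goal"},
    {"iterates", "clarifies_goal"},
    {"iterates", "clarifies_goal"},
    {"iterates"},
    {"clarifies_goal"},
    set(),
]

result = compare_by(toy, split_on="iterates", behavior="clarifies_goal")
print("{:.1f}% vs {:.1f}% ({:+.1f}pp)".format(*result))
# 75.0% vs 50.0% (+25.0pp)
```

Each rate uses its own group's size as the denominator, which is what makes groups as unequal as 8,424 and 1,406 conversations comparable.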

On average, conversations with iteration and refinement exhibit 2.67 of the other fluency behaviors, roughly double the average of 1.33 in non-iterative conversations. The gap is especially pronounced for behaviors related to evaluating Claude's outputs: in conversations with iteration and refinement, users are 5.6x as likely to question Claude's reasoning and 4x as likely to identify missing context.
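
These figures can be cross-checked against the charts. The sketch below uses only the rounded numbers reported here, and assumes that 2.67 and 1.33 count the 10 behaviors other than iteration itself; the variable names are our own shorthand.

```python
# Multiples: rate with iteration divided by rate without.
questions_ratio = 17.9 / 3.2
context_ratio = 22.8 / 5.7

# The mean number of behaviors per conversation equals the sum of the
# individual prevalences. Assumption: iteration itself is excluded.
other_rates = [51.1, 41.1, 30, 30, 22.7, 20.3, 17.6, 15.8, 10.1, 8.7]
mean_from_prevalence = sum(other_rates) / 100

# The same quantity as a size-weighted average of the two group means.
n_iterative, n_other = 8424, 1406
mean_from_groups = (n_iterative * 2.67 + n_other * 1.33) / (n_iterative + n_other)

print(f"{questions_ratio:.1f}x, {context_ratio:.1f}x")  # 5.6x, 4.0x
print(f"{mean_from_prevalence:.2f} vs {mean_from_groups:.2f}")  # 2.47 vs 2.48
```

The two estimates agree to within rounding, which is consistent with reading 2.67 and 1.33 as counts of the other 10 behaviors.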

When creating outputs, users become more directive but less evaluative

In our sample, 12.3% of conversations involved artifacts, including code, documents, interactive tools, and other outputs. In these conversations, people collaborated with AI quite differently.

Specifically, we found substantially higher rates of behaviors that fall within the broader themes of "description" and "delegation." For instance, compared to non-artifact conversations, users are more likely to clarify their goal (+14.7pp), specify a format (+14.5pp), provide examples (+13.4pp), and iterate (+9.7pp). In other words, they do more to direct AI at the outset of their work.

But this directiveness doesn't come with more evaluation or discernment. In fact, it's the opposite: in conversations where artifacts are created, users are less likely to identify missing context (-5.2pp), check facts (-3.7pp), or question the model's reasoning by asking it to explain its rationale (-3.1pp). This seems particularly noteworthy because our Economic Index finds that, unsurprisingly, Claude struggles most on the most complex tasks.

Grouped bar chart titled 'The artifact effect' comparing behavior rates in conversations with artifacts versus without artifacts:

  • Refines and iterates: 94.1% vs 84.5% (+9.7pp)
  • Clarifies goal: 64% vs 49.3% (+14.7pp)
  • Provides examples: 52.9% vs 39.5% (+13.4pp)
  • Specifies format: 42.8% vs 28.3% (+14.5pp)
  • Checks facts: 5.5% vs 9.2% (-3.7pp)
  • Questions reasoning: 13% vs 16.2% (-3.1pp)
  • Identifies missing context: 15.8% vs 21% (-5.2pp)

Behavioral indicator prevalence in conversations with artifacts (n=1,209) versus without artifacts (n=8,621). Description and delegation behaviors increase in artifact conversations, while all three discernment behaviors decrease.
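
Percentage-point differences can look small for behaviors that are rare to begin with. As a rough sketch using only the rounded rates in the chart, the code below converts each difference into a relative change and flags rows where subtracting the displayed rates doesn't reproduce the displayed difference.

```python
# behavior: (rate with artifacts, rate without, reported difference in pp)
ROWS = {
    "refines and iterates": (94.1, 84.5, 9.7),
    "clarifies goal": (64.0, 49.3, 14.7),
    "provides examples": (52.9, 39.5, 13.4),
    "specifies format": (42.8, 28.3, 14.5),
    "checks facts": (5.5, 9.2, -3.7),
    "questions reasoning": (13.0, 16.2, -3.1),
    "identifies missing context": (15.8, 21.0, -5.2),
}

# Relative change: how much the rate moves as a share of the non-artifact rate.
relative = {
    name: 100 * (with_ / without - 1) for name, (with_, without, _) in ROWS.items()
}

# Gap between subtracting the displayed rates and the reported difference.
# Three values each rounded to 0.1 can disagree by at most 0.15pp.
gaps = {
    name: abs((with_ - without) - reported)
    for name, (with_, without, reported) in ROWS.items()
}
mismatched = [name for name, gap in gaps.items() if gap > 0.05]

for name, change in relative.items():
    print(f"{name}: {change:+.0f}%")
print(mismatched)  # ['refines and iterates', 'questions reasoning']
```

In relative terms, fact-checking falls by about 40%, identifying missing context by about 25%, and questioning reasoning by about 20%. The two flagged rows differ by only 0.1pp, which rounding alone could explain.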

There are several possible explanations for this pattern. It might be that Claude creates polished, functional-looking outputs that don't seem to need further questioning: if the work looks finished, users might treat it as such. But it's also possible that artifact conversations involve tasks where factual precision matters less than aesthetics or functionality (designing a UI, for instance, versus writing a legal analysis). Or users might be evaluating artifacts through channels we can't observe, such as running code, testing an app elsewhere, or sharing a draft with a colleague, rather than expressing their evaluation within the conversation itself.

Whatever the explanation, the pattern is worth paying attention to. As AI models become increasingly capable of producing polished-looking outputs, the ability to critically evaluate those outputs, whether in direct conversation or through other means, will become more valuable rather than less.

Developing your own AI fluency

As with all skills, AI fluency is a matter of degree, and most of us can develop our techniques much further. Based on the patterns in our data, there are three areas where many users could improve:

Staying in the conversation. Iteration and refinement is the single strongest correlate of all other fluency behaviors in our data. So, when you get an initial response, it's worth treating it as only a starting point: ask follow-up questions, push back on any parts that don't feel right, and refine what you're looking for.

Questioning polished outputs. When AI models produce something that looks good, it's the perfect moment to pause and ask: is this accurate? Is anything missing? Does this reasoning hold up? As we discussed above, our data show that polished outputs coincide with lower rates of critical evaluation, even though users go to greater lengths to direct Claude's work at the outset.

Setting the terms of the collaboration. In only 30% of conversations do users tell Claude how they'd like it to interact with them. Try being explicit by adding instructions like "Push back if my assumptions are wrong," "Walk me through your reasoning before giving me the answer," or "Tell me what you're uncertain about." Establishing these expectations up front can change the dynamic of the rest of the conversation.
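
One way to make that last habit routine is to keep your terms in a reusable preamble. Here is a minimal sketch that prepends the three example instructions to a task; the opening_message function, the message layout, and the sample task are hypothetical, and the same text can simply be typed into a chat.

```python
# The three example instructions suggested above.
DEFAULT_TERMS = (
    "Push back if my assumptions are wrong.",
    "Walk me through your reasoning before giving me the answer.",
    "Tell me what you're uncertain about.",
)


def opening_message(task: str, terms: tuple[str, ...] = DEFAULT_TERMS) -> str:
    """Hypothetical helper: state the terms first, then the task."""
    if not terms:
        return task
    listed = "\n".join(f"- {term}" for term in terms)
    return f"How I'd like us to work:\n{listed}\n\nTask: {task}"


# Hypothetical task, for illustration only.
message = opening_message("Review my draft lesson plan.")
print(message)
```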

Limitations

This research comes with important caveats:

  • Sample limitations: Our sample reflects Claude.ai users who engaged in multi-turn conversations during a single week in January 2026. Since we think it is still relatively early in the diffusion of AI tools, these users likely skew towards early adopters who are already comfortable with AI, and they may not represent the broader population. Our sample should be understood as a baseline for this population, not as a universal benchmark. Because the data comes from a single week, it cannot capture seasonal or longitudinal effects. And because it's focused on Claude.ai, we don't capture how users interact with other AI platforms.
  • Partial framework coverage: In this study, we only assessed the 11 of the 24 behavioral indicators that are directly observable in conversations on Claude.ai. All behaviors related to the responsible and ethical use of AI outputs occur outside of these conversations, and are not captured.
  • Binary classification: For each conversation in our sample, we classify each behavior as either present or absent. This likely misses significant nuance, such as arguable or partial demonstrations of behaviors, or overlapping signals between them.
  • Implicit behaviors: Users might demonstrate fluency behaviors mentally (such as fact-checking Claude's claims against their own knowledge) without expressing them in conversation. This seems especially relevant for our data on artifacts, where users might be evaluating Claude's outputs through testing and practical use rather than through behaviors visible in the conversation.
  • Correlational findings: The relationships we identify are correlational. We don't know whether one behavior causes another, or whether they both reflect some common underlying factor, like task complexity or user preferences.
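
The caveat about correlation can be illustrated with a small sketch. Assume, hypothetically, that task complexity drives both iterating and questioning Claude's reasoning, and that the two behaviors are independent once complexity is known. All probabilities below are invented for illustration and are not estimates from our data.

```python
# Hypothetical task types: (share of tasks, P(iterates), P(questions reasoning)).
# Assumption: within a task type the two behaviors are independent,
# so neither one causes the other.
TASKS = {
    "complex": (0.5, 0.9, 0.30),
    "simple": (0.5, 0.5, 0.05),
}


def p_questions_given(iterated: bool) -> float:
    """P(questions reasoning | iteration status), pooled over task types."""
    joint = marginal = 0.0
    for share, p_iterate, p_question in TASKS.values():
        weight = share * (p_iterate if iterated else 1 - p_iterate)
        marginal += weight  # P(iteration status)
        joint += weight * p_question  # P(iteration status and questions)
    return joint / marginal


with_iteration = p_questions_given(True)
without_iteration = p_questions_given(False)
print(f"{with_iteration:.1%} vs {without_iteration:.1%}")  # 21.1% vs 9.2%
```

The pooled rates differ by more than 2x even though iterating has no effect on questioning in this toy setup: iterative conversations simply contain a larger share of complex tasks.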

Looking ahead

This study offers us a baseline that we can use to assess how AI fluency is changing over time. As AI capabilities evolve and adoption increases, we're aiming to learn whether users are developing more sophisticated behaviors, which skills are emerging naturally with experience, and which will require more intentional development.

In future work, we plan to extend our analysis in several directions. First, we plan to conduct "cohort analyses," comparing new users to experienced ones to understand how familiarity with AI correlates with fluency development. Second, we plan to use qualitative research methods to assess the behaviors that aren't directly observable in Claude.ai conversations. And third, we aim to explore the causal questions this work raises, such as whether encouraging iterative conversations leads to greater critical evaluation, or whether other interventions could do so more effectively.

In addition, we'd like to explore AI fluency behaviors in Claude Code, a platform mostly used by software developers. In preparation for this study, we conducted an initial analysis that found consistency between Claude Code conversations and those on Claude.ai. But this is still preliminary, and Claude Code's very different user base and functionality mean that more substantial research is necessary.

We expect the nature of AI fluency to evolve substantially over time. With this and future research, we're aiming to make that development visible, measurable, and actionable.

BibTeX

If you'd like to cite this post, you can use the following BibTeX entry:

@online{swanson2026aifluency,
author = {Kristen Swanson and Drew Bent and Zoe Ludwig and Rick Dakan and Joe Feller},
title = {Anthropic Education Report: The AI Fluency Index},
date = {2026-02-16},
year = {2026},
url = {https://www.anthropic.com/news/anthropic-education-report-the-ai-fluency-index},
}

Acknowledgements

Kristen Swanson designed the research, led the analysis, and wrote this report. Zoe Ludwig and Drew Bent contributed to framework alignment, messaging, and review. The 4D Framework for AI Fluency was developed by Rick Dakan and Joe Feller. Zack Lee provided technical support. Hanah Ho helped visualize the data. Keir Bradwell, Rebecca Hiscott, Ryan Donegan and Sarah Pollack provided communications review and guidance.

Footnotes

  1. When researching how people use AI models, protecting user privacy is paramount. For this project, we used our privacy-preserving analysis tool, which enables bottom-up discovery of AI usage patterns by distilling user conversations into high-level usage summaries, such as "troubleshoot code" or "explain economic concepts." For this analysis, we ran 11 separate binary classifiers (one per behavioral indicator) using Claude Sonnet 4 for behavioral classification and Claude Haiku 3.5 for language detection. This means a single conversation could indicate multiple AI fluency behavioral indicators. Conversations were filtered to substantive exchanges with multiple back-and-forths using a screener that excluded greetings, single-word exchanges, test messages, and pure chitchat. Manual review of 200 chats that were screened out indicated that chats of this nature did not qualify for any AI Fluency indicators, so we feel confident that the screener did not influence the relative rankings of AI fluency behaviors observed in the study. No personally identifiable information appears in the analysis.
  2. Behavioral indicators were calculated across a one-week sample (January 20–26, 2026) and held stable day-to-day, with most behaviors varying by only 1–5 percentage points. Saturday rates were slightly lower for some behaviors (e.g., iteration and refinement was 81.4% on Saturday compared to a weekday peak of 87.9%), suggesting modest differences in casual versus purposeful use, but no day showed meaningful structural deviation. Rates were also consistent across six languages (English, French, Spanish, Chinese, Japanese, and German), with most behaviors varying by 3 percentage points or fewer across language groups. Together, these findings suggest that the behavioral patterns captured here reflect consistent habits in how people engage with AI, rather than artifacts of timing, day of week, or linguistic and cultural context.
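
The steps described in these footnotes (screen conversations, run independent binary classifiers, then check stability across groups) can be sketched as follows. This is an illustration, not our analysis tool: simple keyword rules stand in for the model-based classifiers, the sketch reports the highest minus the lowest daily rate, and all names and toy conversations are hypothetical.

```python
from collections import defaultdict
from dataclasses import dataclass


@dataclass
class Conversation:  # hypothetical record layout
    day: str
    user_turns: list[str]


def passes_screener(conv: Conversation) -> bool:
    # Toy stand-in for the screener: multiple turns, not only single-word messages.
    turns = conv.user_turns
    return len(turns) >= 2 and any(len(turn.split()) > 1 for turn in turns)


def mentions(word: str):
    # Keyword stand-in for a model-based binary classifier.
    return lambda conv: any(word in turn.lower() for turn in conv.user_turns)


# Classifiers run independently, so one conversation can match several.
CLASSIFIERS = {
    "questions_reasoning": mentions("why"),
    "specifies_format": mentions("table"),
}


def spread_by_day(conversations: list[Conversation]) -> dict[str, float]:
    """Highest minus lowest daily rate for each behavior, in pp."""
    by_day = defaultdict(list)
    for conv in filter(passes_screener, conversations):
        by_day[conv.day].append(conv)
    spreads = {}
    for name, classify in CLASSIFIERS.items():
        rates = [100 * sum(map(classify, g)) / len(g) for g in by_day.values()]
        spreads[name] = max(rates) - min(rates)
    return spreads


# Hypothetical toy data; the final greeting is screened out.
toy = [
    Conversation("Tue", ["Draft a summary", "Why that order?"]),
    Conversation("Tue", ["List the risks", "Put them in a table"]),
    Conversation("Sat", ["Explain inflation", "Why does that follow?"]),
    Conversation("Sat", ["Plan my week", "Add the gym"]),
    Conversation("Sat", ["hi"]),
]

spreads = spread_by_day(toy)
print(spreads)  # {'questions_reasoning': 0.0, 'specifies_format': 50.0}
```

Grouping on a detected-language field instead of the day would give the corresponding check across languages.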