Tokens: why some inputs cost more than others

Claude usage is measured in tokens. Whether you're monitoring a usage bill or wondering when a rate limit will kick in, tokens are the unit of measurement. Learn what a token is, predict how many a piece of text will use, and see how tokens encode meaning.

15 min

You may remember a time when most LLMs couldn't tell you how many r's are in "strawberry." Why did that happen? The answer explains a surprising amount about what language models are good at, what they find hard, and how they use math to produce text. It also explains how your usage is calculated, which affects how quickly you'll hit a rate limit and what your API bill looks like.

Let's start with some role reversal.

This is a warm-up question, so just take your best guess.

Quick check

If you type "Hello Claude" and hit send, what do you imagine arrives at the model?

Three ways to represent text

Think about this three-character string: "Hi!". Now think about three different ways we could pass that information to a language model.

  1. Exactly as you see it, as a string: "Hi!".
  2. As a list of characters: ['H', 'i', '!']. The brackets [ ] mean list; this particular list has three items in it.
  3. As one number per character. Each character maps to a standard number (its ASCII/Unicode code): 'H' is 72, 'i' is 105, '!' is 33.

string:      "Hi!"
characters:  [ 'H', 'i', '!' ]
numbers:     [ 72,  105, 33  ]
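
If you'd like to check those numbers yourself, here's a minimal sketch in Python. It uses only the built-in ord and chr functions, which convert between a character and its Unicode code point.

```python
text = "Hi!"

chars = list(text)                 # one list item per character
numbers = [ord(c) for c in chars]  # one code point per character

print(chars)    # ['H', 'i', '!']
print(numbers)  # [72, 105, 33]

# The table is fixed, so the mapping also runs in reverse.
restored = "".join(chr(n) for n in numbers)
print(restored)  # Hi!
```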

All three approaches have their uses in code, but language models do a fourth, more strategic thing. What arrives is still a list of numbers, but instead of one number per character from a fixed table, it's one number per chunk of text, drawn from a vocabulary of chunks learned from training text.

A chunk of text with its numerical ID is called a token.
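
Here's a toy sketch of the idea. The chunks and IDs are made up for illustration, and the matching rule (greedily take the longest known chunk) is a simplification we're assuming here, not how Claude's tokenizer is implemented.

```python
# Hypothetical vocabulary: these chunks and IDs are invented for this example.
VOCAB = {"str": 101, "aw": 102, "berry": 103, "Hi": 104, "!": 105}


def tokenize(text, vocab):
    """Split text into (chunk, id) pairs using greedy longest match."""
    tokens = []
    start = 0
    while start < len(text):
        # Try the longest remaining slice first, then shrink it.
        for end in range(len(text), start, -1):
            chunk = text[start:end]
            if chunk in vocab:
                tokens.append((chunk, vocab[chunk]))
                start = end
                break
        else:
            raise ValueError(f"no known chunk starts at position {start}")
    return tokens


print(tokenize("Hi!", VOCAB))  # [('Hi', 104), ('!', 105)]

ids = [token_id for _, token_id in tokenize("strawberry", VOCAB)]
print(ids)  # [101, 102, 103]
```

Notice what happened to "strawberry": ten letters became three numbers, and nothing in 101, 102, 103 spells out where the r's are. That's a big part of why counting letters is harder for a model than it looks.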

Tokens

The widget below includes several pieces of text that you can tokenize. Click through the examples, tokenize each one, and see for yourself: how is a token different from a word?

Over or under?

Now that you know what tokens look like, see if you can predict how many tokens will be produced by tokenizing the following strings.
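
One way to sharpen your guesses is to compare two rough estimators. The length-based ratio of about 2.5 characters per token comes from Claude's current tokenizer, where 1M tokens is roughly 2.5M Unicode characters. The word list, the three-characters-per-token cost for unfamiliar text, and the URL are all made up for illustration. A real tokenizer will give different counts.

```python
import math
import re

# Hypothetical set of chunks we pretend are single tokens.
COMMON = {"the", "cat", "sat", "on", "mat", "and", "looked", "out",
          "window", "https", "example", "com"}


def estimate_by_length(text):
    """Rough average: about 2.5 characters per token."""
    return math.ceil(len(text) / 2.5)


def estimate_by_pieces(text):
    """Common words cost 1; anything else costs 1 per 3 characters (assumed)."""
    # Letter runs, digit runs, and single symbols; spaces are not counted.
    pieces = re.findall(r"[A-Za-z]+|\d+|[^\sA-Za-z\d]", text)
    return sum(1 if p.lower() in COMMON else math.ceil(len(p) / 3)
               for p in pieces)


sentence = "The cat sat on the mat and looked out the window."
url = "https://example.com/a7f3/xq9?id=84621&ref=zk_2b-x"  # made-up URL

for text in (sentence, url):
    print(len(text), estimate_by_length(text), estimate_by_pieces(text))
# 49 20 12
# 49 20 29
```

Both strings are 49 characters long, so the length-only estimate can't tell them apart. The piece-based estimate shows why the URL tends to cost more: punctuation and unfamiliar runs of letters and digits break into many small chunks.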

Why subwords?

You might be wondering: why not just one token per character, or one per word?

The set of unique tokens a tokenizer can produce is called its vocabulary. The ideal token size and vocabulary size are still open research questions, but most public tokenizers aim for a Goldilocks zone: chunks big enough to keep token counts low, and small enough to keep the vocabulary manageable. Take a look at the sentence "The tokenizer rocks." chopped up by three different tokenizers.

With tiny tokens (one per character) the sentence costs 20 tokens. That's going to be slow and expensive to process!

[T] [h] [e] [ ] [t] [o] [k] [e] [n] [i] [z] [e] [r] [ ] [r] [o] [c] [k] [s] [.]

With large tokens (one per word) the sentence costs only 4 tokens, but the model has to learn a huge vocabulary to cover niche words like "tokenizer":

[The] [ tokenizer???] [ rocks] [.]

With a middle ground (one token per word or subword) the sentence costs 5 tokens, without the vocabulary having to include as many specialized words:

[The] [ token] [izer] [ rocks] [.]
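
The three splits above can be reproduced with a short sketch. The regular expression and the hand-written subword table are assumptions for this example; real tokenizers learn their subword pieces from data.

```python
import re

sentence = "The tokenizer rocks."

# Tiny tokens: one per character, spaces included.
by_char = list(sentence)

# Large tokens: one per word (keeping its leading space) or punctuation mark.
by_word = re.findall(r" ?\w+|[^\w\s]", sentence)

# Middle ground: split rare words using a hypothetical, hand-written table.
SUBWORDS = {" tokenizer": [" token", "izer"]}
by_subword = [piece for word in by_word for piece in SUBWORDS.get(word, [word])]

print(len(by_char), len(by_word), len(by_subword))  # 20 4 5
print(by_subword)  # ['The', ' token', 'izer', ' rocks', '.']
```

The extra token buys reuse: a piece like "izer" can also help spell "organizer" or "optimizer" without either word needing its own vocabulary entry.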

A tokenizer's vocabulary is baked into the model, and cannot be changed after it is trained. Any specific model is said to be "locked to a tokenizer" because it only ever learned what token 4062 means, not what "quick" means.
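
A small sketch shows what goes wrong with a mismatch. Both tokenizers, the ID 512, and the plain-English "meanings" are hypothetical stand-ins; a real model stores what it learned as numbers, not labels.

```python
# Hypothetical tokenizers that assign different IDs to the same text.
tokenizer_a = {"quick": 4062, "banana": 512}
tokenizer_b = {"quick": 512, "banana": 4062}

# Stand-in for what a model trained with tokenizer_a learned about each ID.
model_a_knows = {4062: "moves fast", 512: "yellow fruit"}

matched = model_a_knows[tokenizer_a["quick"]]
mismatched = model_a_knows[tokenizer_b["quick"]]

print(matched)     # moves fast
print(mismatched)  # yellow fruit
```

You typed "quick" both times, but with the wrong tokenizer the model receives an ID it associates with something else entirely.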

Decoding output

So now you know that the text you send to a model becomes a list of token IDs before it's processed. A model's output is also a list of token IDs. Try decoding this reply.
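
Decoding is a lookup in the other direction: swap each ID for its chunk, then glue the chunks together. Here's a minimal sketch, assuming a made-up vocabulary and a made-up reply.

```python
# Hypothetical ID-to-chunk table and model reply, invented for illustration.
ID_TO_CHUNK = {7: "Token", 12: "izers", 31: " are", 48: " neat", 2: "!"}
reply_ids = [7, 12, 31, 48, 2]

chunks = [ID_TO_CHUNK[token_id] for token_id in reply_ids]

# Spaces already live inside the chunks, so join with nothing in between.
decoded = "".join(chunks)
print(decoded)  # Tokenizers are neat!

# Treating each token as a word and adding spaces garbles the result.
garbled = " ".join(chunks)
print(garbled)  # Token izers  are  neat !
```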

From tokens to meaning

Tokenization gives every chunk of text a number, but tokens with similar IDs, like 9906 and 9907, aren't necessarily related in meaning; they're just neighbors in a list. A model needs a way to know that cat and kitten are close in meaning, even if their IDs are far apart in the vocabulary. Models do this by assigning each token a multi-dimensional score: a list of numbers, one per dimension.

Let's start with a 2D scoring system.
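
In this sketch, each animal gets a score for "cute" and a score for "big", and closeness in meaning is treated as straight-line distance between points. The scores for "cat" match the ones used later in this lesson; all the others are made up.

```python
import math

# (cute, big) scores. Every entry except "cat" is a hypothetical value.
SCORES = {
    "cat": (8.0, 3.5),
    "kitten": (9.5, 1.5),
    "tiger": (6.0, 8.0),
    "elephant": (5.0, 10.0),
    "spider": (1.0, 0.5),
}


def neighbors(word):
    """Return the other words, nearest first, by Euclidean distance."""
    others = [w for w in SCORES if w != word]
    return sorted(others, key=lambda w: math.dist(SCORES[word], SCORES[w]))


print(neighbors("cat"))  # ['kitten', 'tiger', 'elephant', 'spider']
print(math.dist(SCORES["cat"], SCORES["kitten"]))  # 2.5
```

Token IDs never enter the calculation. Only the scores decide who ends up nearby.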

Embeddings

An LLM embedding works the same way as the scoring you just did. Each word (or really, each token) becomes a point, and similar words (tokens) land near each other. Real embeddings are more complicated in two ways:

  1. An LLM embedding has thousands of dimensions, not just two. Imagine adding an axis for "dangerous" to help separate our tiger from our kitten, then adding thousands more.
  2. The meaning captured in a single dimension isn't labeled, and there may not even be a good human word for it. Cuteness is in there somewhere, but there's no axis explicitly named "cuteness." The model discovers its dimensions during training, and decoding what they mean is one focus of interpretability research.

Examine "cat" in 2, 3, and thousands of dimensions

2 dimensions       "cat" = [ 8.0,  3.5 ]                                cute, big
3 dimensions       "cat" = [ 8.0,  3.5,  1.0 ]                          cute, big, dangerous
4,096 dimensions   "cat" = [ 0.031, -0.184, 0.772, …, -0.094 ]          (no labels)

The exact number of dimensions varies by model. 4,096 is a common size in open-weight models.
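
To see what an extra dimension buys you, here's a sketch that measures the same pairs with and without the "dangerous" axis. All scores (and the pony) are hypothetical, and Euclidean distance is our assumed measure of "nearby"; cosine similarity is another common choice.

```python
import math

# Hypothetical (cute, big, dangerous) scores.
SCORES = {
    "kitten": (9.5, 1.5, 0.5),
    "pony": (7.0, 7.5, 2.0),
    "tiger": (6.0, 8.0, 9.5),
}


def distance(a, b, dims):
    """Euclidean distance using only the first `dims` dimensions."""
    return round(math.dist(SCORES[a][:dims], SCORES[b][:dims]), 2)


print(distance("tiger", "kitten", 2), distance("tiger", "kitten", 3))  # 7.38 11.64
print(distance("tiger", "pony", 2), distance("tiger", "pony", 3))      # 1.12 7.58
```

In two dimensions the tiger and the pony are practically twins. The third dimension pulls them apart, and the same distance formula works unchanged for 4,096 dimensions.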

Want to explore embeddings further? Ask Claude to build you a visualization:

I'm learning about embeddings. I understand that a token becomes a point in a space with many dimensions, that similar tokens land near each other, and that the dimensions aren't labeled with human words. Help me build intuition by making an interactive visualization: place a couple of dozen everyday words in a small embedding space, let me pick any word and see its nearest neighbors, and let me add a word of my own to see where it lands and why.

Recap

So now you know that the text you send to an LLM becomes a series of tokens, and tokens become embeddings.

text:        "Hi"
token:       [ 13347 ]
embedding:   [ 0.12, -0.48, 0.91, …, 0.07 ]
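
Both steps can be sketched as lookups: text to ID, then ID to a row in a table. The vocabulary size and dimension count below are assumptions kept small for readability, and the random numbers stand in for values a real model would learn during training.

```python
import random

VOCAB = {"Hi": 13347}          # the ID from the example above
VOCAB_SIZE, DIMS = 20_000, 8   # hypothetical sizes

# One row per token ID. Random placeholders, not learned values.
rng = random.Random(0)
embedding_table = [[rng.uniform(-1, 1) for _ in range(DIMS)]
                   for _ in range(VOCAB_SIZE)]

token_ids = [VOCAB["Hi"]]                               # text -> tokens
embeddings = [embedding_table[t] for t in token_ids]    # tokens -> embeddings

print(token_ids)                            # [13347]
print(len(embeddings), len(embeddings[0]))  # 1 8
```

In this picture, the token ID's only job is to say which row to fetch; the meaning lives in the row.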

Congratulations! This is a huge step towards understanding how a language model works.

You may already suspect that the information captured in embeddings (cuteness, size, and everything else they score) plays a huge part in how a language model makes sense of its inputs and picks its outputs. If so, your intuition is correct!

If these four statements feel true, you've got what this lesson set out to teach.

  • You can explain why a 100-character URL costs more tokens than a 100-character sentence.
  • You can predict roughly how many tokens a chunk of text will be.
  • You know why a model is locked to its tokenizer, and why rarer words are chopped into pieces.
  • You can explain, using the words "score," "dimension," and "nearby," what an embedding is and why it matters.
