The unified Claude experience: what admins need to know

Chat and Cowork merge into one Claude experience on web, desktop, and mobile.

Availability. Generally available for Claude Enterprise organizations. Admins can turn it on today for the whole organization. To start with selected roles instead, first move the members you want to exclude to a custom role with it turned off, then add the members you want to include to a role with Chat and Cowork unified turned on. If you take no action, it turns on by default on the date in your general availability email. To opt out for now, select Keep disabled in Organization settings > Capabilities.

Overview

Members no longer choose between chat and Cowork before they start. Conversations start as a chat. When a task needs to run code or work with files, Claude continues the same conversation in an isolated cloud sandbox managed by Anthropic, then returns the finished work for review.

One conversation, two modes. Claude decides when to upgrade a chat to a workspace, and does so when the task calls for action: running code, creating or editing files, analyzing a dataset, or working across connected tools. Claude usually stays in chat for questions, brainstorming, and summarizing pasted text.

  • Work moves across devices. Members can start a task in the desktop app and pick it up on web or mobile.
  • Local access stays optional. Through the desktop app, members can link their computers so Claude can work with local folders, local MCP servers, and applications. Your device policies govern this access, and for web, mobile, and scheduled tasks, so does the Computer access setting.
  • The conversation stays on record. Chat history, sharing, export, the Compliance API, and your data retention setting all operate on the conversation.
  • A sandbox for each conversation. Each conversation that needs a sandbox gets its own virtual machine, managed by Anthropic. After a few idle minutes, the virtual machine stops and its disk is saved as an encrypted snapshot.
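
One way to picture the sandbox lifecycle is as a small state machine per conversation. This is a minimal sketch, not Anthropic's implementation. All names are hypothetical.

```python
from dataclasses import dataclass
from enum import Enum, auto


class SandboxState(Enum):
    NONE = auto()     # chat only, no virtual machine yet
    RUNNING = auto()  # virtual machine is up
    STOPPED = auto()  # virtual machine stopped, disk kept as a snapshot


@dataclass
class Conversation:
    """Hypothetical model: each conversation that needs a sandbox gets its own."""
    sandbox: SandboxState = SandboxState.NONE

    def handle_turn(self, needs_workspace: bool) -> None:
        if needs_workspace:
            self.sandbox = SandboxState.RUNNING

    def go_idle(self) -> None:
        # After a few minutes idle, a running sandbox stops.
        if self.sandbox is SandboxState.RUNNING:
            self.sandbox = SandboxState.STOPPED


convo = Conversation()
convo.handle_turn(needs_workspace=False)  # a question: stays in chat
convo.handle_turn(needs_workspace=True)   # run code: sandbox starts
convo.go_idle()                           # a few minutes idle: sandbox stops
print(convo.sandbox.name)  # prints STOPPED
```

The conversation object outlives every sandbox state change. History, export, and retention work from the conversation.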

Cost and controls

Spend

  • Pricing stays usage-based, and the spend controls you have today apply. Depending on the task, agentic work can use more tokens than a quick chat; Claude Enterprise admins have controls for managing this usage.
  • Spend limits can be set at the organization, group, and member level, and pooled group budgets give a group one shared monthly amount to draw from.
  • Your model allowlist applies to unified Claude.
  • Efficient mode keeps unified Claude on Sonnet and Haiku models, and new sessions start on Claude Sonnet 5.5 at low effort. Turn it on for the whole organization on the Models page, or for specific custom roles. Other products aren't affected.
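
To reason about how spend limits stack for one member, here is a rough sketch. The organization limit is the hard ceiling, and every request counts against both the member's own monthly limit and the group's pool, so for a member with one pooled budget the tightest of the three is the one that binds. The function name and dollar amounts are made up for illustration.

```python
from typing import Optional


def headroom(limits: dict[str, tuple[Optional[float], float]]) -> Optional[float]:
    """Hypothetical helper: map level -> (limit, spent) to remaining spend.

    With one pooled budget, the level with the least room left binds. None means no limit is set.
    """
    remaining = [cap - spent for cap, spent in limits.values() if cap is not None]
    return max(0.0, min(remaining)) if remaining else None


# Illustrative values only.
limits = {
    "organization": (10_000.0, 4_000.0),
    "group_pool": (1_000.0, 950.0),  # one monthly amount shared by the group
    "member": (200.0, 20.0),
}

print(headroom(limits))  # prints 50.0
```

A member with plenty of personal budget left can still be held back by a nearly spent group pool.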

Security controls

  • Identity carries over. SSO (SAML/OIDC), SCIM provisioning, and tenant restrictions apply, with no separate sign-in.
  • Connector policies (Blocked, Needs approval, and per-role restrictions) are enforced by Anthropic outside the sandbox, on every remote connector call. Turn off Always allow to have Claude ask for permission.
  • Sharing. Conversations where Claude did agentic work, like running code or creating files, can be shared only when both Share chats and Share cloud sessions are on.
  • Network egress is off by default for Enterprise. Choose off, package managers only, a custom list of domains, or all domains.
  • Approval modes. Turn off Skip all approvals, Automatically approve, and Always allow so Claude asks before calling a connector or using a linked computer. Shell and file work inside the cloud sandbox doesn't ask.
  • Computer access and Trusted Devices control whether web, mobile, and scheduled tasks can use a member's linked computer, and require members to verify each new device.
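
The sharing, egress, and approval rules above can be written as simple checks, which may help when reviewing a configuration. This is a sketch of the stated rules, not a product API. The class, field, and action names are hypothetical, and the package host is a placeholder.

```python
from dataclasses import dataclass
from enum import Enum, auto


class Egress(Enum):
    OFF = auto()
    PACKAGE_MANAGERS = auto()
    CUSTOM = auto()
    ALL = auto()


# Placeholder: not the real list of package manager hosts.
PACKAGE_HOSTS = frozenset({"packages.example.com"})


@dataclass(frozen=True)
class Settings:
    """Hypothetical settings record. Only the egress default comes from the article."""
    share_chats: bool = False
    share_cloud_sessions: bool = False
    egress: Egress = Egress.OFF
    custom_domains: frozenset = frozenset()
    skip_all_approvals: bool = False
    automatically_approve: bool = False
    always_allow: bool = False

    def can_share_agentic(self) -> bool:
        # Agentic conversations need both toggles.
        return self.share_chats and self.share_cloud_sessions

    def can_reach(self, host: str) -> bool:
        if self.egress is Egress.ALL:
            return True
        if self.egress is Egress.CUSTOM:
            return host in self.custom_domains
        if self.egress is Egress.PACKAGE_MANAGERS:
            return host in PACKAGE_HOSTS
        return False

    def always_asks(self, action: str) -> bool:
        # Shell and file work inside the cloud sandbox doesn't ask.
        if action not in {"connector", "linked_computer"}:
            return False
        # Claude asks when all three approval modes are off.
        return not (self.skip_all_approvals
                    or self.automatically_approve
                    or self.always_allow)


s = Settings(share_chats=True)
print(s.can_share_agentic())           # prints False
print(s.can_reach("example.com"))      # prints False
print(s.always_asks("connector"))      # prints True
print(s.always_asks("sandbox_shell"))  # prints False
```

Because in-sandbox work doesn't prompt, the egress setting is the control to review for what sandbox code can reach on the network.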

Management and visibility

Turn on the unified experience

  • Requires two settings: Chat, and Cloud code execution and file creation. Cowork and Cowork in the cloud don't need to be on.
  • Owners or Primary Owners turn on Chat and Cowork unified in Organization settings > Capabilities, which gives it to everyone on a built-in role. To limit access, first move the members you want to exclude to a custom role with it turned off in Organization settings > Roles. Sync role membership through SCIM to add members in waves.
  • Most scheduled tasks keep running with no changes. Tasks that use files or tools on a member's computer need that computer on and the Claude desktop app open. Session history carries over, and sessions run locally stay on that computer.

Roll it out in three steps:

  1. Review. Share this information with IT, security, and procurement. Your review covers two components: Claude chat and Cowork in the cloud.
  2. Pilot in a sandbox organization or with one role, after checking your egress, connector, sharing, and Computer access settings.
  3. Expand in waves after two to four weeks of monitoring usage and feedback.
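
Before a pilot, it can help to work out who would get access once the setting is on. The sketch below models the prerequisites and role rules described above. The types, role names, and members are hypothetical. A custom role's toggle only takes effect when the organization-level setting is also on.

```python
from dataclasses import dataclass


@dataclass(frozen=True)
class Org:
    """Hypothetical view of the organization-level settings."""
    chat: bool
    cloud_code_and_files: bool  # Cloud code execution and file creation
    unified: bool               # Chat and Cowork unified


@dataclass(frozen=True)
class Role:
    """Hypothetical role record; `unified` matters only for custom roles."""
    built_in: bool
    unified: bool = False


def has_unified(org: Org, role: Role) -> bool:
    # Both prerequisites must be on. Cowork settings are not required.
    # The organization-level setting must also be on for custom roles.
    if not (org.chat and org.cloud_code_and_files and org.unified):
        return False
    # Built-in roles get it automatically; custom roles follow their own toggle.
    return role.built_in or role.unified


# Illustrative members and roles.
members = {
    "ana": Role(built_in=False, unified=True),   # pilot role
    "ben": Role(built_in=False, unified=False),  # holdback role
    "cy": Role(built_in=True),                   # not yet moved off a built-in role
}
org = Org(chat=True, cloud_code_and_files=True, unified=True)
enabled = sorted(name for name, role in members.items() if has_unified(org, role))
print(enabled)  # prints ['ana', 'cy']
```

The third member shows why order matters: anyone still on a built-in role gets access as soon as the setting is turned on, so move excluded members first.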

Usage and analytics

  • Its own line. Usage is reported as Chat and Cowork unified. Only the reporting line changes; how usage is counted and billed stays the same.
  • Add it in. When you total Chat and Cowork spend, tokens, or messages, include the unified line. For headcount, use the overall active users count.
  • Analytics. A Chat and Cowork unified analytics dashboard sits under Analytics > Chat and Cowork unified. New activity can take up to two days to show up.
  • APIs. Existing keys work with the Compliance, Analytics, Cost and Usage, and Admin APIs.
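
A minimal sketch of the totaling advice, assuming you have already exported usage per product line. The row layout, amounts, and member names are made up and don't reflect any API's response format. It also shows the likely reason to use the overall active users count: one member can appear under more than one line.

```python
# Hypothetical export with made-up values; spend is in cents.
rows = [
    {"line": "Chat", "spend": 12_000, "users": {"ana", "ben"}},
    {"line": "Cowork", "spend": 8_000, "users": {"ben"}},
    {"line": "Chat and Cowork unified", "spend": 5_000, "users": {"ana", "cy"}},
]

# Spend, tokens, and messages are additive, so include the unified line in the total.
total_spend = sum(r["spend"] for r in rows)
without_unified = sum(r["spend"] for r in rows if r["line"] in {"Chat", "Cowork"})

# Headcount is not additive: summing per-line counts repeats members.
summed_users = sum(len(r["users"]) for r in rows)
distinct_users = len(set().union(*(r["users"] for r in rows)))

print(total_spend, without_unified)  # prints 25000 20000
print(summed_users, distinct_users)  # prints 5 3
```

A report that only adds Chat and Cowork undercounts spend, and one that adds per-line user counts overstates headcount.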

Data retention

  • Conversations, and the cloud sessions started in them, follow member deletion or your custom retention setting (30-day minimum), per our data retention practices.
  • Not covered by custom retention: standalone Cowork cloud sessions, scheduled task runs, Cowork history stored on a member's computer, and memory of members who have left your organization.
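
For a data inventory, the coverage rules above can be sketched as a lookup. The category labels and function are hypothetical, and the date the retention clock starts from is an assumption left to the caller, since it isn't specified here.

```python
from datetime import date, timedelta
from typing import Optional

MIN_RETENTION_DAYS = 30

# Hypothetical labels for the data categories listed above.
COVERED = {"conversation", "cloud_session_in_conversation"}
NOT_COVERED = {
    "standalone_cowork_cloud_session",
    "scheduled_task_run",
    "local_cowork_history",
    "departed_member_memory",
}


def retention_end(kind: str, start: date, days: int) -> Optional[date]:
    """Return when custom retention would end, or None if it doesn't apply.

    Assumption: `start` is whatever event begins the retention clock.
    """
    if days < MIN_RETENTION_DAYS:
        raise ValueError("custom retention has a 30-day minimum")
    if kind in NOT_COVERED:
        return None
    if kind not in COVERED:
        raise KeyError(kind)
    return start + timedelta(days=days)


print(retention_end("conversation", date(2025, 1, 1), 90))        # prints 2025-04-01
print(retention_end("scheduled_task_run", date(2025, 1, 1), 90))  # prints None
```

A None result flags data that your custom retention setting won't remove and that may need separate handling in your review.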

Important exceptions. Not yet available for organizations using zero data retention for Claude Code, the HIPAA-ready configuration, or customer-managed encryption keys. These organizations stay on their current configuration. On mobile, admins can't yet limit access to selected roles, but they can block mobile access through their identity provider.
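
If you manage several organizations, a quick eligibility check might look like the following sketch. The flag and organization names are hypothetical; the three blocking configurations are the ones named above.

```python
# Hypothetical flag names mapped to the configurations that block availability.
BLOCKERS = {
    "zdr_claude_code": "zero data retention for Claude Code",
    "hipaa_ready": "HIPAA-ready configuration",
    "customer_keys": "customer-managed encryption keys",
}


def blockers(flags: set[str]) -> list[str]:
    """Return the blocking configurations in use; any one is enough to block."""
    return [label for flag, label in BLOCKERS.items() if flag in flags]


# Illustrative organizations and their enabled flags.
orgs = {"org-a": {"sso"}, "org-b": {"sso", "customer_keys"}}
eligible = [name for name, flags in orgs.items() if not blockers(flags)]
print(eligible)  # prints ['org-a']
```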
