This video shows Claude in Cowork. If you don’t see Cowork, start a new conversation in Claude and follow the same steps.
Watch the full workflow in the video, then follow the steps below to set it up yourself.
In the video, Mark, a product lawyer, gets a Slack message from a product manager: does a feature change reopen a review he wrote in January? He has a few minutes and none of the context he had when he wrote the memo. A scheduled task has already sorted his morning, a skill pulls up the prior decision, and he verifies the source line before he replies.
Step 1: Set up the brief skill
Set up once
Everything in this workflow runs on one skill: /brief. It knows where your past decisions live and how your reviews are structured, and it reports back what was concluded, with a citation for every claim.
You’ll use it two ways: a daily mode that sorts your morning in step 2, and a topic mode that answers a specific question in step 3. The Legal plugin ships with /brief already built. You add the plugin, point it at your sources, and tell Claude to tailor it to your team.
Add the plugin and set it up:
- Open the Legal plugin and add it. The plugin comes with the /brief skill, built on how a working legal team uses it.
- Connect the tools the skill draws on: your inbox, calendar, task tracker, chat, and wherever your reviews and decisions are stored. The skill reads across all of them.
- In the chat bar, pick a place Claude can read, edit, and save to (a working folder in the desktop app, or a project), so every brief lands somewhere you can find it later.
With the plugin added and your sources connected, tell Claude to tailor /brief to your team — where your decisions live, how your reviews are structured, and the format you read fastest:
Customize the /brief skill from the Legal plugin for my team. Our reviews and past decisions live in [where our reviews are stored] — set up the daily memo and the topic brief around how my reviews are structured and the format I read fastest.
Claude walks through your document store and templates with you, rewrites the skill to match, and shows the result as a file card. Select Save plugin to add it to your account. Then run /brief on a question you already know the answer to, check the citations, and tell Claude to fix anything it got wrong.
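If it helps to see that test run spelled out, here is a minimal sketch of the comparison you’re making by eye: which sources should the brief have cited, and which did it actually cite? KnownCase, citation_gaps, and the source labels are all hypothetical names made up for illustration; they aren’t part of the plugin.

```python
from dataclasses import dataclass


@dataclass
class KnownCase:
    """Hypothetical record of a question you have already answered."""
    question: str
    expected_sources: set[str]  # sources a correct brief should cite


def citation_gaps(case: KnownCase, cited: set[str]) -> dict[str, list[str]]:
    """Compare the sources a brief cited with the ones you expected."""
    return {
        # Expected but absent: the skill may be looking in the wrong place.
        "missing": sorted(case.expected_sources - cited),
        # Cited but not expected: worth opening to see why it was pulled in.
        "unexpected": sorted(cited - case.expected_sources),
    }


# Made-up sample labels, not real documents.
case = KnownCase(
    question="What did we conclude in review A?",
    expected_sources={"review-a#scope", "review-a#conclusion"},
)
gaps = citation_gaps(case, {"review-a#conclusion", "draft-notes#intro"})
print(gaps)
# {'missing': ['review-a#scope'], 'unexpected': ['draft-notes#intro']}
```

Either list gives you something concrete to hand back to Claude: a source it missed, or one it shouldn’t have leaned on.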
Step 2: Schedule the morning brief
Set up once
Put the /brief skill from step 1 on a morning schedule, so it runs on its own and you don’t type the same prompt every day. At the time you set in the scheduled task, it reads your inbox, tracker, and chat and leaves one short memo: what’s due today, what’s new, what’s urgent. You open Claude to a sorted list instead of a full inbox to triage.
There are two ways to create the scheduled task: ask Claude to set it up, or open Scheduled in the sidebar and add a new one.
Here’s a prompt to set it up. Replace the bracketed parts with your own details:
Set up a scheduled task for every [weekday at 8am]: read my [Gmail, issue tracker, and Slack] and run /brief in daily mode to write a memo with what's due today, what's new, and what's urgent.
If the scheduled task uses a folder on your computer, keep the computer on and awake, with the Claude desktop app open, so Claude can access the folder.
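To make the memo’s three headings concrete, here is a rough sketch of one way items could be sorted into them. It isn’t how /brief works internally. The Item fields, the daily_memo function, and the rules (new means received since the last run; urgent means flagged or overdue) are assumptions for illustration.

```python
from dataclasses import dataclass
from datetime import date, datetime
from typing import Optional


@dataclass
class Item:
    """Hypothetical message or ticket pulled from one of your tools."""
    title: str
    source: str
    received: datetime
    due: Optional[date] = None
    flagged: bool = False


def daily_memo(
    items: list[Item], now: datetime, last_run: datetime
) -> dict[str, list[str]]:
    """Sort items under the memo's headings; one item can appear in several."""
    memo: dict[str, list[str]] = {"due today": [], "new": [], "urgent": []}
    today = now.date()
    for item in items:
        line = f"{item.title} ({item.source})"
        if item.due == today:
            memo["due today"].append(line)
        # Assumption: "new" means it arrived after the previous memo.
        if item.received > last_run:
            memo["new"].append(line)
        # Assumption: "urgent" means flagged, or past its due date.
        if item.flagged or (item.due is not None and item.due < today):
            memo["urgent"].append(line)
    return memo


# Made-up sample items and dates.
items = [
    Item("Vendor terms", "tracker", datetime(2025, 2, 27, 9), due=date(2025, 3, 4)),
    Item("Feature question", "chat", datetime(2025, 3, 3, 17), flagged=True),
    Item("Policy sign-off", "inbox", datetime(2025, 2, 20, 11), due=date(2025, 3, 1)),
]
memo = daily_memo(items, now=datetime(2025, 3, 4, 8), last_run=datetime(2025, 3, 3, 8))
for heading, lines in memo.items():
    print(f"{heading}: {', '.join(lines)}")
```

Deciding what counts as urgent is the part worth telling Claude when you tailor the skill, since it likely differs from team to team.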
Step 3: Run a brief on a question
Per question
In step 2 you put /brief on a schedule for the daily memo. The other way to use it is on demand: when a specific question lands, you run /brief on that one question and get a cited answer back in minutes. In the video, the question is whether a feature change reopens a review from January.
It’s the same skill, so it already knows where your reviews live. Your prompt only has to carry the question:
/brief does [the new request] change our conclusion on [the prior review]?
The brief comes back short and organized: what you’d decided before, what’s different now, and where the two don’t line up. Every point links to the exact source it came from, so you can check it yourself — which is the next step.
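The shape of that comparison can be sketched in a few lines: line up the prior review and the new request topic by topic, and keep a source on every point. Point, compare, and the sample topics are hypothetical, and the plain string comparison is a stand-in for the actual reading of both documents.

```python
from dataclasses import dataclass


@dataclass(frozen=True)
class Point:
    """Hypothetical claim paired with the source it came from."""
    text: str
    source: str


def compare(prior: dict[str, Point], request: dict[str, Point]) -> dict[str, list[str]]:
    """Group the request's topics by how they relate to the prior review."""
    result: dict[str, list[str]] = {"unchanged": [], "reopened": [], "not covered": []}
    for topic, now in request.items():
        before = prior.get(topic)
        if before is None:
            # The prior review never addressed this topic.
            result["not covered"].append(f"{topic} [{now.source}]")
        elif before.text == now.text:
            # Assumption: identical wording means nothing changed.
            result["unchanged"].append(f"{topic} [{before.source}]")
        else:
            # A mismatch cites both sides so each can be checked.
            result["reopened"].append(f"{topic} [{before.source} vs {now.source}]")
    return result


# Made-up sample content.
prior = {
    "audience": Point("existing customers", "review#2"),
    "consent": Point("opt-in", "review#4"),
}
request = {
    "audience": Point("existing customers", "request#1"),
    "consent": Point("on by default", "request#2"),
    "sharing": Point("one new vendor", "request#3"),
}
brief = compare(prior, request)
print(brief["reopened"])
# ['consent [review#4 vs request#2]']
```

Making the source a required field mirrors the promise above: a point can’t enter the brief without something to click.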
Step 4: Verify before you sign
Per question
Step 3 gave you the brief: the question answered quickly, with every claim cited back to its source. Before you act on it, read the source behind the finding you’ll rely on. You’re the one signing the reply.
To check the part that matters:
- Find what the question reopens — the brief lists the parts of your prior review it affects.
- Click the citation on the claim you’re relying on — every claim links back to its source section.
- Read the line in the source — check that the brief quoted it correctly.
- Make your call — the answer is yours to sign once you’ve read the source yourself.
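The mechanical half of this check, whether the quoted words really appear in the source, can be sketched as below. The function names and sample text are hypothetical, and the sketch assumes that only line breaks and curly quotation marks should be ignored when matching.

```python
import re


def normalize(text: str) -> str:
    """Straighten curly quotes and collapse runs of whitespace."""
    # Assumption: these are the only differences safe to ignore.
    text = text.replace("\u2018", "'").replace("\u2019", "'")
    text = text.replace("\u201c", '"').replace("\u201d", '"')
    return re.sub(r"\s+", " ", text).strip()


def quote_appears(quote: str, section: str) -> bool:
    """Return True if a non-empty quote occurs word for word in the section."""
    needle = normalize(quote)
    return bool(needle) and needle in normalize(section)


# Made-up source text with a line break in the middle of the sentence.
section = "Approved on the condition that\nthe feature stays opt-in."
print(quote_appears("the condition that the feature stays opt-in", section))  # True
print(quote_appears("the feature stays opt-out", section))  # False
```

A match only shows the words are there. It can’t tell you whether the brief dropped a condition from the same sentence, which is why you still read the line yourself.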
Step 5: Reply and close the loop
Per question
Once you’ve verified the answer, finish the part of the work that happens in your other tools. Through connectors to your messaging and project-management tools, Claude can:
- Reply to your teammate — with a messaging connector (Gmail, Slack), Claude drafts the response right in the tool you’d send it from.
- Close out the request — with a task-tracker connector (Jira, Linear, Asana), Claude posts your decision, links the source, and marks the ticket done.
In Manual mode, Claude asks before it sends or changes anything, unless the tool is set to Always allow. You can ask for the reply and the close-out in one prompt:
Draft a reply to [the product manager] in [your messaging tool] — my view: [your call on the question]. Then close the ticket in [your task tracker]: post my decision and the brief's list of what the question reopens, link the source review, and mark it done.
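One prompt can still mean several approvals. Here is a minimal sketch of the Manual mode rule as described above, not Claude’s actual permission logic; Action, run_manual, the ask callback, and the tool names are assumptions for illustration.

```python
from dataclasses import dataclass
from typing import Callable


@dataclass(frozen=True)
class Action:
    """Hypothetical step that sends or changes something through a connector."""
    tool: str
    description: str


def run_manual(
    actions: list[Action],
    always_allow: set[str],
    ask: Callable[[Action], bool],
) -> list[str]:
    """Return the descriptions of the actions that went ahead."""
    done = []
    for action in actions:
        # Ask before sending or changing anything, unless the tool is on Always allow.
        needs_approval = action.tool not in always_allow
        if needs_approval and not ask(action):
            continue  # declined, so this step is skipped
        done.append(action.description)
    return done


# Made-up plan.
plan = [
    Action("chat", "draft reply"),
    Action("tracker", "mark ticket done"),
]
# Chat is on Always allow, and every approval request is declined.
done = run_manual(plan, always_allow={"chat"}, ask=lambda action: False)
print(done)
# ['draft reply']
```

In this sketch the ticket stays open because the tracker still asks first, while the chat step goes through without a prompt.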
Make it yours
This setup isn’t legal-specific and can work for any role that fields fast questions about past decisions:
- Support and escalations — what did we tell this customer last time, and what’s changed since?
- Compliance and risk — which assessments does this change reopen?
- Finance — what assumptions did we approve in the last forecast, and does the new request hold to them?
- Engineering on-call — what did we decide about this system’s failure modes, and does the new alert fit a known one?
The setup is the same every time:
- Get a skill that knows where your decisions are recorded and how you read them — from a plugin you tailor, or one you describe to Claude.
- Schedule it so the day is sorted before you start it.
- Run a brief on the question; verify the source line before you sign.
- Close the loop with a connector so the decision lands where your team can find it.
Learn more
- Introduction to Claude Cowork. Take the full course to dive deeper into the product.
- Customize Claude. Learn how to set up connectors, skills, and instructions.
- AI Fluency: Framework and Foundations. Take the full AI fluency course to work towards effective, efficient, and ethical AI use.
- The 4 Ds of AI Fluency. Learn practical skills and mental models behind building AI fluency.
- Use Claude Cowork safely. Understand access, approvals, and what Claude can see.