About a third of conversations with Claude produce a written deliverable, like a document or presentation (Anthropic Economic Index, June 2026). With Claude Slides, you can ask for a deck in any conversation with Claude. It opens beside the conversation, where you can edit it, present it and download it.
1. Ask for a deck
You can ask for a deck in any conversation with Claude, on the web, in the desktop app, in the mobile app, or in Claude Code.
Before you ask, think about what Claude should know. The more context it has, the better the deck will be. Say what the deck is for and who will read it, then give Claude:
- Information: Attach your files, such as a memo or your meeting notes, or name the project or connected tool they're in.
- Design: Attach a past deck you like, or name your design system.
You can also start without any files. Paste in rough notes, or use dictation or voice mode to talk through what you want to say. Ask Claude for an outline, correct it, then ask for the deck.
Here are a few ways to ask:
- From a document or notes: "Turn the attached strategy memo into a 10-slide deck for Thursday's leadership review. Build it around the memo's recommendations, one slide each, and end on the decisions we need from the room."
- From numbers in a connected tool: "Pull Q3 revenue, new customers and churn for my accounts from our CRM and make a quarterly review deck for regional leadership. Keep it to one chart per slide."
- From a deck you already have: "Use last quarter's board update (attached) as the pattern and rebuild it with the Q3 numbers in this spreadsheet. Flag any slide where the story changed direction."
You can also open Artifacts in the sidebar and start a deck under Make something new, then describe it in the conversation that opens.
2. What to expect while Claude builds
When you give Claude a lot of information, it may get straight to work. When your request is shorter, it may ask a few questions first, or share a short outline for you to respond to.
If a fact or figure isn't in your material, Claude is designed to ask you for it, or to leave a visible placeholder on the slide and mention it in its reply.
Always review Claude's work and check the details. Look at the places where Claude made an assumption, and check figures against your source material before you present. To learn more about evaluating Claude's output, read How people check Claude's work, our education report.
[Example: Claude shares its plan before it builds, then leaves a placeholder for a figure it didn't have.]
3. Keep it on brand
Claude can build your deck in your brand's fonts and colors when you have a design system set up in Claude. What to do depends on what you have:
- You have a design system: Claude uses your own default if you've set one. Otherwise it uses your organization's, unless you've turned that off for yourself. If there's no default at all, it asks which design system to use. To use a different one for this deck, choose it in the message box under + > Design system before you send the request.
- Your design system is in standalone Claude Design (claude.ai/design): it has to be migrated first. One person can migrate every design system in your organization from the Artifacts page. See Migrate from standalone Claude Design.
- You don't have one yet: attach a deck or brand file and ask Claude to match its look. To start every future deck on brand, see Setting up a design system in Claude.
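If you already have a design system, the order Claude checks can be sketched as a short function. This only models the rules described in this section and is not Claude's code. The function and parameter names are hypothetical.

```python
from typing import Optional


# Hypothetical model of the selection order, not a real Claude API.
def pick_design_system(
    chosen_for_this_deck: Optional[str] = None,
    personal_default: Optional[str] = None,
    org_default: Optional[str] = None,
    org_default_turned_off: bool = False,
) -> Optional[str]:
    """Return the design system to use, or None if no default applies."""
    # A choice under + > Design system applies to this deck.
    if chosen_for_this_deck:
        return chosen_for_this_deck
    # Your own default comes before your organization's.
    if personal_default:
        return personal_default
    # The organization's default applies unless you've turned it off.
    if org_default and not org_default_turned_off:
        return org_default
    # No default applies. If there's no default at all, Claude asks which one to use.
    return None


# Example names are made up.
print(pick_design_system(personal_default="My kit", org_default="Company kit"))  # My kit
```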
4. Change the deck
You can change the deck yourself, leave a comment for Claude, or ask in the conversation. Changes save as you make them, so there's no Save button.
By hand
Edit a slide the way you would in PowerPoint or Keynote: click to select, double-click text to retype it, and drag to move or resize. Use the toolbar to add text, images, tables and shapes. Properties shows the settings for what you selected, such as font and color.
Use the slide thumbnails to add, reorder or duplicate slides. Skip slide leaves a slide out when you present or download, without deleting it.
With a comment
Use a comment to change one part of a slide. Turn on comments, click the chart or text you want changed, and write your request. Keep Send to Claude checked and post it. Claude makes the change and replies in the comment thread. You need edit access to the deck to send a comment to Claude.
By asking
To change several slides, their order, or the look of the whole deck, ask in the conversation beside the deck. Say which slides you mean, by number or title, and Claude is designed to change only those. For example:
- "Slide 4 is a wall of text. Turn it into a chart and one takeaway line."
- "Cut this to a five-slide version for the executive summary, and move the risks slide ahead of the timeline."
5. Add charts and images
Charts: tell Claude what data to show, or name the file or connected tool it's in, and Claude draws the chart on the slide. The chart shows the data from when Claude built it. If the numbers change, ask Claude to update it.
Images: attach the logos, product shots and photos you want to use, or drop them onto a slide yourself. Claude may not be able to find or create photos for you.
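Because a chart keeps the data from when Claude built it, it can help to compare those values with today's before you present. Here is a minimal sketch that turns the differences into a request you can paste into the conversation, assuming you have both sets of numbers as label and value pairs. The function name and the numbers are hypothetical.

```python
from typing import Dict, Optional


# Hypothetical helper: compares two snapshots of a chart's data.
def chart_update_request(
    slide: int, built_with: Dict[str, float], current: Dict[str, float]
) -> Optional[str]:
    """Describe what changed, or return None if the chart is still current."""
    changes = []
    # dict.fromkeys removes duplicate labels and keeps their order.
    for label in dict.fromkeys([*built_with, *current]):
        if label not in current:
            changes.append(f"remove {label}")
        elif label not in built_with:
            changes.append(f"add {label} ({current[label]})")
        elif built_with[label] != current[label]:
            changes.append(
                f"change {label} from {built_with[label]} to {current[label]}"
            )
    if not changes:
        return None
    return f"Update the chart on slide {slide}: " + "; ".join(changes) + "."


# Made-up numbers for illustration.
built_with = {"Jul": 120, "Aug": 135, "Sep": 150}
current = {"Jul": 120, "Aug": 135, "Sep": 162}
print(chart_update_request(4, built_with, current))
# Update the chart on slide 4: change Sep from 150 to 162.
```

The request names the slide by number, so Claude knows which chart you mean.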
6. Add notes and present
Claude can write speaker notes for you. Ask for them as a script to read from, and you can keep less text on the slides. You can also type your own under each slide. Notes never appear on the slide itself.
Present plays the deck full screen from inside Claude. Once the deck has notes, Present with speaker notes opens a second window with your notes, a clock, and the current and next slides.
7. Share it or download it
Other people can't open your deck until you share it. With Share, you choose who can open it and whether they can view, comment or edit. People you invite need a Claude account. On Team and Enterprise plans, an owner of your organization decides whether you can share outside it. For the options on each plan, see Share artifacts in the Help Center.
Teammates with edit access can work in the deck at the same time as you, and the slide thumbnails show who is on each slide.
For someone who can't open the link, download the deck and send the file. With Download, you can save it as:
- Web page (.html), which plays in a browser like Present does and keeps the slide transitions
- Current slide as an image (.png)
- PowerPoint, current fonts
- PowerPoint, basic fonts, which replaces your fonts with ones every computer has
In PowerPoint, you can keep editing text boxes, tables, pictures, slide backgrounds and speaker notes. Charts, icons and shapes become pictures. Slide transitions and skipped slides are left out.
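To check what stayed editable before you send the file, you can look inside it: a .pptx is a ZIP archive of XML files. This minimal sketch lists the text and counts the pictures on each slide. It assumes the download uses the usual ppt/slides/slideN.xml layout, and the function name is hypothetical.

```python
import re
import xml.etree.ElementTree as ET
import zipfile

# XML namespaces PowerPoint uses for text (a:t) and pictures (p:pic).
A = "{http://schemas.openxmlformats.org/drawingml/2006/main}"
P = "{http://schemas.openxmlformats.org/presentationml/2006/main}"
# Assumption: slides are stored as ppt/slides/slide1.xml, slide2.xml, ...
SLIDE_FILE = re.compile(r"ppt/slides/slide(\d+)\.xml")


# Hypothetical helper: source is a file path or an open binary file.
def summarize_pptx(source):
    """Map each slide file number to its text runs and picture count."""
    summary = {}
    with zipfile.ZipFile(source) as deck:
        for name in deck.namelist():
            match = SLIDE_FILE.fullmatch(name)
            if not match:
                continue  # skip layouts, notes, media and other parts
            root = ET.fromstring(deck.read(name))
            summary[int(match.group(1))] = {
                "text": [t.text for t in root.iter(f"{A}t") if t.text],
                "pictures": sum(1 for _ in root.iter(f"{P}pic")),
            }
    return dict(sorted(summary.items()))
```

Call `summarize_pptx("deck.pptx")` with your own file name. Numbers inside a chart won't appear in the text list, because the chart is now a picture. The file numbers usually follow the slide order, but they aren't guaranteed to.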
If you've connected Google Drive, you can also send the deck to Google Slides. Open Share, choose Export, and pick Google Slides under Send to. You get an editable copy in your Google Drive.
If your deck is already a PowerPoint file, Claude can work inside PowerPoint itself. See Building a PowerPoint with Claude.
If something looks off
| What you see | What to do |
|---|---|
| The deck is generic and misses your points | Claude had little to work from. Give it your notes, the source file or the earlier conversation, and ask again. |
| You wanted a deck you can edit in Claude and got a PowerPoint file | Ask Claude: "Make this a Slides deck." If that doesn't work, check that you can start a deck under Artifacts > Make something new. |
| You wanted a PowerPoint file and got a deck in Claude | Ask for "a .pptx" by name, or open the deck and use Download. |
| Slides isn't offered anywhere | On Team and Enterprise plans, an owner turns it on under Organization settings > Artifacts. |
| The deck doesn't look like your brand | Check which design system is selected in the message box under + > Design system. |
More resources
- Using Claude for prototypes and UX for screens, flows, and clickable prototypes.
- Setting up a design system in Claude so every deck starts on brand.
- Collaborate with your team in Claude artifacts for how decks, docs, and designs are shared and edited.
- Building a PowerPoint with Claude when your deck is already a PowerPoint file.
- Visit the Help Center for more support and troubleshooting.