A feature idea is easier to judge when people can click through it. With Claude Design, you describe the feature in a conversation and Claude builds a prototype your team can open and try. If Claude has your design system, it builds the prototype from your own components, like your product's real buttons and forms.
1. Start a design
You can start a design from wherever you work with Claude.
- In any conversation: ask for a prototype, a mockup or a set of screens, on the web or in the desktop app.
- From the sidebar: open Artifacts, choose Design under Make something new, and describe what you want in the conversation that opens.
- In Claude Code, inside your repository: ask the same way. There, Claude can also read your product's code, as section 3 explains.
The design opens beside the conversation on a canvas you can pan and zoom. Each screen sits on its own artboard. The design is saved under Artifacts, and other people can't open it until you share it.
2. Prototype the feature
Here are some kinds of prototypes you can ask for, with prompts to try.
A new feature
Describe the screen, its sections and how they behave.
- "Design a new settings page for our SaaS app with sections for account, billing, notifications, and integrations. Include a sidebar nav and make each section expandable."
- "Prototype a search experience with filters, faceted results, and a detail panel that slides in from the right when you click a result. Make it clickable."
- "Build an approval workflow UI where managers can review, comment on, and approve or reject submitted requests in a queue."
Alternatives for a design review
Ask for each approach on its own artboard. You and your reviewers can then compare them side by side.
- "Show me three different layouts for a user profile page: one card-based, one with a left sidebar, and one with top tab navigation. Put each on its own artboard."
- "Create two versions of this checkout flow on separate artboards, one single-page and one multi-step, so I can compare them in a design review."
A whole flow
Describe the journey step by step.
"Map out the flow for a user who wants to upgrade from a free plan to a paid plan. Start from the dashboard where they see the upgrade prompt, through the plan comparison page, payment form, confirmation, and the updated dashboard with premium features unlocked."
Internal tools and admin panels
Claude Design works well for internal tools, like admin panels and moderation queues. People can click through the prototype and see whether the steps work before the screens are polished.
"Design an admin panel for managing user accounts: a searchable table with filters for plan type and status, and a detail drawer that shows account history and lets you modify permissions."
Claude may not have every fact, such as your real pricing. When one is missing, it may ask you or make an assumption. Always review Claude's work and check the details before you share the design. To learn more about evaluating Claude's output, read How people check Claude's work, our education report.
3. Build with your own components
Claude can build a prototype with your real components, the same buttons and forms your product already uses. The prototype then matches what engineers will build. Without your components, Claude draws its own versions, which only look similar.
You can get a prototype that matches your product in either of these ways:
- Set up a design system (recommended): a design system keeps your colors, type and components in one place in Claude. Once your organization has set a default, Claude uses it for any design your team starts. Each teammate can set their own default instead, or turn off the organization's default for themselves. See Setting up a design system in Claude.
- Work from Claude Code in the repository: ask for the design from a Claude Code session inside your project. Claude can read the code and pick up the colors, type and spacing your product already uses. This needs no setup.
Whichever you choose, these habits help:
- Name components in your prompts: "use the ProductCard component" or "follow the same layout as the settings page" tells Claude which ones to use.
- Point Claude at the interface code: in a large repository, tell Claude which package or folder holds the components.
- To change a component, ask Claude: your real components appear on the artboard exactly as they are in your code.
- Refresh after the library changes: a design system synced from your code keeps a copy of your components from the last sync. Sync it again after a release.
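To picture the kind of code Claude can read in a repository, here is a minimal sketch of named colors, type and spacing, plus one component style built from them. The `tokens` object, its values and `primaryButtonStyle` are hypothetical placeholders. Claude Design doesn't require this layout, and your project may store these values differently.

```typescript
// Hypothetical design tokens: every name and value here is a placeholder.
const tokens = {
  color: { primary: "#2563eb", surface: "#ffffff", text: "#111827" },
  font: { body: "16px/1.5 system-ui, sans-serif" },
  space: { sm: 8, md: 16, lg: 24 }, // pixels
} as const;

type ButtonStyle = {
  background: string;
  color: string;
  font: string;
  padding: string;
};

// Hypothetical component style that refers to tokens by name
// instead of repeating raw values.
function primaryButtonStyle(): ButtonStyle {
  return {
    background: tokens.color.primary,
    color: tokens.color.surface,
    font: tokens.font.body,
    padding: `${tokens.space.sm}px ${tokens.space.md}px`,
  };
}

console.log(primaryButtonStyle().padding); // 8px 16px
```

Named values like these also give you something specific to point to in a prompt, such as "use the primary color and medium spacing."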
4. Refine on the artboards
You can change a design yourself, leave a comment for Claude, or ask in the conversation. Changes save as you make them, so there's no Save button.
- By hand: click an element to select it, double-click text to retype it, and drag to move it. Use the toolbar to add text, notes, shapes and new artboards. Properties shows the settings for the element you selected.
- With a comment: to change one element, turn on comments, click the element, write what you want, and keep Send to Claude checked. Claude makes the change and replies in the comment thread.
- By asking: for a larger change, such as a new state or another alternative, ask in the conversation.
For example: "Show how this page handles the empty state, the error state and a loading state. Put each on its own artboard next to the current one."
5. Review it with your team
With Share, you choose who can open the design and whether they can view, comment or edit. People you invite need a Claude account. For the options on each plan, see Share artifacts in the Help Center.
What each person can do depends on the access you give them:
- Can view: they open the design, click any element to read its size, spacing and colors, and run a clickable artboard with Play. They can't change anything.
- Can comment: they can do everything in Can view, and also comment on the elements they click.
- Can edit: they change the design themselves and add notes on the canvas. People in your organization who can edit can also send a comment to Claude as a request.
People with edit access can work on the canvas at the same time and see each other's changes as they happen.
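One way to read the three access levels is as a ladder, where each level adds to the one below it. The sketch below models that reading. It is not a Claude API, and all of its names are hypothetical. It assumes that edit access includes commenting, and that editors outside your organization can't send a comment to Claude.

```typescript
// Hypothetical model of the access levels, for illustration only.
type Access = "view" | "comment" | "edit";
type Action = "inspect" | "play" | "comment" | "change" | "addNote" | "sendToClaude";

// Assumption: each level includes everything the lower levels allow.
const rank: Record<Access, number> = { view: 0, comment: 1, edit: 2 };

// The lowest access level that allows each action.
const minimumAccess: Record<Action, Access> = {
  inspect: "view", // read an element's size, spacing and colors
  play: "view", // run a clickable artboard
  comment: "comment",
  change: "edit",
  addNote: "edit",
  sendToClaude: "edit",
};

function can(access: Access, action: Action, inOrganization: boolean): boolean {
  // Assumption: only people in your organization can send requests to Claude.
  if (action === "sendToClaude" && !inOrganization) return false;
  return rank[access] >= rank[minimumAccess[action]];
}

console.log(can("view", "play", false)); // true
console.log(can("comment", "change", true)); // false
console.log(can("edit", "sendToClaude", true)); // true
```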
On Team and Enterprise plans, an owner of your organization decides whether you can share outside it. For someone who can't open the link, use Export. You can export:
- One artboard as a PNG, PDF or HTML (.zip) file
- The whole prototype as one web page (HTML), from Share > Export
- Every artboard in one PDF
6. Continue in Claude Code
Claude Code can open a prototype made in Claude Design. An engineer can then build from the actual artboards and the components in them, not from a screenshot.
- If you designed in Claude Code: stay in the same session and ask Claude to build it. To come back later, open the design from Artifacts and use the button next to Share to reopen the session that made it.
- If you designed somewhere else: give the engineer edit access to the design. In Claude Code, inside the repository, they paste the design's link and ask Claude to implement it.
Before you start the build
A few steps make the design easier to build from:
- Name artboards and components clearly: Claude Code reads those names in the design.
- Write down decisions as you make them: if you chose tabs over a sidebar, say why in a note on the artboard, where Claude Code can read it.
- Ask for the empty, error and loading states first: also ask how the screen behaves with very little data and with far more than you expect.
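These states matter because each one usually becomes its own branch in the code. Here is a minimal sketch of that mapping, assuming a list screen that shows a fixed number of items. The types, functions and artboard names are hypothetical, and your own implementation will differ.

```typescript
// Hypothetical states for a list screen, one per designed artboard.
type ScreenState<T> =
  | { kind: "loading" }
  | { kind: "error"; message: string }
  | { kind: "empty" }
  | { kind: "ready"; items: T[]; hidden: number };

// Assumption: neither items nor an error means the request is still running.
function toScreenState<T>(
  result: { items?: T[]; error?: string },
  pageSize: number,
): ScreenState<T> {
  if (result.error !== undefined) return { kind: "error", message: result.error };
  if (result.items === undefined) return { kind: "loading" };
  if (result.items.length === 0) return { kind: "empty" };
  return {
    kind: "ready",
    items: result.items.slice(0, pageSize),
    // How many items didn't fit: the "far more than you expect" case.
    hidden: Math.max(0, result.items.length - pageSize),
  };
}

// Maps each state to the (hypothetical) artboard that shows it.
function artboardFor<T>(state: ScreenState<T>): string {
  switch (state.kind) {
    case "loading":
      return "List / Loading";
    case "error":
      return "List / Error";
    case "empty":
      return "List / Empty";
    case "ready":
      return state.hidden > 0 ? "List / Overflow" : "List / Default";
  }
}

console.log(artboardFor(toScreenState({ items: [] }, 2))); // List / Empty
console.log(artboardFor(toScreenState({ items: [1, 2, 3] }, 2))); // List / Overflow
```

If a branch has no matching artboard, the engineer has to guess what that state looks like.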
7. An example from idea to implementation
- In a conversation, a PM describes the feature: a notification center with filtering and bulk actions.
- Claude builds a first prototype from the organization's design system, and a designer refines it on the artboards.
- The PM shares the design for an async review, and the team plays the prototype and comments.
- An engineer opens the design in Claude Code and asks Claude to implement it.
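As a rough idea of the logic behind such a notification center, here is a minimal sketch of filtering and one bulk action. It is not output from Claude Code. The data shape, the filter options and the choice of "mark as read" as the bulk action are all assumptions.

```typescript
// Hypothetical data shape for one notification.
type AppNotification = { id: string; category: string; read: boolean };

// Hypothetical filter options; an option left out doesn't filter anything.
type NotificationFilter = { category?: string; unreadOnly?: boolean };

function filterNotifications(
  items: AppNotification[],
  filter: NotificationFilter,
): AppNotification[] {
  return items.filter(
    (n) =>
      (filter.category === undefined || n.category === filter.category) &&
      (!filter.unreadOnly || !n.read),
  );
}

// Bulk action (assumed): mark the selected items as read.
// Returns a new array and leaves the input unchanged.
function markRead(items: AppNotification[], selectedIds: string[]): AppNotification[] {
  return items.map((n) =>
    selectedIds.some((id) => id === n.id) ? { ...n, read: true } : n,
  );
}

// Placeholder data.
const inbox: AppNotification[] = [
  { id: "a", category: "billing", read: false },
  { id: "b", category: "mentions", read: false },
  { id: "c", category: "billing", read: true },
];

// Filter to unread billing items, then mark them all as read.
const selected = filterNotifications(inbox, { category: "billing", unreadOnly: true });
const updated = markRead(inbox, selected.map((n) => n.id));

console.log(filterNotifications(updated, { unreadOnly: true }).length); // 1
```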
If something looks off
| What you see | What to do |
|---|---|
| You asked for a deck and got artboards with no Present button | Decks are a separate kind of artifact, Claude Slides. Ask for slides or a deck, and Claude can turn a design into one in the same conversation. See Making slides and presentations with Claude. |
| The prototype doesn't respond to clicks | Press Play above the artboard. If the artboard has no Play button, ask Claude to make it clickable. |
| The screens don't use your real components | Claude doesn't have them yet. See section 3. |
| Claude Design isn't offered anywhere | On Team and Enterprise plans, an owner turns it on under Organization settings > Artifacts. |
| A design system you made at claude.ai/design isn't in the + > Design system menu | It has to be migrated first, from the Artifacts page. See Migrate from standalone Claude Design. |
| Someone can't open the link you shared | On Team and Enterprise plans, an owner of your organization decides whether you can share outside it. Use Export to send them a file instead. See who can open a shared artifact. |
More resources
- Making slides and presentations with Claude for decks.
- Setting up a design system in Claude so designs use your components and type.
- Collaborate with your team in Claude artifacts for how designs are shared and edited with your team.
- Visit the Help Center for more support and troubleshooting.