Using Claude for your small business

Walk through three workflows from the Small Business plugin (get a Monday brief, close the month, plan payroll) and see what Claude does at each step.

15 min · Claude

This video shows Claude in Cowork. If you don't see Cowork, start a new conversation in Claude and follow the same steps.

Running a small business means working across a lot of tools: your books, your payments, your CRM, your inbox. The answers you need are usually spread across all of them.

Once the Claude for Small Business plugin is installed and set up in Claude, a short prompt can start a multi-step workflow for your business.

Below are three examples: what each prompt runs, what Claude does at each step, and what you have when it's done.

Get a pulse on your business

Help me build a Monday morning brief every week in Slack. Pull my cash position from QuickBooks, incoming settlements from PayPal, pipeline movement from HubSpot, and what's on my calendar this week. Tell me the three things that need my attention today.

This prompt starts the /monday-brief skill, which gives Claude instructions for reading every connected business tool and writing a single page you can scan in a minute. After you customize the plugin, Claude leads with what matters most for your business.

1. Claude reads every connected tool
   It reads accounting for cash and receivables, the payment processor for the sales trend, the CRM for pipeline, the calendar for the week ahead, and email for anything urgent.
2. Claude writes a section per connected tool
   With one tool you get one section; each tool you add fills in another. The skill notes which tools it read from so you can verify any number at its source.
3. Claude ranks what most needs you
   You get a short list of things to act on first, with the reason each one made the list.
Outcome
A one-page brief, ready every Monday morning if you put it on a schedule.
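
To make the shape of the brief concrete, here is a minimal sketch in Python of the same pattern: one section per tool, a ranked shortlist with reasons, and a note of which tools were read. It is not the skill's own code. The Item record, the numeric urgency score, the build_brief function, and the sample findings are all hypothetical.

```python
from dataclasses import dataclass


@dataclass
class Item:
    """One finding from a connected tool (hypothetical shape)."""
    text: str
    reason: str
    urgency: int  # assumption: higher means act sooner


def build_brief(sections: dict[str, list[Item]], top_n: int = 3) -> str:
    """Return priorities first, then one section per tool, then the sources."""
    # Pool findings from every tool so they compete for the shortlist.
    pooled = [(tool, item) for tool, items in sections.items() for item in items]
    pooled.sort(key=lambda pair: pair[1].urgency, reverse=True)

    lines = ["Needs you today"]
    for rank, (tool, item) in enumerate(pooled[:top_n], start=1):
        lines.append(f"{rank}. {item.text} ({item.reason}) [source: {tool}]")

    # Each connected tool contributes exactly one section.
    for tool, items in sections.items():
        lines += ["", tool]
        lines += [f"- {item.text}" for item in items]

    # List the tools read so any number can be checked at its source.
    lines += ["", "Read from: " + ", ".join(sections)]
    return "\n".join(lines)


# Made-up findings, for illustration only.
sample = {
    "QuickBooks": [Item("Two invoices overdue", "cash is tight", 9)],
    "HubSpot": [Item("One deal has stalled", "no reply in two weeks", 6)],
    "Calendar": [Item("Supplier call Tuesday", "needs prep", 4)],
}
print(build_brief(sample))
```

Adding a key to the dictionary adds a section without changing anything else, which mirrors how each tool you connect fills in another part of the page.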

Close the month with fewer errors

Close out March for me. Reconcile my QuickBooks transactions against PayPal settlements, flag anything that doesn't match, and write the P&L narrative as a document I can send straight to my accountant.

This prompt starts the /close-month skill, which gives Claude instructions for reconciling your books, flagging anything that doesn't line up, and writing a close packet for your accountant. After you customize the plugin, Claude follows your category conventions and raises the flags you care about.

1. Claude reconciles accounting against payments
   It compares what each system recorded, matches transactions by amount and date, and lists what doesn't line up: missed settlements, missed deposits, fee mismatches.
2. Claude flags what needs a second look
   It flags uncategorized transactions, likely duplicates, and expenses without a receipt.
→ You sort the flags
   Tell Claude what each one is (“the Coastline charge is packaging, cost of goods”) and it updates the spreadsheet.
3. Claude writes the close packet
   You get a reconciliation spreadsheet with every transaction matched or flagged, plus a one-page plain-English summary you can forward to your accountant.
Outcome
The close packet, ready for your accountant to work from. Claude prepares the reconciliation; the call on what to change in your books stays with you and your accountant.
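
If you want to see what matching by amount and date involves, here is a minimal sketch using a simple two-pass greedy match. It is one way to do it, not the skill's actual logic. The Txn record, the 3-day date window, the 5% fee tolerance, and the sample transactions are assumptions made for illustration.

```python
from dataclasses import dataclass
from datetime import date


@dataclass(frozen=True)
class Txn:
    """One transaction from either system (hypothetical shape)."""
    ref: str
    day: date
    cents: int  # whole cents avoid floating-point rounding in stored amounts


def reconcile(books, payments, window_days=3, fee_tolerance=0.05):
    """Match book entries to payments; window and tolerance are assumed values."""
    open_books, open_payments = list(books), list(payments)

    def pair_off(amount_ok):
        pairs = []
        for b in list(open_books):
            candidates = [
                p for p in open_payments
                if abs((p.day - b.day).days) <= window_days and amount_ok(b, p)
            ]
            if candidates:
                # Prefer the payment closest in date; each side is used once.
                best = min(candidates, key=lambda p: abs((p.day - b.day).days))
                open_books.remove(b)
                open_payments.remove(best)
                pairs.append((b.ref, best.ref))
        return pairs

    # Pass 1: identical amounts within the date window.
    matched = pair_off(lambda b, p: b.cents == p.cents)
    # Pass 2: payment slightly below the book amount, as when a fee was deducted.
    fee_mismatch = pair_off(
        lambda b, p: 0 < b.cents - p.cents <= b.cents * fee_tolerance
    )
    return {
        "matched": matched,
        "fee_mismatch": fee_mismatch,
        "only_in_books": [b.ref for b in open_books],
        "only_in_payments": [p.ref for p in open_payments],
    }


# Made-up March transactions, for illustration only.
books = [
    Txn("B1", date(2025, 3, 3), 12_000),
    Txn("B2", date(2025, 3, 10), 50_000),
    Txn("B3", date(2025, 3, 20), 7_500),
]
payments = [
    Txn("P1", date(2025, 3, 4), 12_000),
    Txn("P2", date(2025, 3, 11), 48_500),
    Txn("P3", date(2025, 3, 28), 9_900),
]
print(reconcile(books, payments))
```

Exact matches run first so that a near match can't claim a payment that belongs to an identical entry. Whatever is left over on either side is what needs a human look.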
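
The three second-look flags (uncategorized, likely duplicate, no receipt) can be sketched as simple rules. This is an illustration, not the plugin's code: the Expense record, the flag_expenses function, the rule that the same vendor and amount within 2 days suggests a duplicate, and the sample rows are all assumptions.

```python
from collections import defaultdict
from dataclasses import dataclass, replace
from datetime import date
from typing import Optional


@dataclass(frozen=True)
class Expense:
    """One expense row (hypothetical shape)."""
    ref: str
    day: date
    vendor: str
    cents: int
    category: Optional[str]
    has_receipt: bool


def flag_expenses(expenses, duplicate_window_days=2):
    """Map each flagged expense ref to the reasons it needs a second look."""
    flags = defaultdict(list)
    last_seen = {}  # most recent expense for each (vendor, amount) pair
    for e in sorted(expenses, key=lambda e: e.day):
        if not e.category:
            flags[e.ref].append("uncategorized")
        if not e.has_receipt:
            flags[e.ref].append("no receipt")
        # Assumption: same vendor and amount a few days apart may be a duplicate.
        key = (e.vendor.casefold(), e.cents)
        previous = last_seen.get(key)
        if previous and (e.day - previous.day).days <= duplicate_window_days:
            flags[e.ref].append(f"possible duplicate of {previous.ref}")
        last_seen[key] = e
    return dict(flags)


# Made-up rows, for illustration only.
expenses = [
    Expense("E1", date(2025, 3, 5), "Coastline", 8_400, None, True),
    Expense("E2", date(2025, 3, 12), "Hosting", 2_500, "software", True),
    Expense("E3", date(2025, 3, 13), "hosting", 2_500, "software", False),
]
print(flag_expenses(expenses))

# Categorizing the Coastline charge clears its flag on the next pass.
sorted_out = [replace(expenses[0], category="cost of goods")] + expenses[1:]
print(flag_expenses(sorted_out))
```

The function only reports reasons and never edits or deletes a row, which keeps the decision about each flag with you.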

Plan payroll with confidence

Get me ready for payroll on the 15th. Pull my cash position from QuickBooks, my incoming PayPal settlements, and any overdue invoices. Show me whether the next 30 days covers payroll, then draft a reminder for each overdue customer matched to how they've paid before. Show me the drafts before anything sends.

This prompt starts the /plan-payroll skill, which gives Claude instructions for forecasting the next 30 days of cash and drafting reminders for overdue invoices. After you customize the plugin, Claude knows your team and how each customer pays.

1. Claude reads cash and builds the forecast
   It reads your bank balance, open invoices, bills due, and incoming settlements, then builds a 30-day cash view with the low point and payroll dates marked.
→ You review the forecast and decide whether to chase
   Chase what's overdue, or skip ahead to the next payroll.
2. Claude ranks overdue invoices and drafts the reminders
   It reads each overdue invoice, scores the customer on how they've paid before, and drafts a reminder calibrated to that history: friendly for someone who pays on time, firmer for a repeat late payer.
→ You read each draft, change what you want, and approve
   Tell Claude which reminders to send.
Outcome
A 30-day cash chart, a ranked overdue list with payment history, a reminder for each one ready to send, and a clear read on whether payroll is covered.
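
The arithmetic behind a 30-day cash view is a running balance. Here is a minimal sketch, assuming each expected inflow or outflow (payroll included) lands on a known date and that payroll counts as covered when the end-of-day balance is not negative. The function names and the figures are hypothetical, and the skill may build its forecast differently.

```python
from collections import defaultdict
from datetime import date, timedelta


def forecast(start, opening_cents, flows, days=30):
    """Return (day, end-of-day balance) pairs; inflows are positive, outflows negative."""
    net_by_day = defaultdict(int)
    for day, cents in flows:
        net_by_day[day] += cents

    balance, series = opening_cents, []
    for offset in range(days):
        day = start + timedelta(days=offset)
        balance += net_by_day[day]
        series.append((day, balance))
    return series


def summarize(series, payroll_days):
    """Mark the low point and whether each payroll date in the window is covered."""
    balances = dict(series)
    # min() returns the earliest day on which the lowest balance occurs.
    low_point = min(series, key=lambda pair: pair[1])
    # Assumption: payroll is already in the flows, so covered means balance >= 0.
    covered = {d: balances[d] >= 0 for d in payroll_days if d in balances}
    return {"low_point": low_point, "payroll_covered": covered}


# Made-up figures in cents, for illustration only.
payday = date(2025, 4, 15)
flows = [
    (date(2025, 4, 5), 300_000),    # incoming settlement
    (date(2025, 4, 10), -450_000),  # bills due
    (payday, -800_000),             # payroll
    (date(2025, 4, 22), 600_000),   # invoice expected to be paid
]
series = forecast(date(2025, 4, 1), 1_000_000, flows)
print(summarize(series, [payday]))
```

With these figures the low point is $500 on the 15th, so payroll clears only because the April 5 settlement arrives first. Removing one expected inflow and rerunning is a quick way to see how much depends on it.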
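
Ranking overdue invoices and matching tone to payment history might look like the sketch below. The scoring rule (share of past invoices paid late), the 25% and 50% cutoffs, the ranking by amount times days overdue, the wording, and the customers are all assumptions for illustration, not the skill's actual method.

```python
from dataclasses import dataclass


@dataclass
class Overdue:
    """One overdue invoice plus payment history (hypothetical shape)."""
    customer: str
    cents: int
    days_overdue: int
    past_days_late: list[int]  # 0 means that past invoice was paid on time


def pick_tone(past_days_late):
    """Choose a tone from the share of late payments (assumed cutoffs)."""
    if not past_days_late:
        return "neutral"  # no history to judge from
    late_rate = sum(d > 0 for d in past_days_late) / len(past_days_late)
    if late_rate < 0.25:
        return "friendly"
    return "firm" if late_rate >= 0.5 else "neutral"


TEMPLATES = {
    "friendly": "Hi {name}, a quick reminder that {amount} is still open.",
    "neutral": "Hi {name}, {amount} is now {days} days past due.",
    "firm": "Hi {name}, {amount} is {days} days past due. Please confirm a payment date.",
}


def draft_reminders(invoices):
    """Return ranked drafts; nothing is sent, and every draft starts unapproved."""
    # Assumption: larger and older invoices rank first.
    ranked = sorted(invoices, key=lambda i: i.cents * i.days_overdue, reverse=True)
    drafts = []
    for inv in ranked:
        tone = pick_tone(inv.past_days_late)
        text = TEMPLATES[tone].format(
            name=inv.customer,
            amount=f"${inv.cents / 100:,.2f}",
            days=inv.days_overdue,
        )
        drafts.append({"to": inv.customer, "tone": tone, "text": text, "approved": False})
    return drafts


# Made-up customers, for illustration only.
invoices = [
    Overdue("Customer A", 120_000, 5, [0, 0, 0, 0, 3]),
    Overdue("Customer B", 40_000, 30, [12, 0, 20, 9]),
]
for draft in draft_reminders(invoices):
    print(draft["tone"], "|", draft["text"])
```

Keeping drafting separate from sending reflects the review step in the workflow: you read each reminder and decide which ones go out.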

Things to note

  • Choose how Claude checks with you. The plugin's skills tell Claude to get your approval before it sends, posts, or pays. Your permission settings and what you allow each tool to do also decide when Claude has to stop and ask. Some settings let it go ahead without asking, and one of them may be your default. For anything that involves money or customers, check both, set Claude to ask you first, and read each action before you approve it.
  • The big decisions stay with you. Claude prepares the work and shows you what it found, but the calls that matter (what to charge, what to sign, what to send your accountant) are for you and your professional advisors to make.
  • The skills update when you correct them. Tell /invoice-chase you chase at 15 days, or tell /monday-brief what to lead with, and ask Claude to add the change to the plugin. Save the plugin again when Claude shows the updated version, and the next run uses the change. The pattern is in How to customize plugins in Claude.
  • Your existing permissions hold. Claude reads what your account in each tool can read. It can't see data you don't already have access to.
  • How Anthropic uses your data depends on your plan. Read the policy for individual plans or for Team and Enterprise plans.