Using Databricks for Data Analysis

Integrate Claude with Databricks to access organizational data through Unity Catalog using custom functions, vector search, and natural language queries.

The Databricks integration gives Claude access to your organization's internal data through Unity Catalog, so it can analyze your databases, run custom business logic, and search unstructured documents.

Reminder on Databricks Components

Before exploring what Claude can do with Databricks, it helps to understand three core components of your Databricks workspace:

  1. Unity Catalog Functions: Custom Python or SQL functions your organization has created for specific calculations, data transformations, or API integrations. These might include proprietary scoring algorithms, normalized financial calculations, or business-specific data processing logic.

  2. AI Search (formerly Vector Search): Semantic search indexes built on your organization's documents and datasets. These let you find conceptually similar content even when exact keywords don't match.

  3. Genie: A natural language interface that translates plain English questions into SQL queries against your data. Genie uses metadata about your tables and columns to understand business terminology and generate appropriate queries.
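
To see how semantic search in general can match content that shares no keywords with a query, here is a minimal sketch that compares documents and queries as embedding vectors using cosine similarity. The documents, the three-dimensional vectors, and both helper functions are hypothetical; this is not the Databricks API, and a real index would use much longer vectors produced by an embedding model.

```python
import math

# Hypothetical documents with hand-written toy embeddings (assumption).
DOCUMENTS = {
    "Customers cancelled after the price increase": [0.9, 0.1, 0.0],
    "Warehouse lease renewed for five years": [0.0, 0.2, 0.9],
    "Support tickets mention slow onboarding": [0.4, 0.8, 0.1],
}


def cosine_similarity(a, b):
    """Return the cosine of the angle between two vectors (1.0 = same direction)."""
    dot = sum(x * y for x, y in zip(a, b))
    norm_a = math.sqrt(sum(x * x for x in a))
    norm_b = math.sqrt(sum(y * y for y in b))
    return dot / (norm_a * norm_b)


def keyword_search(term):
    """Return only the documents that literally contain the term."""
    return [doc for doc in DOCUMENTS if term.lower() in doc.lower()]


def semantic_search(query_vector):
    """Return all documents, most similar to the query vector first."""
    return sorted(
        DOCUMENTS,
        key=lambda doc: cosine_similarity(query_vector, DOCUMENTS[doc]),
        reverse=True,
    )


# Assumed toy embedding for the query "churn".
churn_query = [1.0, 0.2, 0.0]

print(keyword_search("churn"))  # []
print(semantic_search(churn_query)[0])  # Customers cancelled after the price increase
```

The keyword search finds nothing because no document contains the word "churn", while the vector comparison ranks the note about cancellations first.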

What This Connector Provides

Integration Capabilities

Through the Databricks integration, Claude can access resources in your workspace:

  • Execute Custom Functions: Claude can run Unity Catalog functions defined by your organization to execute complex business logic, apply calculations, or call external APIs. For example, if your team has built a customer health score function, Claude can apply it consistently across analyses.

  • Semantic Search: Using AI Search indexes, Claude can find relevant documents and content based on meaning rather than just keywords. This is particularly useful for searching through contracts, research reports, customer feedback, or technical documentation where similar concepts might be expressed in different ways.

  • Natural Language Queries: Through Genie, Claude can translate plain English questions into SQL queries. Instead of writing complex SQL, you can ask questions like "What was our revenue growth last quarter?" and Claude will use Genie to generate and execute the appropriate query.

  • Governed Access: When you sign in with your own Databricks account, Claude can only access data and execute functions that your account has permission to use in Unity Catalog.
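
As a rough illustration of the natural language capability, the sketch below shows one SQL query that could answer "What was our revenue growth last quarter?". It is not Genie's actual output: the quarterly_revenue table, its columns, and its values are hypothetical, and an in-memory SQLite database (version 3.25 or later, for the LAG window function) stands in for your Databricks tables.

```python
import sqlite3

# SQLite stands in for a Databricks table; schema and values are hypothetical.
conn = sqlite3.connect(":memory:")
conn.execute("CREATE TABLE quarterly_revenue (quarter TEXT, revenue REAL)")
conn.executemany(
    "INSERT INTO quarterly_revenue VALUES (?, ?)",
    [("2024-Q2", 9.0), ("2024-Q3", 10.0), ("2024-Q4", 12.0)],
)

# Assumption: "growth" means growth over the immediately preceding quarter.
# LAG pairs each row with the prior quarter; the outer query keeps the latest row.
QUERY = """
WITH paired AS (
    SELECT quarter,
           revenue,
           LAG(revenue) OVER (ORDER BY quarter) AS prior_revenue
    FROM quarterly_revenue
)
SELECT quarter, (revenue - prior_revenue) / prior_revenue AS growth_rate
FROM paired
ORDER BY quarter DESC
LIMIT 1
"""

quarter, growth_rate = conn.execute(QUERY).fetchone()
print(f"{quarter}: {growth_rate:.1%}")  # 2024-Q4: 20.0%
```

The same question could also mean year-over-year growth, which would need a different query, so state which comparison you want when the distinction matters.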

How Claude Uses Databricks Data

Claude applies these Databricks capabilities to data analysis in several ways:

  • Multi-Source Analysis: Claude combines results from database queries, semantic searches, and custom functions into a single analysis. For example, when validating an investment thesis, Claude might query historical financial performance from your portfolio database, search past due diligence reports for investments in similar sectors, and apply your proprietary internal rate of return (IRR) function to model expected returns.

  • Iterative Exploration: Claude can query data, analyze the initial results, and refine its searches based on what it finds, so insights from one query inform the next.

  • Custom Logic Application: By executing Unity Catalog functions, Claude applies your organization's own rules, so proprietary metrics, adjusted calculations, and company-specific logic stay uniform across analyses.

  • Contextual Query Building: When you ask questions in plain English, Claude uses Genie to translate them into SQL. The translation draws on your table structures, column names, and relationships so the generated queries match your schema.

  • Pattern Recognition: Through AI Search, Claude can find patterns and similarities across documents and data, surfacing related issues, similar transactions, or comparable situations that keyword searches might miss.
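
Custom logic and iterative exploration often work together: one shared function scores every record, and the scores decide what to look at next. A minimal sketch, assuming a customer health score like the one mentioned earlier; the function name, inputs, weights, threshold, and customer data are all hypothetical, and it runs as plain Python rather than as a registered Unity Catalog function.

```python
def customer_health_score(usage_rate, on_time_payment_rate, open_tickets):
    """Hypothetical 0-100 score; the weights are illustrative assumptions."""
    # Each open ticket removes a tenth of this component, floored at zero.
    ticket_score = max(0.0, 1.0 - open_tickets / 10)
    score = 0.5 * usage_rate + 0.3 * on_time_payment_rate + 0.2 * ticket_score
    return round(100 * score, 1)


# Hypothetical query result: (usage rate, on-time payment rate, open tickets).
customers = {
    "Customer A": (0.9, 1.0, 0),
    "Customer B": (0.4, 0.8, 5),
    "Customer C": (0.2, 0.5, 12),
}

# First pass: apply the same function to every customer.
scores = {name: customer_health_score(*row) for name, row in customers.items()}

# Second pass: keep low scorers (assumed threshold of 60), lowest first.
follow_up = sorted((name for name in scores if scores[name] < 60), key=scores.get)

print(follow_up)  # ['Customer C', 'Customer B']
```

Because the weights live in one function, two analyses that ask about customer health use the same definition. The follow-up list could then narrow a later query or document search.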

Setting Up the Databricks Connector

This guide uses three Databricks servers, each added as a separate connector:

  1. Functions Server: Accesses Unity Catalog functions for calculations, business logic, and data transformations.

  2. AI Search Server: Enables semantic search across indexed documents and datasets.

  3. Genie Agent Server: Translates natural language questions into SQL queries for one Genie Agent (formerly Genie Space).

Databricks also offers a Databricks Genie connector in the connectors directory. It connects Claude to Databricks's Genie One MCP server, which answers questions across your workspace, and is separate from the Genie Agent server in this guide.

For technical details on the Databricks connectors, see Databricks's MCP Server Documentation. The connectors authenticate via OAuth (for Claude.ai and Claude Desktop).

Adding the Connector as an Organization Owner

Before you start, ask a Databricks workspace admin to turn on Managed MCP Servers on the workspace Previews page. If your workspace restricts incoming IP addresses, the admin also needs to allow Claude's IP addresses.

  1. Navigate to Organization settings > Connectors.

  2. Click “Add” (or “Add connector”) and choose the custom option. If you then see “Web” and “Desktop,” select “Web.”

  3. Enter the integration URL for your Databricks workspace.

  4. Name the integration. Because each Databricks server is added separately, consider giving each one a distinct name (e.g., "Databricks UC", "Databricks Genie Agent", "Databricks Search").

  5. Follow any prompts to finish. If asked how people sign in, see Get started with custom connectors using remote MCP.

For Individual Users

After an owner adds the connectors, connect each one from your list of connectors. Learn about finding and connecting tools.

Common Use Cases

Available Resources Example

To illustrate how these capabilities work together, consider a private equity firm with the following Databricks resources configured:

Tables in this scenario

  1. portfolio_companies: Company details, acquisition information, current valuations, and debt levels

  2. financial_statements: Period financials including revenue, EBITDA with adjustments, and operational metrics like customer count and churn

  3. market_comparables: Sector comparable companies with valuation multiples and growth rates

  4. due_diligence_docs: Repository of due diligence reports, analysis documents, and deal memos

Unity Catalog Functions in this scenario

  1. calculate_normalized_ebitda(): Applies standard private equity adjustments to reported EBITDA, removing one-time costs and normalizing owner compensation

  2. compute_portfolio_irr(): Calculates internal rate of return (IRR) and multiple on invested capital (MOIC) based on cash flows and holding periods

  3. estimate_debt_capacity(): Models maximum debt capacity and stress-tests covenant compliance under various scenarios
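
The scenario does not define these functions, so here is a minimal sketch of what the first two might compute. The parameters, return values, and figures are assumptions. It uses annual cash flows (negative for investments, positive for proceeds) and solves for IRR by bisection, which is one of several reasonable methods.

```python
def calculate_normalized_ebitda(reported, one_time_costs, owner_comp, market_comp):
    """Assumed signature: add back one-time costs and reset owner pay to market rate."""
    return reported + one_time_costs + (owner_comp - market_comp)


def compute_portfolio_irr(cash_flows):
    """Assumed signature: return (IRR, MOIC) for annual cash flows, year 0 first."""

    def npv(rate):
        # Discount each cash flow back to year 0.
        return sum(cf / (1 + rate) ** t for t, cf in enumerate(cash_flows))

    low, high = -0.99, 10.0  # Assumed search range: -99% to 1,000%.
    if npv(low) * npv(high) > 0:
        raise ValueError("NPV does not change sign in the search range")

    # Bisection: keep the half of the range in which NPV crosses zero.
    for _ in range(100):
        mid = (low + high) / 2
        if npv(low) * npv(mid) <= 0:
            high = mid
        else:
            low = mid

    invested = -sum(cf for cf in cash_flows if cf < 0)
    returned = sum(cf for cf in cash_flows if cf > 0)
    return (low + high) / 2, returned / invested


# Hypothetical figures in $M.
ebitda = calculate_normalized_ebitda(10.0, 1.5, 1.0, 0.4)
irr, moic = compute_portfolio_irr([-100, 0, 0, 0, 0, 200])

print(f"{ebitda:.1f}")  # 12.1
print(f"{irr:.1%}, {moic:.1f}x")  # 14.9%, 2.0x
```

MOIC ignores timing while IRR depends on it: the same 2.0x multiple earned in fewer years gives a higher IRR. Cash flows that change sign more than once can have several IRRs, which this sketch does not handle.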

AI Search Index in this scenario

  1. due_diligence_index: Semantic search across all due diligence documents, deal memos, and analysis reports

Portfolio Exit Readiness Analysis

Example input prompt:

Which portfolio companies are ready for exit? Show valuation ranges and expected returns based on current market multiples.

For this analysis, Claude might combine Unity Catalog (UC) Functions and Genie in the following steps:

  1. Genie: Identify portfolio companies held for more than 3 years and retrieve their latest financials.

  2. UC Function: Call calculate_normalized_ebitda() for each company to apply private equity adjustments.

  3. UC Function: Execute compute_portfolio_irr() to calculate IRR and MOIC for each company.

  4. Genie: Query market comparables and apply sector multiples to normalized EBITDA for valuation ranges.

Claude might then report its results in a summary showing exit-ready companies with IRR, MOIC, and valuation ranges based on current market multiples.
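
The arithmetic behind such a summary can be sketched as follows. The companies, figures, sector multiples, and helper names are hypothetical. The sketch assumes EBITDA is already normalized, the firm owns all of the equity, and each holding has one investment and one exit, so IRR reduces to MOIC^(1/years) - 1.

```python
from dataclasses import dataclass


@dataclass
class Holding:
    """Hypothetical row joining company details and financials, in $M."""
    name: str
    sector: str
    years_held: float
    normalized_ebitda: float
    net_debt: float
    equity_invested: float


# Assumed low and high EV/EBITDA multiples per sector.
MULTIPLES = {"saas": (10.0, 14.0), "industrial": (6.0, 8.0)}


def exit_summary(holdings, min_years=3.0):
    """Return {name: [(EV, MOIC, IRR), ...]} at the low and high multiple."""
    summary = {}
    for h in holdings:
        if h.years_held <= min_years:
            continue  # Keep only companies held for more than min_years.
        cases = []
        for multiple in MULTIPLES[h.sector]:
            ev = multiple * h.normalized_ebitda
            equity = max(ev - h.net_debt, 0.0)  # Debt is repaid first.
            moic = equity / h.equity_invested
            irr = moic ** (1 / h.years_held) - 1
            cases.append((ev, moic, irr))
        summary[h.name] = cases
    return summary


summary = exit_summary([
    Holding("Alpha", "saas", 4, 10.0, 20.0, 40.0),
    Holding("Beta", "industrial", 2, 8.0, 10.0, 30.0),
    Holding("Gamma", "industrial", 5, 15.0, 50.0, 40.0),
])

for name, cases in summary.items():
    for ev, moic, irr in cases:
        print(f"{name}: EV ${ev:.0f}M, MOIC {moic:.2f}x, IRR {irr:.1%}")
```

With these inputs, Beta is filtered out by the holding period, Alpha returns 2.0x to 3.0x, and Gamma only recovers its invested equity at the low multiple.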

New Deal Valuation

Example input prompt:

We're evaluating the TechCorp acquisition (SaaS, $45M revenue, $12M EBITDA). What's a fair valuation, and how much debt can we support? Include previous due diligence records in your analysis.

To complete this request, Claude might follow this workflow:

  1. Genie: Query market comparables for similarly sized companies in the target's sector to establish valuation benchmarks.

  2. UC Function: Call estimate_debt_capacity() with the target's metrics to model leverage scenarios and stress-test covenant compliance.

  3. AI Search: Search the due diligence index for relevant value creation playbooks and precedent transactions.

  4. Synthesis: Combine the results into a valuation range, a recommended capital structure, and a list of relevant precedents.

Ideally, Claude would then respond with a report on the valuation range and a recommended offer price, citing the sources that support its recommendation.
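
A minimal sketch of the quantitative steps, assuming debt capacity is the lower of two limits: a maximum leverage covenant and a minimum interest coverage covenant. Only the $45M revenue and $12M EBITDA come from the prompt; the function's parameters, the covenant levels, the interest rate, the 20% stress, and the 10x to 14x multiples are illustrative assumptions, not market data.

```python
def estimate_debt_capacity(ebitda, max_leverage, min_coverage, rate, decline=0.0):
    """Assumed signature: largest debt that meets both covenants after a decline."""
    stressed = ebitda * (1 - decline)
    leverage_limit = max_leverage * stressed  # debt / EBITDA <= max_leverage
    coverage_limit = stressed / (min_coverage * rate)  # EBITDA / interest >= min_coverage
    return min(leverage_limit, coverage_limit)


revenue, ebitda = 45.0, 12.0  # From the example prompt, in $M.

# Assumed EV/EBITDA range standing in for the comparables query.
ev_low, ev_high = 10.0 * ebitda, 14.0 * ebitda
ev_mid = (ev_low + ev_high) / 2

# Assumed terms: 5.0x maximum leverage, 2.0x minimum coverage, 9% interest.
base_debt = estimate_debt_capacity(ebitda, 5.0, 2.0, 0.09)
stressed_debt = estimate_debt_capacity(ebitda, 5.0, 2.0, 0.09, decline=0.20)

# Equity funds whatever the stressed debt capacity does not (fees ignored).
equity_needed = ev_mid - stressed_debt

print(f"EV ${ev_low:.0f}M to ${ev_high:.0f}M")  # EV $120M to $168M
print(f"{ev_mid / revenue:.1f}x revenue at midpoint")  # 3.2x revenue at midpoint
print(f"Debt ${base_debt:.0f}M, stressed ${stressed_debt:.0f}M")  # Debt $60M, stressed $48M
print(f"Equity ${equity_needed:.0f}M")  # Equity $96M
```

Sizing debt to the stressed case rather than the base case leaves room under the covenants if earnings fall, at the cost of a larger equity contribution.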

Covenant Breach Risk Assessment

Example input prompt:

If we see a 15-25% EBITDA decline across the portfolio, which companies risk covenant breaches? What actions should we take?

For this task, Claude might use the following resources:

  1. Genie: Identify portfolio companies with debt, focusing on those with leverage above 4x.

  2. UC Function: Call calculate_normalized_ebitda() for each high-leverage company to establish a baseline.

  3. UC Function: Run estimate_debt_capacity() with 15%, 20%, and 25% decline scenarios for each company.

  4. Genie: Query historical financials to identify companies with deteriorating working capital trends.

Claude might then respond with a breach risk analysis, organized by company and scenario.
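
The core of this stress test can be sketched as below, assuming leverage means debt divided by normalized EBITDA and each company has a single maximum leverage covenant. The 4x filter and the 15%, 20%, and 25% scenarios come from the steps above; the companies, figures, covenant levels, and helper name are hypothetical.

```python
# Hypothetical data in $M: (debt, baseline normalized EBITDA, covenant max leverage).
PORTFOLIO = {
    "Alpha": (45.0, 10.0, 5.5),
    "Beta": (60.0, 20.0, 5.0),
    "Gamma": (42.0, 10.0, 6.0),
}
DECLINES = (0.15, 0.20, 0.25)


def breach_report(portfolio, declines, min_leverage=4.0):
    """Return breached scenarios and EBITDA headroom for high-leverage companies."""
    report = {}
    for name, (debt, ebitda, covenant) in portfolio.items():
        if debt / ebitda <= min_leverage:
            continue  # Skip companies at or below the leverage filter.
        # Debt is assumed constant while EBITDA falls.
        breaches = [d for d in declines if debt / (ebitda * (1 - d)) > covenant]
        # Solve debt / (ebitda * (1 - d)) = covenant for the break-even decline d.
        headroom = 1 - debt / (covenant * ebitda)
        report[name] = {"breaches": breaches, "headroom": headroom}
    return report


report = breach_report(PORTFOLIO, DECLINES)

for name, result in report.items():
    print(name, result["breaches"], f"{result['headroom']:.1%}")
# Alpha [0.2, 0.25] 18.2%
# Gamma [] 30.0%
```

The headroom figure is useful alongside the fixed scenarios because it shows how far EBITDA can fall before a breach, which helps rank companies by urgency.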

Tips for Using Databricks

  • Be specific about what data you are looking for.

    • Example: Instead of "Analyze customers", try "Show me our top 20 customers by…"

  • Use "find similar" language for pattern matching.

    • Example: "Find feedback that mentions issues like this complaint."

  • Remember that when you sign in with your own Databricks account, Claude can only access the data that you can access.

  • Custom functions provide consistent calculations. Consider adding UC Functions for calculating standardized metrics.

  • Complex analyses may require multiple steps. Ask for a plan first and review Claude's proposed approach.