Using the 10x Genomics Extension in Claude

Set up and use the 10x Genomics integration with Claude for single cell and spatial genomics analysis through conversational workflows.

The 10x Genomics integration turns single cell and spatial analysis into a conversational workflow. Biologists can analyze their own sequencing data, and core labs can process samples in batches. This article explains how to set up the integration and use it with Claude in your analysis workflows.

The 10x Genomics integration is available as a desktop extension in the Claude Desktop App, and it relies on Claude's support for local connectors.

What this integration provides

The 10x Genomics integration enables researchers to create and manage single cell genomics analysis workflows in conversation with Claude. Users can upload data, configure and launch Cell Ranger pipelines, monitor analysis status, and download results using natural language prompts instead of command-line tools or web interfaces. The integration translates conversational requests into actions on the 10x Cloud Analysis platform, streamlining workflows for gene expression, cell multiplexing, and CRISPR screening analyses.
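Before uploading data, it can help to confirm which samples are complete so that your request to Claude names them precisely. Here is a minimal local sketch, assuming your FASTQ files follow the Illumina-style pattern sample_S1_L001_R1_001.fastq.gz. The helper names, file names, and prompt wording are hypothetical and are not part of the integration.

```python
import re
from collections import defaultdict

# Assumption: files use the Illumina-style name
# <sample>_S<number>_L<lane>_<read>_001.fastq.gz
FASTQ_NAME = re.compile(
    r"^(?P<sample>.+)_S\d+_L(?P<lane>\d{3})_(?P<read>R1|R2|I1|I2)_001\.fastq\.gz$"
)


def split_samples(filenames):
    """Hypothetical helper: return (complete, incomplete) sample names."""
    # sample -> lane -> set of read types seen
    seen = defaultdict(lambda: defaultdict(set))
    for name in filenames:
        match = FASTQ_NAME.match(name)
        if match:  # names that do not fit the pattern are skipped
            seen[match["sample"]][match["lane"]].add(match["read"])

    # A sample counts as complete only if every lane has both R1 and R2.
    complete = sorted(
        sample
        for sample, lanes in seen.items()
        if all({"R1", "R2"} <= reads for reads in lanes.values())
    )
    incomplete = sorted(set(seen) - set(complete))
    return complete, incomplete


def draft_prompt(samples):
    """Hypothetical helper: word a batch request to paste into Claude."""
    return "Set up a Cell Ranger count analysis for each sample: " + ", ".join(samples)


# Placeholder file names; sampleB has no R2 file.
files = [
    "sampleA_S1_L001_R1_001.fastq.gz",
    "sampleA_S1_L001_R2_001.fastq.gz",
    "sampleB_S2_L001_R1_001.fastq.gz",
]
complete, incomplete = split_samples(files)
print(draft_prompt(complete))
print("Missing reads:", incomplete)  # Missing reads: ['sampleB']
```

Checking each lane separately catches the case where one lane's read pair was only partly copied.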

Who should use the 10x Genomics integration

  • Computational Biologists: Researchers who analyze single cell genomics data and want to streamline cloud-based analysis workflows

  • Bioinformaticians: Scientists who process multiple samples and need efficient batch processing capabilities

  • Research Scientists: Lab researchers who generate single cell data and want an intuitive interface for running standard pipelines

  • Core Facility Managers: Staff who process samples for multiple research groups and need to manage numerous analyses

Who can access the 10x Genomics integration

Any user with a 10x Cloud Analysis account can access the integration. Creating an account is free.

More details on accessing the integration can be found in the 10x Genomics MCP Server Documentation.

Setting up the 10x Genomics integration

The 10x Genomics integration is available as a desktop extension in the Claude Desktop App (download here). For Organization Owners (Team and Enterprise), setting up the integration involves making the extension available to your organization. For individual users, setting up the integration involves installing the extension from inside the Claude Desktop App.

For Organization Owners (Team and Enterprise)

If your organization uses the Desktop Extension Allowlist (i.e., restricts which Desktop Extensions users can access):

  1. Navigate to Admin settings > Connectors
  2. Click the “Desktop” tab at the top
  3. Confirm that “Allowlist” is toggled on
  4. Click the “Browse” button
  5. In the search field, type “10x Genomics”
  6. Click “10x Genomics”
  7. Click “Add to your team”
  8. Ask your team to download the Claude Desktop App and install the extension by following the instructions below for Individual Claude Users

If your organization does not use the Desktop Extension Allowlist (i.e., does not restrict which Desktop Extensions users can access):

  1. Navigate to Admin settings > Connectors
  2. Click the “Desktop” tab at the top
  3. Confirm that “Allowlist” is toggled off
  4. With the Allowlist off, all users in your organization can already access the Desktop Extension directory; direct them to the instructions below for Individual Claude Users

For Individual Claude Users

  1. Download the Claude Desktop App
  2. In the Claude Desktop App, navigate to Settings > Extensions
  3. Click “Browse extensions”
  4. Click “10x Genomics”
  5. Click “Install”
  6. Follow the instructions to authenticate with your 10x Cloud Analysis account

Learn about installing desktop extensions from the directory.

Common use cases

  • Set up a Cell Ranger count analysis

  • Set up a Cell Ranger multi analysis with multiplexing

  • Batch process multiple samples

  • Monitor and download analysis results

  • Interpret QC metrics and results
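For the QC use case, you may want to screen downloaded results yourself and bring only the flagged metrics to Claude. This is a rough sketch, assuming a metrics_summary.csv in the layout Cell Ranger count writes (one header row and one row of values, with thousands separators and percent signs). The sample values and thresholds are made-up placeholders rather than 10x recommendations, and the helper names are hypothetical.

```python
import csv
import io


def parse_value(text):
    """Convert '1,850' to 1850.0 and '62.0%' to 0.62."""
    text = text.strip().replace(",", "")
    if text.endswith("%"):
        return float(text[:-1]) / 100
    return float(text)


def read_metrics(handle):
    """Hypothetical helper: read the single row of values into a dict."""
    row = next(csv.DictReader(handle))
    return {name: parse_value(value) for name, value in row.items()}


def flag_low(metrics, minimums):
    """Hypothetical helper: list metrics that are present and below their floor."""
    return [
        name
        for name, floor in minimums.items()
        if name in metrics and metrics[name] < floor
    ]


# Placeholder thresholds (assumption): choose values suited to your sample type.
MINIMUMS = {
    "Median Genes per Cell": 500,
    "Valid Barcodes": 0.75,
    "Fraction Reads in Cells": 0.70,
}

# Placeholder data standing in for open("metrics_summary.csv", newline="").
example = io.StringIO(
    "Median Genes per Cell,Valid Barcodes,Fraction Reads in Cells\n"
    '"1,850",97.5%,62.0%\n'
)
metrics = read_metrics(example)
print(flag_low(metrics, MINIMUMS))  # ['Fraction Reads in Cells']
```

A flagged metric makes a focused follow-up question, for example asking Claude what a low fraction of reads in cells might indicate for your sample.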

Sample prompts and prompting best practices can be found in the 10x Genomics MCP Server Documentation.
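A multiplexed Cell Ranger multi request is easiest to act on when it states unambiguously which tags belong to which sample. One possible way to prepare that mapping is sketched here, assuming 3' CellPlex-style CMO tags and the [samples] layout of a Cell Ranger multi config. The sample names, tag assignments, and helper name are hypothetical, and the integration may collect this information in a different form.

```python
def samples_section(assignments):
    """Hypothetical helper: format a sample-to-tag mapping, rejecting reused tags."""
    owner = {}  # tag -> sample that claimed it first
    for sample, tags in assignments.items():
        for tag in tags:
            if tag in owner:
                raise ValueError(f"{tag} is assigned to {owner[tag]} and {sample}")
            owner[tag] = sample

    # Assumption: multi config layout, with several tags per sample joined by "|".
    lines = ["[samples]", "sample_id,cmo_ids"]
    lines += [f"{sample},{'|'.join(tags)}" for sample, tags in assignments.items()]
    return "\n".join(lines)


# Placeholder assignments for illustration only.
section = samples_section({"control": ["CMO301", "CMO302"], "treated": ["CMO303"]})
print(section)
# [samples]
# sample_id,cmo_ids
# control,CMO301|CMO302
# treated,CMO303
```

Pasting a table like this into the conversation leaves less room for misreading than describing the tag assignments in a sentence.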

More resources from 10x Genomics