Using the Benchling connector in Claude

Set up and use the Benchling integration to connect Claude to Benchling R&D platform data, including experiments, notebooks, and structured records.

10 min · Claude.ai

The Benchling integration connects Claude to Benchling R&D platform data. Scientists can ask questions and receive clear summaries that link back to the source experiments, notebooks, and structured records, while existing access permissions stay in effect. This article explains how to set up the integration and use it in your R&D workflows.

The Benchling integration relies on Claude's support for remote connectors.
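
To give a sense of what a remote connector exchanges, here is a minimal sketch of two Model Context Protocol (MCP) requests. MCP messages use JSON-RPC 2.0, and `tools/list` and `tools/call` are standard MCP methods. The tool name `your_tool` is a placeholder, and `mcp_request` is this example's own helper. The initialization handshake, transport, and authentication are left out.

```python
import json
from typing import Optional


def mcp_request(request_id: int, method: str, params: Optional[dict] = None) -> str:
    """Serialize one JSON-RPC 2.0 request."""
    message = {"jsonrpc": "2.0", "id": request_id, "method": method}
    if params is not None:
        message["params"] = params
    return json.dumps(message)


# Ask the server which tools it exposes.
list_tools = mcp_request(1, "tools/list")

# Invoke one tool. The name and the empty arguments are placeholders.
call_tool = mcp_request(
    2,
    "tools/call",
    {"name": "your_tool", "arguments": {}},
)

print(list_tools)
print(call_tool)
```

You do not need to write these messages yourself; once the connector is set up, Claude handles the exchange.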

What this integration provides

When Claude sends a query to Benchling, it can search across the full breadth of a customer’s Benchling environment: experimental results and study data, notebook content such as text and attachments, and structured records such as registry items, inventory, and templates. The integration combines these data types into a single answer, so scientists do not have to manually piece together information from separate entries or projects. You can also choose to pull in public literature sources, bringing internal and external knowledge together in one place. All results follow the access permissions already set in Benchling, so people see only the data they are authorized to see.
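
The idea of one query spanning several record types while respecting permissions can be illustrated with a toy model. This is a conceptual sketch, not Benchling's implementation: the `Record` fields, the `search` function, substring matching, and all sample data are this example's own.

```python
from dataclasses import dataclass


@dataclass(frozen=True)
class Record:
    """Toy record; the fields are illustrative only."""
    kind: str  # e.g. "result", "notebook", "inventory"
    text: str
    link: str  # pointer back to the source record


def search(records, query, readable_links):
    """Return links to matching records the user may read, grouped by kind."""
    needle = query.lower()
    grouped = {}
    for record in records:
        # Skip anything outside the user's permissions before matching.
        if record.link not in readable_links:
            continue
        # Case-insensitive substring match stands in for real search.
        if needle in record.text.lower():
            grouped.setdefault(record.kind, []).append(record.link)
    return grouped


# Made-up sample data.
RECORDS = [
    Record("result", "IC50 for compound A", "rec-1"),
    Record("notebook", "Repeated the IC50 assay", "rec-2"),
    Record("inventory", "Buffer stock", "rec-3"),
    Record("result", "IC50 for compound B", "rec-4"),
]

print(search(RECORDS, "ic50", {"rec-1", "rec-2", "rec-3"}))
# {'result': ['rec-1'], 'notebook': ['rec-2']}
```

Record `rec-4` matches the query but is omitted because this user cannot read it. Two people asking the same question can therefore receive different answers.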

Who should use the Benchling integration

  • Bench Scientists & Research Associates - want to quickly find and summarize the right data, whether from Benchling or external sources, and use it to decide on next steps in their experiments.
  • Team Leads & Project Managers - need concise summaries of ongoing work and alignment with external findings to guide project planning.
  • Computational Biologists & Informatics Teams - want to ask governance questions and assemble curated datasets from Benchling that can be used for deeper analysis or shared across teams.
  • Program Leads - need automatically generated reports that combine Benchling study results with external context or public data, giving them a clear view of progress and next steps.
  • R&D Leaders & Executives - require portfolio-level insights to spot trends across programs and benchmark against public industry data.

Who can access the Benchling integration

The integration is available to Benchling customers who meet the following criteria:

  • Benchling AI (Deep Research) enabled for your tenant
  • API access (V3 APIs, including AI Agents endpoint)
  • Benchling remote MCP enabled for your tenant

No additional setup is required beyond adding the Benchling connector in Claude and authenticating with your Benchling login credentials.

For more details on accessing the integration, see Benchling’s MCP Server Documentation.

Setting up the Benchling integration

For Organization Owners (Team and Enterprise)

  1. Navigate to Admin settings > Connectors
  2. Click “Browse connectors”
  3. Click “Benchling”
  4. Click “Add to your team”
  5. Get a Server URL from Benchling by clicking the link provided
  6. Paste the Server URL into the field provided
  7. Click “Continue”

For Individual Claude Users

  1. Navigate to Settings > Connectors
  2. Find the Benchling connector and click “Connect”
  3. Follow the instructions to authenticate with your Benchling account

Learn about finding and connecting tools in Claude.

For technical details of the Benchling integration, see Benchling’s MCP Server Documentation.

Example use cases

Cross-Source Comparison:

Compare the IC50 results from my last two Benchling experiments with recent PubMed articles on AAV stability.
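
If you want to spot-check a comparison like this one, IC50 values from different sources first need to be in the same unit. The sketch below converts values to molar, reports pIC50 (the negative base-10 logarithm of the molar IC50), and computes the ratio to a reference value. It assumes the published source reports an IC50 from a comparable assay. All names and numbers are placeholders, not real results.

```python
import math

# Conversion factors from each unit to molar (M).
TO_MOLAR = {"nM": 1e-9, "uM": 1e-6, "mM": 1e-3}


def to_molar(value, unit):
    """Convert a concentration to molar."""
    return value * TO_MOLAR[unit]


def pic50(value, unit):
    """pIC50 = -log10(IC50 in M); a higher value means higher potency."""
    return -math.log10(to_molar(value, unit))


def ratio_to_reference(sample, reference):
    """Sample IC50 / reference IC50; below 1 means the sample is more potent."""
    return to_molar(*sample) / to_molar(*reference)


# ASSUMPTION: placeholder values, not real experimental or published data.
experiments = {"experiment 1": (50, "nM"), "experiment 2": (80, "nM")}
reference = (0.1, "uM")

for name, ic50 in experiments.items():
    ratio = ratio_to_reference(ic50, reference)
    print(f"{name}: pIC50 {pic50(*ic50):.2f}, ratio {ratio:.2f}")
# experiment 1: pIC50 7.30, ratio 0.50
# experiment 2: pIC50 7.10, ratio 0.80
```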

Insight Summarization:

Summarize the key findings from Benchling experiments and highlight how they align with external literature trends.

Recommendations:

Based on our last three in vivo results in Benchling and recent FDA guidance, what should we test next?

Portfolio Insights:

Aggregate results from our top five Benchling programs and highlight which ones are showing the strongest early efficacy signals compared with industry benchmarks.
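
One simple way to read “strongest compared with benchmarks” is to average each program's results and rank programs by their margin over a benchmark. The sketch below shows that reading with three programs for brevity. The metric (percent response, higher is better), the use of a plain mean, the `rank_programs` function, and all values are assumptions; they do not describe how Claude or Benchling computes an answer.

```python
from statistics import mean


def rank_programs(results, benchmarks):
    """Return (program, margin) pairs, largest margin over benchmark first."""
    margins = [
        (name, mean(values) - benchmarks[name])
        for name, values in results.items()
    ]
    return sorted(margins, key=lambda pair: pair[1], reverse=True)


# ASSUMPTION: placeholder percent-response values, not real data.
results = {
    "program A": [60.0, 70.0],
    "program B": [40.0, 50.0],
    "program C": [80.0, 90.0],
}
benchmarks = {"program A": 50.0, "program B": 55.0, "program C": 80.0}

for name, margin in rank_programs(results, benchmarks):
    print(f"{name}: {margin:+.1f}")
# program A: +15.0
# program C: +5.0
# program B: -10.0
```

Program C has the highest raw values, but program A ranks first because it exceeds its benchmark by more. Naming the metric and benchmark you care about in the prompt helps avoid this kind of ambiguity.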