Using the Benevity connector in Claude

Connect Claude to Benevity's database of nonprofits to discover and research charitable organizations.

9 min · Claude

The Benevity connector gives Claude access to a database of nonprofit organizations. Ask Claude to search by cause, location, or keyword, and it returns detailed profiles that include mission statements, program descriptions, and geographic focus.

The Benevity integration is built on Claude's support for remote connectors.

What this connector provides

  • Access to Benevity's database of verified nonprofit organizations
  • Detailed profiles including mission statements, program descriptions, and geographic focus
  • Keyword search for local and international organizations
  • Direct website links to organizations

Who can use this

Available to all paid Claude plan users (Pro, Max, Ultra, Team, or Enterprise). No Benevity account or authentication is required.

Setting up the connector

For organization owners (Team and Enterprise)

  1. Navigate to Admin settings > Connectors
  2. Select Browse connectors
  3. Find and select Benevity
  4. Select Add to your team

For individual users

  1. Navigate to Settings > Connectors
  2. Select Browse connectors
  3. Find and select Benevity
  4. Follow the instructions to enable the connector

Example use cases

Interest-based discovery:

Find nonprofits working on ocean conservation in the Pacific Northwest

Local charity research:

What community organizations serve homeless populations in Denver?

Pre-donation research:

Tell me about the mission and programs of [organization name]

Corporate giving:

Find verified nonprofits focused on STEM education that we could include in our workplace giving program

Frequently asked questions

Does it cost extra?

No. The integration is included at no additional cost with all paid Claude plans. No separate Benevity account is needed.

Can I donate through Claude?

No. The connector supports research only. To donate, visit the nonprofit's website directly.

How current is the data?

Claude accesses Benevity's database in real time. Organization profiles are updated regularly.

Does it include international organizations?

Yes. The database includes nonprofit organizations worldwide.