The BioRender integration searches BioRender’s scientific template library, finds your own BioRender files, and drafts new figures from a description. This article explains how to set up and use the BioRender integration with Claude to accelerate scientific content creation.
The BioRender integration relies on Claude's ability to use remote connectors.
What this integration provides
This integration lets you search BioRender’s library of scientific templates to find content for your presentations, posters, grant proposal figures, journal graphical abstracts, and more. You can also find your own and shared BioRender files, and draft a new figure from a description, a sketch, or a template.
BioRender’s scientific templates include:
- Professionally designed figure templates for meetings, presentations, research posters, grant applications, publications, patient materials, internal workflows, and more
- Regularly updated visual assets curated by world-class medical illustrators
Who can access the BioRender integration
- The BioRender integration is available to all BioRender users with an active account.
- You must log in with your BioRender credentials to authenticate the connection.
- Once connected, you can search BioRender’s templates and your own files directly.
- Searching is free on all BioRender plans. Drafting a figure counts toward your BioRender AI usage.
- Some workplaces require an admin to turn BioRender on first.
- No additional licensing or setup fees are required to access the BioRender integration.
More details on accessing the integration can be found in BioRender’s MCP Server Documentation.
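The access rules above combine into two checks: whether you can use the integration at all, and whether an action counts toward your BioRender AI usage. The following is a minimal sketch of that logic. The `Account` class, its fields, both functions, and the action names `"search"` and `"draft"` are hypothetical names for illustration, not part of any BioRender or Claude API.

```python
from dataclasses import dataclass


@dataclass(frozen=True)
class Account:
    """Hypothetical model of a user's situation (not a BioRender API type)."""

    active: bool                            # has an active BioRender account
    authenticated: bool                     # logged in with BioRender credentials
    admin_approval_required: bool = False   # workplace needs an admin to turn it on
    admin_approved: bool = False            # an admin has turned it on


def can_use_integration(account: Account) -> bool:
    """Hypothetical helper: True when every access condition is met."""
    if not (account.active and account.authenticated):
        return False
    # Admin approval only matters in workplaces that require it.
    return account.admin_approved or not account.admin_approval_required


def counts_toward_ai_usage(action: str) -> bool:
    """Hypothetical helper: searching is free, drafting counts toward AI usage."""
    metered = {"search": False, "draft": True}  # action names are assumptions
    if action not in metered:
        raise ValueError(f"unknown action: {action!r}")
    return metered[action]
```

For example, an active, authenticated account in a workplace that requires admin approval gets `False` from `can_use_integration` until `admin_approved` is set.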
Setting up the BioRender integration
For Organization Owners (Team and Enterprise)
- Navigate to Organization settings > Connectors
- Use the Add button to browse all available connectors, then find BioRender and add it for your team
For Individual Claude Users
- Open BioRender in the connectors directory
- Connect it to Claude
- Follow the instructions to authenticate with your BioRender account
Learn about finding and connecting tools in Claude.
For Claude Code Users
- Connect BioRender in Claude by following the steps above
- Sign in to Claude Code with the same Claude account (run `/login` to switch accounts), then restart Claude Code
- Run `/mcp` and check that the connector appears in the claude.ai section of the list (if it isn't shown, select Show unused connectors at the end of that section)
Learn about using connectors from Claude in Claude Code.
Technical details of the BioRender integration can be found in BioRender’s MCP Server Documentation.
Common use cases
- Grant proposal figures - describe your research or experimental design and get relevant template and icon suggestions to create clear proposal figures for reviewers
I'm working on a figure for a grant proposal about chimeric CAR T cell therapy targeting solid tumors. I need two panels: 1. T cells engineered with chimeric antigen receptors 2. CAR T cells mediate cancer cell death. Can you help me find templates that show CAR T cells receptors and CAR T cells trafficking and targeting cancer cells?
- Journal figures & graphical abstracts - use the text of your paper’s key findings to get template and icon suggestions for creating publication visuals
I need to create a graphical abstract about CRISPR-Cas9 gene editing in plant cells. I want to show the Cas9 protein, guide RNA, DNA double-strand break, and the DNA repair process. Can you find me templates for CRISPR mechanisms and plant cell structures?
- Presentations for conferences & internal lab meetings - describe your experimental workflow or steps to get icon and template recommendations for use in internal lab teams meetings and for creating presentations and posters for use at conferences
I need to explain the experimental workflow for protein crystallization during a presentation. Can you find templates showing the process, including protein expression and purification, protein crystallization, and X-ray diffraction?
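The example prompts follow a similar pattern: name the kind of figure, state the topic, list what it should show, and ask for specific templates. If you write many such requests, a minimal sketch like the one below can assemble them. The `join_items` and `build_prompt` functions and their parameters are hypothetical, and the wording is only one option modeled on the graphical abstract example; Claude does not require a fixed format.

```python
def join_items(items: list[str]) -> str:
    """Hypothetical helper: join items as an English list with a serial comma."""
    if not items:
        raise ValueError("at least one item is required")
    if len(items) <= 2:
        return " and ".join(items)  # handles both "a" and "a and b"
    return ", ".join(items[:-1]) + ", and " + items[-1]


def build_prompt(
    figure_type: str, topic: str, elements: list[str], templates: list[str]
) -> str:
    """Hypothetical helper: figure type and topic, then contents, then the request."""
    return (
        f"I need to create a {figure_type} about {topic}. "
        f"I want to show {join_items(elements)}. "
        f"Can you find me templates for {join_items(templates)}?"
    )


# Rebuild the graphical abstract prompt from its parts.
prompt = build_prompt(
    figure_type="graphical abstract",
    topic="CRISPR-Cas9 gene editing in plant cells",
    elements=[
        "the Cas9 protein",
        "guide RNA",
        "DNA double-strand break",
        "the DNA repair process",
    ],
    templates=["CRISPR mechanisms", "plant cell structures"],
)
print(prompt)
```

Paste the printed text into a Claude conversation where BioRender is connected.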