Using the bioRxiv and medRxiv Connector in Claude

Set up and use the bioRxiv integration with Claude to search, retrieve, and summarize preprints from the bioRxiv and medRxiv preprint servers.

15 min · Claude.ai

The bioRxiv connector gives Claude access to the bioRxiv and medRxiv preprint servers, so researchers can search, retrieve, and summarize preprints. This article explains how to set up and use the bioRxiv integration with Claude to track emerging research before it appears in peer-reviewed journals.

The bioRxiv integration relies on Claude's ability to use remote connectors.

What this integration provides

This connector gives Claude direct access to bioRxiv and medRxiv, the leading preprint servers for the biological and health sciences, both operated by openRxiv. bioRxiv focuses on basic research across more than 25 life science disciplines, while medRxiv specializes in clinical and health research. These platforms let scientists share unpublished manuscripts rapidly, and bioRxiv now hosts over 310,000 preprints. Through the connector, you can read new research months before it reaches traditional peer-reviewed publication.

The connector provides nine primary tools, each covering a different aspect of the preprint ecosystem:

  • search_preprints finds preprints by date range, subject category (neuroscience, genomics, immunology, etc.), or recency of submission, and returns the DOI, title, authors, abstract, and category for each result.
  • get_preprint retrieves comprehensive metadata for a specific preprint, including the full abstract, corresponding author contact information, funding details, license information, PDF URL, and whether the preprint has been published in a peer-reviewed journal.
  • get_categories lists all 27 bioRxiv subject categories for filtering searches across disciplines from animal behavior to systems biology.
  • search_published_articles tracks preprints that have gone on to peer-reviewed publication. It returns both the original preprint DOI and the published journal DOI, along with publication dates for analyzing preprint-to-publication timelines.
  • search_biorxiv_publications provides simplified tracking of bioRxiv-specific publication outcomes (excludes medRxiv).
  • search_publisher_articles filters published preprints by specific journals or publishers using DOI prefixes, enabling competitive analysis of which journals publish from the preprint pool.
  • search_by_funder finds research funded by a specific organization (e.g., NIH, NSF, European Commission), identified by its ROR (Research Organization Registry) ID, which makes it the tool to use for tracking grant-funded research output.
  • get_content_statistics and get_usage_statistics provide platform-wide metrics on submission volumes, cumulative growth, abstract views, full-text views, and PDF downloads over time.

On the provider side, the connector queries the official bioRxiv/medRxiv RESTful API, accessing metadata stored in their PostgreSQL database. All preprints undergo basic screening for plagiarism and non-scientific content but are NOT peer-reviewed. Each preprint receives a DOI so it can be cited, and versioning tracks its revisions over time.
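Because revisions are tracked as versions, a date-range query can return the same DOI more than once. The following is a minimal sketch of querying the public API and keeping only the newest version of each preprint. The URL pattern and the response fields (collection, doi, version) are assumptions based on the public api.biorxiv.org "details" endpoint and may not match how the connector queries it. The helper names and sample records are hypothetical.

```python
import json
from urllib.request import urlopen

# ASSUMPTION: public "details" endpoint; check the API documentation before relying on it.
BASE_URL = "https://api.biorxiv.org/details"


def details_url(server, start, end, cursor=0):
    """Build the URL for one page of results; server is "biorxiv" or "medrxiv"."""
    return f"{BASE_URL}/{server}/{start}/{end}/{cursor}/json"


def fetch_page(server, start, end, cursor=0):
    """Download one page and return its records (requires network access)."""
    with urlopen(details_url(server, start, end, cursor), timeout=30) as response:
        # ASSUMPTION: records are listed under the "collection" key.
        return json.load(response).get("collection", [])


def latest_versions(records):
    """Keep only the highest-numbered version seen for each DOI."""
    latest = {}
    for record in records:
        current = latest.get(record["doi"])
        # Compare versions as integers so that "10" sorts after "9".
        if current is None or int(record["version"]) > int(current["version"]):
            latest[record["doi"]] = record
    return list(latest.values())


# Made-up records with placeholder DOIs, standing in for a fetch_page() result.
sample = [
    {"doi": "10.1101/EXAMPLE-A", "version": "1"},
    {"doi": "10.1101/EXAMPLE-A", "version": "2"},
    {"doi": "10.1101/EXAMPLE-B", "version": "1"},
]
print(latest_versions(sample))
```

Collapsing versions this way matters whenever you count preprints; otherwise a heavily revised manuscript is counted once per revision.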

Who should use the bioRxiv integration

  • Academic Researchers: Monitor emerging research in their field before formal publication, identify collaboration opportunities, track competitor labs' preprints, and stay current with fast-moving areas where preprints appear 3-12 months ahead of publication.
  • Grant Reviewers & Funding Officers: Track research outputs from funded grants using ROR-based funder searches, assess productivity of research programs, and monitor which preprints from funded work achieve peer-reviewed publication.
  • Journal Editors & Publishers: Discover high-quality preprints for solicitation, analyze which preprints attract reader attention through usage statistics, and understand publication patterns across therapeutic areas or disciplines.
  • Pharmaceutical & Biotech Scientists: Monitor early-stage research relevant to drug targets, track academic publications before patent filings become public, identify emerging therapeutic modalities, and discover potential academic collaboration partners.
  • Science Journalists & Communicators: Find breaking research stories, verify preprint status before reporting, track which preprints generate public interest through download metrics, and identify high-impact studies moving into peer-reviewed publication.
  • Meta-Researchers & Bibliometricians: Analyze preprint-to-publication rates, study time-to-publication across disciplines, investigate funder impacts on research dissemination, and track platform growth trends in open science.
  • PhD Students & Postdocs: Stay current with the latest methodologies before publication, find recent work for literature reviews, identify active research groups in their area, and discover which labs publish most actively in their field.

Setting up the bioRxiv integration

For Organization Owners (Team and Enterprise)

  1. Navigate to Admin settings > Connectors
  2. Click “Browse connectors”
  3. Click “bioRxiv”
  4. Click “Add to your team”

For Individual Claude Users

  1. Navigate to Settings > Connectors
  2. Find “bioRxiv”
  3. Click “Connect”

Learn about finding and connecting tools in Claude.

For Claude Code Users

  1. Add the marketplace by running /plugin marketplace add anthropics/life-sciences
  2. Install the plugin by running /plugin install biorxiv@life-sciences
  3. Restart Claude Code
  4. Verify that the server is connected with /mcp

Example use cases

Literature Monitoring & Early Research Discovery

  • Scenario: Staying current with rapidly evolving research areas before formal publication
  • Sample Prompts:

Find all neuroscience preprints posted in the last 30 days related to Alzheimer's disease

Search medRxiv for recent COVID-19 clinical trial preprints from the past week

Show me the latest CRISPR gene editing preprints in the molecular biology category

What are the most recent cancer immunotherapy preprints on bioRxiv?
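As described earlier, search_preprints narrows results by date and category and returns titles and abstracts. This minimal sketch shows two-step logic for the first prompt: a date and category filter, then plain keyword matching on titles and abstracts. The function name, field names, and records are hypothetical.

```python
from datetime import date, timedelta


def recent_matches(preprints, category, keywords, days, today):
    """Return DOIs in `category`, posted within `days` of `today`, that mention a keyword."""
    cutoff = today - timedelta(days=days)
    terms = [keyword.lower() for keyword in keywords]
    matches = []
    for preprint in preprints:
        # Step 1: the date and category filter.
        posted = date.fromisoformat(preprint["date"])
        if preprint["category"] != category or posted < cutoff:
            continue
        # Step 2: case-insensitive keyword match on title and abstract.
        text = f"{preprint['title']} {preprint['abstract']}".lower()
        if any(term in text for term in terms):
            matches.append(preprint["doi"])
    return matches


# Made-up records; field names are illustrative.
preprints = [
    {"doi": "10.1101/EXAMPLE-A", "category": "neuroscience", "date": "2025-06-20",
     "title": "Tau spreading in mouse models", "abstract": "Relevant to Alzheimer's disease."},
    {"doi": "10.1101/EXAMPLE-B", "category": "neuroscience", "date": "2025-04-02",
     "title": "Alzheimer's disease biomarkers", "abstract": "Posted outside the window."},
    {"doi": "10.1101/EXAMPLE-C", "category": "neuroscience", "date": "2025-06-25",
     "title": "Visual cortex dynamics", "abstract": "A different topic."},
]

print(recent_matches(preprints, "neuroscience", ["alzheimer"], 30, date(2025, 6, 30)))
# ['10.1101/EXAMPLE-A']
```

A tighter date range or category leaves fewer abstracts to screen in the sketch's second step.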

Publication Tracking & Impact Analysis

  • Scenario: Analyzing which preprints successfully transition to peer-reviewed journals
  • Sample Prompts:

Which bioRxiv preprints have been published in Nature journals in the past 6 months?

Track preprints that were published in high-impact journals with DOI prefix 10.1126 (Science)

Show me recent genomics preprints that have been formally published and compare their preprint and publication dates

Find preprints from 2024 that successfully made it into peer-reviewed journals
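These prompts combine two simple operations: selecting records by the prefix of the published DOI and measuring the gap between the preprint and publication dates. A minimal sketch, assuming each record carries a published DOI and both dates; the field names, helper names, and records are hypothetical.

```python
from datetime import date
from statistics import median


def with_doi_prefix(records, prefix):
    """Keep records whose published DOI prefix (the part before the first "/") matches."""
    return [r for r in records if r["published_doi"].split("/", 1)[0] == prefix]


def lag_days(record):
    """Days between posting the preprint and journal publication."""
    posted = date.fromisoformat(record["preprint_date"])
    published = date.fromisoformat(record["published_date"])
    return (published - posted).days


# ASSUMPTION: made-up records with placeholder DOIs; field names are illustrative.
records = [
    {"published_doi": "10.1126/EXAMPLE-1",
     "preprint_date": "2024-01-10", "published_date": "2024-07-08"},
    {"published_doi": "10.1126/EXAMPLE-2",
     "preprint_date": "2024-03-01", "published_date": "2024-06-29"},
    {"published_doi": "10.1038/EXAMPLE-3",
     "preprint_date": "2024-02-01", "published_date": "2024-11-15"},
]

lags = [lag_days(r) for r in with_doi_prefix(records, "10.1126")]
print(lags, median(lags))  # [180, 120] 150.0
```

A DOI prefix generally identifies a publisher rather than a single journal, so a prefix filter can also return that publisher's sister journals. The median is used here because a few very slow publications would pull the mean upward.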

Funding Agency Research Output Monitoring

  • Scenario: Tracking research productivity and outputs from specific funding organizations
  • Sample Prompts:

Find all preprints funded by the NIH (ROR ID: 021nxhr62) in the past year

What research has the European Commission (ROR: 02mhbdp94) funded that's been posted as preprints?

Show me bioRxiv preprints funded by the Wellcome Trust and track their publication outcomes

Analyze preprint submission trends and usage statistics for platform growth over time
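Funder searches depend on an exact ROR ID, so it can be worth catching typos before you paste one into a prompt. This minimal sketch assumes the published ROR format: a leading 0, six Crockford base32 characters, and a two-digit ISO 7064 mod 97-10 checksum. The function name is hypothetical and isn't part of the connector.

```python
import re

# Crockford base32 alphabet (omits i, l, o, and u).
ALPHABET = "0123456789abcdefghjkmnpqrstvwxyz"

# ASSUMPTION: "0" + six base32 characters + two checksum digits.
ROR_PATTERN = re.compile(r"0[0-9a-hjkmnp-tv-z]{6}[0-9]{2}")


def is_well_formed_ror(ror_id):
    """Hypothetical helper: check the shape and checksum of a ROR ID."""
    # Accept either a bare ID or a full https://ror.org/ URL.
    ror_id = ror_id.strip().lower().rsplit("/", 1)[-1]
    if not ROR_PATTERN.fullmatch(ror_id):
        return False
    # Decode the first seven characters as a base32 number.
    number = 0
    for char in ror_id[:7]:
        number = number * 32 + ALPHABET.index(char)
    # Recompute the mod 97-10 check digits and compare them with the last two characters.
    return ror_id[7:] == f"{98 - (number * 100) % 97:02d}"


print(is_well_formed_ror("01cwqze88"))  # True
print(is_well_formed_ror("01cwqez88"))  # False: two characters are swapped
```

A passing check only shows that the ID is well formed, not which organization it belongs to. Confirm the match by looking up the funder at ror.org.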