Using the Blackbaud connector in Claude

Connect Claude to Raiser's Edge NXT to access donor records, gift history, and events, and to draft personalized communications.

10 min · Claude

The Blackbaud connector gives Claude secure access to your Raiser's Edge NXT fundraising data. Look up donor profiles, review gift history, search events, and draft personalized communications through natural language.

The Blackbaud integration relies on Claude's ability to use remote connectors.

What this connector provides

  • Constituent profiles: Access detailed donor records including contact information, affiliations, and giving history
  • Constituent search: Search donors by full or partial name across your database
  • Event discovery: Search fundraising events by name or keyword and retrieve details like dates, locations, and funds raised
  • Gift records: View donation amounts, dates, donors, and associated campaigns
  • Communications: Draft personalized thank-you notes and donor outreach referencing specific gifts
  • Real-time data: Fetch current information directly from Raiser's Edge NXT

Setting up the connector

For Blackbaud marketplace admins

  1. Navigate to the Claude for Blackbaud app in the Blackbaud Marketplace
  2. Connect to your Blackbaud environment
  3. Approve scopes for constituent and event data access

For organization owners

  1. Open the connectors directory
  2. Search for Blackbaud and open its page
  3. Select "Connect for your team" or "Add for your team"
  4. Follow any prompts to finish

For individual users

  1. Log in to Claude with your enterprise account
  2. Open the connectors directory
  3. Search for Blackbaud, open its page, and connect it to Claude
  4. Sign in with your Blackbaud ID and grant permissions
  5. The connector shows as "Connected" when complete

Common use cases

Donor lookup

Show me the profile for Jane Smith, including her contact information and recent donations.

When to use: Preparing for donor meetings, reviewing relationships, verifying contact details.

Gift history analysis

What are the details of John Doe's donations over the past year? Include amounts, dates, and campaigns.

When to use: Reviewing donor engagement, preparing acknowledgments, analyzing giving patterns. Works well with timeframes of 1–3 years.
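If you want to spot-check a gift summary yourself, the minimal sketch below totals one donor's gifts by campaign over a date window. It is not how the connector works internally: the Gift record, its field names, the sample amounts and dates, and the reading of "past year" as the last 365 days are all assumptions made for illustration.

```python
from collections import defaultdict
from dataclasses import dataclass
from datetime import date, timedelta
from decimal import Decimal


@dataclass(frozen=True)
class Gift:
    """Hypothetical gift record; these are not Raiser's Edge NXT field names."""
    donor: str
    amount: Decimal
    gift_date: date
    campaign: str


def totals_by_campaign(gifts, donor, today, days=365):
    """Sum one donor's gifts per campaign within the last `days` days."""
    # Assumption: "past year" means a rolling 365-day window, both ends inclusive.
    start = today - timedelta(days=days)
    totals = defaultdict(Decimal)
    for gift in gifts:
        if gift.donor == donor and start <= gift.gift_date <= today:
            totals[gift.campaign] += gift.amount
    return dict(totals)


# Made-up sample data; the 2023 gift falls outside the window and is skipped.
sample_gifts = [
    Gift("John Doe", Decimal("250"), date(2025, 3, 1), "Building Fund"),
    Gift("John Doe", Decimal("100"), date(2024, 11, 15), "Building Fund"),
    Gift("John Doe", Decimal("75"), date(2023, 12, 1), "Annual Fund"),
]

print(totals_by_campaign(sample_gifts, "John Doe", date(2025, 6, 30)))
# {'Building Fund': Decimal('350')}
```

Because "past year" could also mean a calendar or fiscal year, stating exact dates in your request removes the ambiguity.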

Event research

Find any events titled 'Annual Gala' and show details including attendance and funds raised.

When to use: Planning future events, comparing performance, researching past activities.

Thank-you letter drafting

Draft a personalized thank-you email to Sarah Johnson for her recent $500 donation to the Building Fund campaign.

When to use: Following up on donations, acknowledging major gifts. Claude retrieves the donor's information and gift details to personalize the draft.

Constituent search

Find all constituents named Williams in our database.

When to use: Locating donors when you know only part of a name, finding family members.

Tips for using the connector

  • Use full donor names for accurate constituent lookups
  • Specify time periods in gift history requests
  • Ask naturally, as if asking a colleague
  • Combine related requests in one message, such as a donor lookup followed by a thank-you draft
  • Review AI-generated communications before sending, especially with sensitive donor data
  • Remember that Claude can access only the data your Blackbaud account is authorized to see
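If your team sends similar requests often, the tips on full names, time periods, and combined requests can be captured in a reusable template. This is a minimal sketch that only assembles text to paste into Claude and does not call the connector; the build_request helper, its parameters, and its wording are hypothetical.

```python
def build_request(donor, period, tasks):
    """Hypothetical helper: combine several tasks into one request for Claude."""
    # Assumption: a "full name" has at least two words.
    if len(donor.split()) < 2:
        raise ValueError("Use the donor's full name for an accurate lookup")
    if not tasks:
        raise ValueError("Provide at least one task")
    # State the donor and time period once, then join the tasks in order.
    return f"For {donor}, covering {period}: " + ", then ".join(tasks) + "."


request = build_request(
    "Sarah Johnson",
    "the past 12 months",
    ["list her gifts with amounts, dates, and campaigns",
     "draft a thank-you email for the most recent gift"],
)
print(request)
```

The template only shapes the request; any draft Claude returns still needs a human review before it is sent.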