Using the Blender Connector in Claude

Connect Claude to Blender so it can read and work with your open scene directly.

10 min · Claude

What this connector provides

The Blender connector gives Claude access to your open Blender scene through Blender's Python API. With it connected, you can ask Claude to read and explain a complex node or modifier setup, batch-apply changes across many objects, clean out unused data, and write Python that adds new tools to Blender's interface.
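
To give a sense of what "clean out unused data" can look like in Python, here is a minimal sketch of a read-only first pass. It is not the code Claude will necessarily write. The function name find_orphans and the choice of data types to check are assumptions for illustration.

```python
try:
    import bpy  # Only available inside Blender
except ImportError:
    bpy = None

# Assumption: these are the data types worth checking in your file.
KINDS = ("meshes", "materials", "images", "node_groups")


def find_orphans(data, kinds=KINDS):
    """Hypothetical helper: map each data type to its blocks with zero users."""
    return {
        kind: sorted(block.name for block in getattr(data, kind) if block.users == 0)
        for kind in kinds
    }


if bpy is not None:
    # Report only; nothing is deleted.
    for kind, names in find_orphans(bpy.data).items():
        print(f"{kind}: {names}")
```

Listing before deleting lets you review the results first. Data blocks protected with a fake user have a nonzero user count, so they are not reported.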

The connector was built by the Blender developers and released as part of Claude for Creative Work.

Setting up the Blender connector

First, add the Blender connector in Claude Desktop, then install an add-on inside Blender so the two can communicate. You only need to do this setup once; after that, start the connection from inside Blender each time you work.

Prerequisites

  • Claude Desktop
  • Blender, installed on the same machine as Claude Desktop

Step 1: Add the connector in Claude Desktop

In Claude Desktop, browse connectors, search for Blender, and add it.

[Screenshot: Blender connector page in the Claude Desktop Directory, with an Install button and a note that an add-on is required.]

Step 2: Install the add-on in Blender

  1. Open the Blender MCP Server page in a browser alongside Blender.
  2. Drag the install link from that page into the Blender window. Blender will prompt you to add the lab extension repository; allow it.
  3. Drag the same link into Blender a second time. This installs the add-on. Blender will notify you in the status bar when updates are available.

Step 3: Start the connection

  1. Open your Blender project.
  2. Go to Edit > Preferences > Add-ons
  3. Find BlenderMCP tab and enable/ click 'start MCP server'

For more on installing connectors from the directory, see Browsing the Connectors Directory.

The connector is built on the open Model Context Protocol and works with other MCP clients, including Claude Code. For setup outside Claude Desktop, see Blender's MCP server documentation and the Claude Code MCP guide.

Example use cases

Clean up scene naming

Your scene has objects, collections, and materials with default or misleading names left over from earlier iterations.

Example prompt: Look at the open scene and rename the data blocks so each name matches what it contains. Flag any names that are misleading, like a collection called "rocks" that only contains pebble meshes.
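
The flagging half of this request can be sketched as a simple name check. This is a rough heuristic rather than what Claude will necessarily do: the list of default names, the keyword-matching rule, and both helper names are assumptions for illustration.

```python
import re

try:
    import bpy  # Only available inside Blender
except ImportError:
    bpy = None

# Assumption: a partial list of default names, optionally numbered ("Cube.001").
DEFAULT_NAME = re.compile(
    r"^(Cube|Plane|Sphere|Cylinder|Collection|Material)([. ]\d+)?$"
)


def has_default_name(name):
    """Hypothetical helper: True if the name looks like a leftover default."""
    return DEFAULT_NAME.match(name) is not None


def misleading_collections(collections):
    """Hypothetical helper: collections whose name matches none of their objects."""
    flagged = []
    for coll in collections:
        # "Rocks.001" becomes "rock": drop the suffix and a trailing plural "s".
        keyword = re.sub(r"s$", "", coll.name.lower().split(".")[0])
        names = [obj.name.lower() for obj in coll.all_objects]
        if names and not any(keyword in name for name in names):
            flagged.append(coll.name)
    return flagged


if bpy is not None:
    for group in (bpy.data.objects, bpy.data.collections, bpy.data.materials):
        print([block.name for block in group if has_default_name(block.name)])
    print("Possibly misleading:", misleading_collections(bpy.data.collections))
```

A keyword match also flags broad but accurate names such as "Props", so treat the output as a list of candidates to review.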

Understand a complex setup you didn't build

You've opened a .blend file from the community and want to understand how its Geometry Nodes tree works before you change anything.

Example prompt: Walk through the Geometry Nodes modifier on the active object. Explain what each node group does in the order data flows through them, and write your notes as frame labels inside the node editor so the explanation is saved in the file.
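
"The order data flows" amounts to a topological sort of the node links, and a frame label is a property that Python can set. The following is a minimal sketch of those two pieces, assuming Python 3.9 or newer for graphlib; the helper names nodes_in_flow_order and annotate are hypothetical.

```python
from graphlib import TopologicalSorter

try:
    import bpy  # Only available inside Blender
except ImportError:
    bpy = None


def nodes_in_flow_order(tree):
    """Hypothetical helper: node names, each listed after the nodes feeding it."""
    upstream = {node.name: set() for node in tree.nodes if node.type != "FRAME"}
    for link in tree.links:
        if link.is_valid:  # Skip links Blender has marked invalid
            upstream[link.to_node.name].add(link.from_node.name)
    return list(TopologicalSorter(upstream).static_order())


def annotate(tree, node_name, note):
    """Hypothetical helper: wrap one node in a new frame labeled with note."""
    node = tree.nodes[node_name]
    frame = tree.nodes.new("NodeFrame")
    frame.label = note
    frame.parent = node.parent  # Keep any existing frame nesting
    node.parent = frame
    return frame


if bpy is not None and bpy.context.active_object is not None:
    for mod in bpy.context.active_object.modifiers:
        if mod.type == "NODES" and mod.node_group is not None:
            print(mod.name, nodes_in_flow_order(mod.node_group))
```

The sort covers one tree at a time, so a nested node group appears as a single node unless you run the function on its tree as well.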

Find what's using an object or material

You want to change or delete something but aren't sure what else in the file depends on it.

Example prompt: List everything in this file that uses the "Glass_Tinted" material, including objects, node groups, and Geometry Nodes setups. Tell me what would break if I removed it.
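
Blender's bpy.data.user_map() reports which data blocks directly use each other data block. A material is often linked to a mesh rather than to the object, so finding everything affected means following those links transitively. Here is one possible sketch; the helper name all_dependents is hypothetical.

```python
try:
    import bpy  # Only available inside Blender
except ImportError:
    bpy = None


def all_dependents(user_map, target):
    """Hypothetical helper: every block that uses target directly or indirectly."""
    found = set()
    pending = [target]
    while pending:
        for user in user_map.get(pending.pop(), ()):
            # The membership check also guards against circular references.
            if user != target and user not in found:
                found.add(user)
                pending.append(user)
    return found


if bpy is not None:
    material = bpy.data.materials.get("Glass_Tinted")
    if material is not None:
        for block in all_dependents(bpy.data.user_map(), material):
            print(type(block).__name__, block.name)
```

The walk continues up to the collections and scenes that contain affected objects. It shows what references the material; judging what would visibly break still takes a look at each result.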

Find the heaviest objects in a scene

Render times are long and you want to know where the polygon budget is going relative to what's visible on screen.

Example prompt: For each mesh in the scene, report its polygon count alongside how large it appears in the active camera's final render. Sort by polygon count and flag anything that's heavy but small on screen.
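
One way to approximate on-screen size is to project each object's bounding-box corners into the camera frame and measure the rectangle they cover. This is a sketch under that assumption; the thresholds (50,000 polygons, 1% of the frame) and both helper names are made up for illustration.

```python
try:
    import bpy  # Only available inside Blender
    from bpy_extras.object_utils import world_to_camera_view
    from mathutils import Vector
except ImportError:
    bpy = None


def frame_coverage(points):
    """Hypothetical helper: fraction of the frame spanned by (x, y, depth) points."""
    in_front = [(x, y) for x, y, depth in points if depth > 0]
    if not in_front:
        return 0.0
    # The camera frame runs from 0 to 1 on both axes, so clamp to that range.
    xs = [min(max(x, 0.0), 1.0) for x, _ in in_front]
    ys = [min(max(y, 0.0), 1.0) for _, y in in_front]
    return (max(xs) - min(xs)) * (max(ys) - min(ys))


def build_report(rows, heavy=50_000, small=0.01):
    """Hypothetical helper: sort (name, polygons, coverage) rows and add a flag."""
    # Assumption: the default thresholds are arbitrary; tune them per scene.
    ordered = sorted(rows, key=lambda row: row[1], reverse=True)
    return [(n, p, c, p >= heavy and c < small) for n, p, c in ordered]


if bpy is not None and bpy.context.scene.camera is not None:
    scene = bpy.context.scene
    depsgraph = bpy.context.evaluated_depsgraph_get()
    rows = []
    for obj in scene.objects:
        if obj.type != "MESH":
            continue
        evaluated = obj.evaluated_get(depsgraph)  # Includes modifier results
        corners = [evaluated.matrix_world @ Vector(c) for c in evaluated.bound_box]
        points = [world_to_camera_view(scene, scene.camera, c) for c in corners]
        rows.append((obj.name, len(evaluated.data.polygons), frame_coverage(points)))
    for name, polygons, coverage, flagged in build_report(rows):
        print(f"{name}: {polygons} polygons, {coverage:.1%}{' FLAG' if flagged else ''}")
```

The estimate ignores occlusion and uses viewport modifier settings, so counts can differ from the final render when, for example, subdivision levels differ between viewport and render.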

[Screenshot: A Claude Desktop prompt asking Claude to delete objects whose names start with "Curve", along with bounds meshes, except the "vol_" ones. The result shows 87 were deleted.]
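
A batch deletion like this one can be sketched as a filter followed by a removal step. This is not the code from that session: it assumes "bounds meshes" means meshes with "bounds" in the name and that "vol_" is a name prefix. The helper select_for_deletion and the CONFIRM switch are hypothetical.

```python
try:
    import bpy  # Only available inside Blender
except ImportError:
    bpy = None

CONFIRM = False  # Hypothetical switch: leave False to preview without deleting


def select_for_deletion(objects):
    """Hypothetical helper: objects matching the rule, minus the exceptions."""
    selected = []
    for obj in objects:
        if obj.name.startswith("vol_"):  # Assumption: "vol_" is a prefix
            continue
        # Assumption: a bounds mesh has "bounds" somewhere in its name.
        is_bounds_mesh = obj.type == "MESH" and "bounds" in obj.name.lower()
        if obj.name.startswith("Curve") or is_bounds_mesh:
            selected.append(obj)
    return selected


if bpy is not None:
    targets = select_for_deletion(bpy.data.objects)
    print(len(targets), [obj.name for obj in targets])
    if CONFIRM:
        for obj in targets:
            bpy.data.objects.remove(obj, do_unlink=True)
```

Building the full list before removing anything avoids changing bpy.data.objects while iterating over it.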

Frequently asked questions

  • Does the connector work on claude.ai in the browser? — No. The connector needs Blender running on the same machine as Claude, so it requires Claude Desktop.
  • Does Claude edit my .blend file directly? — Claude operates on the open scene through Blender's Python API. Changes apply to your session and are written to disk when you save in Blender.
  • Do I need to know Python? — No. You describe what you want and Claude writes and runs the Python. You can ask to see the code first if you want to review it or learn from it.
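
Because changes live in your session until you save, one cautious habit is to write a copy of the file before a large batch edit. This is a minimal sketch, assuming the file has been saved at least once; the helper backup_path and the "_backup" suffix are made up for illustration.

```python
from pathlib import Path

try:
    import bpy  # Only available inside Blender
except ImportError:
    bpy = None


def backup_path(filepath, suffix="_backup"):
    """Hypothetical helper: a sibling path such as scene_backup.blend."""
    if not filepath:
        raise ValueError("Save the .blend file once before making a backup.")
    path = Path(filepath)
    return str(path.with_name(f"{path.stem}{suffix}{path.suffix}"))


if bpy is not None:
    # copy=True writes the copy without switching the session to the new file.
    bpy.ops.wm.save_as_mainfile(filepath=backup_path(bpy.data.filepath), copy=True)
```

Running it again writes to the same path, so change the suffix if you want to keep several copies.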