Using the Candid connector in Claude

Connect Claude to Candid's database of 1.9M+ nonprofits and foundations for organizational research, grant discovery, and sector analysis.

10 min · Claude.ai

The Candid connector gives Claude access to comprehensive nonprofit and philanthropic data, including 1.9M+ nonprofits and foundations, expert knowledge resources, and the Philanthropy Classification System taxonomy.

The Candid integration relies on Claude's ability to use remote connectors.

Note: This connector is currently in beta with core functionality available.

What this connector provides

  • Search organizations: Finds nonprofits and foundations by name, mission, location, work area, transparency seal, or leadership demographics (women, BIPOC, LGBTQ+, people with disabilities)
  • Find mentioned organizations: Automatically identifies organization names in the conversation and links them to official Candid profiles
  • Knowledge search: Searches Candid's expert knowledge base, including research reports, training materials, blog posts, and curated daily news
  • Find relevant taxonomic terms: Uses AI to match your descriptions to terms in Candid's Philanthropy Classification System

Who can use this

The connector is available to all users on paid Claude plans. Basic search requires no separate Candid account, though some advanced features may require additional authentication.

Setting up the connector

For organization owners (Team and Enterprise)

  1. Navigate to Admin settings > Connectors
  2. Select Browse connectors
  3. Search for and select Candid
  4. Select Add to your team

For individual users

  1. Navigate to Settings > Connectors
  2. Select Browse connectors
  3. Search for and select Candid
  4. Follow the instructions to enable the connector

Example use cases

Finding local organizations

Find foundations in California that fund youth education programs.

Claude searches with location and subject filters, returning matching foundations with Candid profile links, mission focus, and transparency seal details.

Researching sector trends

What are the latest trends in climate philanthropy?

Claude searches Candid's knowledge base for recent articles and research, links mentioned organizations, and synthesizes findings.

Finding by mission and criteria

Find nonprofits working on food access in Seattle that are highly transparent.

Claude identifies the geographic area and relevant taxonomy terms, then filters by location, subject, and transparency seal.

Learning resources

I'm new to grant writing. What are best practices?

Claude searches Candid's learning and help sources for expert guidance, training materials, and relevant articles.

Tips for best results

Be specific with locations

  • ✓ nonprofits in Brooklyn, New York
  • ✓ foundations serving rural Montana communities
  • ✗ organizations in the Northeast (too broad)

Describe work, not just keywords

  • ✓ organizations helping homeless youth find permanent housing
  • ✓ funders supporting immigrant and refugee integration programs

Combine multiple filters

  • Environmental organizations in California with BIPOC leadership
  • Healthcare nonprofits in Texas with Platinum transparency seals
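
You write these requests in plain language, but a small sketch can show why combining filters narrows results. It assumes that an organization must satisfy every filter in the request. The Organization record, the matches function, and the sample entries are hypothetical; they are not Candid's schema, API, or data.

```python
from dataclasses import dataclass


# Hypothetical record shape for illustration; not Candid's schema.
@dataclass(frozen=True)
class Organization:
    name: str
    state: str
    subject: str
    seal: str
    leadership: frozenset = frozenset()


def matches(org, state=None, subject=None, seal=None, leadership=None):
    """Return True if org satisfies every supplied filter.

    Assumption: filters combine with AND; a filter left as None is ignored.
    """
    return (
        (state is None or org.state == state)
        and (subject is None or org.subject == subject)
        and (seal is None or org.seal == seal)
        and (leadership is None or leadership in org.leadership)
    )


# Made-up sample entries, not real organizations.
SAMPLE = [
    Organization("Example A", "CA", "environment", "Gold", frozenset({"BIPOC"})),
    Organization("Example B", "CA", "environment", "Silver"),
    Organization("Example C", "TX", "healthcare", "Platinum"),
]

# "Environmental organizations in California with BIPOC leadership"
ca_env_bipoc = [
    org.name
    for org in SAMPLE
    if matches(org, state="CA", subject="environment", leadership="BIPOC")
]
print(ca_env_bipoc)  # ['Example A']
```

Under that assumption, each added filter can only keep or shrink the result set, so dropping one filter is a quick way to widen a search that returns too little.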

Ask follow-up questions

  • Tell me more about [organization name]
  • Are there similar organizations in other states?

Understanding seals of transparency

  • Platinum: Most comprehensive information including impact metrics
  • Gold: Detailed financials and demographics
  • Silver: Program information and organizational details
  • Bronze: Basic core organization information
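
Because the seals run from basic (Bronze) to most comprehensive (Platinum), they can be treated as an ordered scale. The sketch below is one way to model that. The Seal enum, its numeric values, and the meets_minimum helper are hypothetical.

```python
from enum import IntEnum


# Hypothetical encoding: only the order matters, the numbers are arbitrary.
class Seal(IntEnum):
    BRONZE = 1
    SILVER = 2
    GOLD = 3
    PLATINUM = 4


def meets_minimum(seal_name, minimum):
    """Return True if the named seal is at or above the minimum tier."""
    return Seal[seal_name.upper()] >= minimum


# Sample minimum tier: Gold or above.
MINIMUM_SEAL = Seal.GOLD

qualifying = [
    name
    for name in ("Platinum", "Gold", "Silver", "Bronze")
    if meets_minimum(name, MINIMUM_SEAL)
]
print(qualifying)  # ['Platinum', 'Gold']
```

Naming the tier you want in your request (for example, "Gold or Platinum seals") avoids relying on how a phrase like "highly transparent" is interpreted.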

Frequently asked questions

Does it cost extra?

Basic search is included at no extra cost on all paid Claude plans. Advanced features may require additional authentication.

How current is the data?

Organization data is updated regularly from IRS filings, official registrations, and direct input from organizations. The knowledge base and news feed are updated continuously.

Does it include international organizations?

Candid's coverage is most comprehensive for US organizations, particularly IRS-registered 501(c)(3) organizations and US grantmaking foundations.

Can't find a specific organization?

Try searching by EIN (Employer Identification Number), alternate name, or acronym, or broaden your search terms. Coverage is strongest for US-registered nonprofits.
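
If you are looking up many organizations, these fallbacks can be turned into a list of prompts to try in order, from most to least specific. This is a minimal sketch: the function names, prompt wording, and sample values are hypothetical, and it only builds text for you to send to Claude. It relies on an EIN being nine digits, conventionally written as XX-XXXXXXX.

```python
import re


def format_ein(raw):
    """Strip non-digits and return the EIN as XX-XXXXXXX."""
    digits = re.sub(r"\D", "", raw)
    if len(digits) != 9:
        raise ValueError("An EIN has exactly nine digits")
    return f"{digits[:2]}-{digits[2:]}"


# Hypothetical helper; the prompt wording is an assumption.
def fallback_prompts(ein=None, alternate_names=(), broad_terms=None):
    """Build prompts in order: EIN, alternate names, then broader terms."""
    prompts = []
    if ein:
        prompts.append(f"Find the organization with EIN {format_ein(ein)}.")
    prompts.extend(f"Find organizations named {name}." for name in alternate_names)
    if broad_terms:
        prompts.append(f"Find nonprofits working on {broad_terms}.")
    return prompts


# Placeholder values for illustration only.
prompts = fallback_prompts(
    ein="123456789",
    alternate_names=["Example Fund"],
    broad_terms="food access in Seattle",
)
for prompt in prompts:
    print(prompt)
```

The EIN goes first because it is a precise identifier, while names and acronyms can be shared by several organizations.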

Privacy and data usage

  • The connector accesses publicly available nonprofit information only
  • No personal user data is shared with Candid
  • Search queries are used only to retrieve relevant results

For Candid-specific questions, email partnerships@candid.org.