Using the ChEMBL Connector in Claude

Set up and use the ChEMBL integration with Claude to access bioactive compound data, biological targets, and activity measurements for drug discovery.

15 min · Claude

The ChEMBL connector gives Claude access to EMBL-EBI's ChEMBL database, a manually curated repository of bioactive molecules with drug-like properties, their biological targets, and quantitative activity measurements. This article explains how to set up the ChEMBL integration with Claude and use its bioactive compound data to accelerate drug discovery.

The ChEMBL integration relies on Claude's support for remote connectors.

What this integration provides

This integration connects Claude to the most recent version of ChEMBL, Europe's leading open-access drug discovery database, which is maintained by the European Bioinformatics Institute (EMBL-EBI). ChEMBL contains more than 2 million bioactive compounds, more than 15 million activity measurements, and data from more than 76,000 scientific publications, making it an essential resource for computational drug discovery, target identification, and pharmaceutical research.

The connector provides six primary tools, each covering a different facet of the ChEMBL database.

  • compound_search finds molecules by name, ChEMBL ID, or chemical structure (SMILES), returning molecular properties, synonyms, approval status, and Anatomical Therapeutic Chemical (ATC) classifications.
  • target_search queries biological targets (proteins, enzymes, receptors) by name, gene symbol, or organism, providing protein accessions, Gene Ontology annotations, and cross-references to UniProt and other databases.
  • get_bioactivity retrieves quantitative activity measurements (IC50, EC50, Ki, and Kd values) for compound-target interactions, along with assay descriptions, pChEMBL values, confidence scores, and literature references from peer-reviewed journals.
  • get_mechanism accesses manually curated mechanism of action data for approved drugs, detailing how compounds interact with their biological targets (e.g., "Cyclooxygenase inhibitor") with action types (INHIBITOR, AGONIST, ANTAGONIST) and supporting references.
  • drug_search finds approved drugs and clinical candidates by therapeutic indication using Medical Subject Headings (MeSH) disease terminology, returning each drug's development phase, approval date, and safety warnings.
  • get_admet provides calculated molecular properties used to assess drug-likeness, including lipophilicity (ALogP), polar surface area, hydrogen bond donor and acceptor counts, Rule of Five violations, and quantitative estimate of drug-likeness (QED) scores.
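The pChEMBL value returned by get_bioactivity puts IC50, EC50, Ki, and Kd measurements on one scale by taking the negative base-10 logarithm of the molar concentration. Here is a minimal sketch of that conversion, assuming the input is already in nanomolar. The function name pchembl and the sample concentrations are hypothetical and are not part of the connector.

```python
import math


def pchembl(value_nm: float) -> float:
    """Hypothetical helper: -log10 of a concentration given in nM."""
    if value_nm <= 0:
        raise ValueError("concentration must be positive")
    # 1 nM = 1e-9 M, so -log10(x * 1e-9) equals 9 - log10(x)
    return 9 - math.log10(value_nm)


# Illustrative concentrations, not real measurements
for ic50_nm in (1, 100, 10_000):
    print(f"{ic50_nm} nM -> pChEMBL {pchembl(ic50_nm):.2f}")
# 1 nM -> pChEMBL 9.00
# 100 nM -> pChEMBL 7.00
# 10000 nM -> pChEMBL 5.00
```

A higher value means a more potent compound, and each unit is a tenfold difference, so a cutoff of 100 nM corresponds to a pChEMBL value of 7.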

On the provider side, the connector queries ChEMBL's RESTful API and SQL database, which contain standardized, manually curated data extracted from medicinal chemistry literature, clinical trial databases, and high-throughput screening campaigns. All bioactivity data includes confidence scores, data validity flags, and full provenance back to the original publications.
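Those quality fields let you discard weak measurements before drawing conclusions. This minimal sketch shows one possible filter. The field names (confidence_score, data_validity_comment, document_chembl_id), the cutoff of 8, the helper is_reliable, and the records themselves are assumptions for illustration; the connector's responses may be shaped differently.

```python
def is_reliable(record: dict, min_confidence: int = 8) -> bool:
    """Hypothetical filter; all field names are assumptions."""
    return (
        # Target assignment is confident enough (assumed 0 to 9 scale)
        record.get("confidence_score", 0) >= min_confidence
        # No validity flag was raised on the measurement
        and record.get("data_validity_comment") is None
        # The value can be traced back to a source document
        and bool(record.get("document_chembl_id"))
    )


# Made-up records, not real ChEMBL data
records = [
    {"id": 1, "confidence_score": 9, "data_validity_comment": None,
     "document_chembl_id": "DOC_A"},
    {"id": 2, "confidence_score": 4, "data_validity_comment": None,
     "document_chembl_id": "DOC_B"},
    {"id": 3, "confidence_score": 9, "data_validity_comment": "flagged",
     "document_chembl_id": "DOC_C"},
    {"id": 4, "confidence_score": 8, "data_validity_comment": None,
     "document_chembl_id": None},
]

kept = [r["id"] for r in records if is_reliable(r)]
print(kept)  # [1]
```

You can ask Claude for the same kind of filtering in plain language, for example by requesting only high-confidence measurements with no validity flags.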

Who should use the ChEMBL integration

  • Medicinal Chemists: Design and optimize lead compounds by analyzing structure-activity relationships (SAR), checking molecular properties against drug-likeness criteria, and identifying structural analogs with improved potency or selectivity.
  • Pharmacologists: Research drug mechanisms of action, identify polypharmacology risks, discover off-target effects, and validate therapeutic targets by examining bioactivity profiles across protein families.
  • Computational Biologists & Cheminformaticians: Build machine learning models for activity prediction, perform virtual screening campaigns, train QSAR models, and conduct large-scale data mining across chemical space.
  • Drug Discovery Scientists: Identify validated drug targets, find chemical starting points for hit-to-lead optimization, benchmark competitor compounds, and assess freedom to operate by analyzing approved drugs in a therapeutic area.
  • Academic Researchers: Investigate drug repurposing opportunities, study evolutionary relationships between drug targets, analyze clinical development success rates, and validate findings against established bioactivity data.
  • Pharmaceutical Project Teams: Conduct competitive intelligence on drug pipelines, analyze endpoints for clinical trial design, assess target tractability, and evaluate ADMET liabilities early in development.

Setting up the ChEMBL integration

For Organization Owners (Team and Enterprise)

  1. Navigate to Admin settings > Connectors
  2. Click “Browse connectors”
  3. Click “ChEMBL”
  4. Click “Add to your team”

For Individual Claude Users

  1. Navigate to Settings > Connectors
  2. Find “ChEMBL”
  3. Click “Connect”

Learn about finding and connecting tools in Claude.

For Claude Code Users

  1. Connect ChEMBL in Claude by following the steps above
  2. Sign in to Claude Code with the same Claude account (run /login to switch accounts), then restart Claude Code
  3. Run /mcp and check that the connector appears in the claude.ai section of the list (if it isn't shown, select “Show unused connectors” at the end of that section)

Learn about using connectors from Claude in Claude Code.

Example use cases

Target-Based Drug Discovery

  • Scenario: Identifying validated compounds for a therapeutic target of interest
  • Sample Prompts:

Find all approved kinase inhibitors that target EGFR with IC50 less than 100 nM

What compounds have been tested against the BCL2 protein? Show me the most potent ones with their bioactivity data

Search for GPCR agonists targeting the adenosine A2A receptor and show their mechanism of action
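A prompt such as the EGFR one combines an approval check, a potency cutoff, and a ranking. This minimal sketch spells out that logic on made-up records. The field names, the convention that max_phase 4 means approved, and the helper potent_approved are assumptions, not a description of how the connector or Claude performs the search.

```python
def potent_approved(records: list, cutoff_nm: float = 100.0) -> list:
    """Hypothetical helper: approved compounds under the cutoff, most potent first."""
    best = {}
    for r in records:
        if (
            r["max_phase"] == 4        # assumption: phase 4 means approved
            and r["type"] == "IC50"
            and r["units"] == "nM"
            and r["relation"] == "="   # skip bounds such as "> 50 nM"
            and r["value"] < cutoff_nm
        ):
            # Keep the lowest IC50 seen for each compound
            name = r["compound"]
            best[name] = min(r["value"], best.get(name, float("inf")))
    return sorted(best.items(), key=lambda item: item[1])


def row(compound, max_phase, relation, value):
    """Build a made-up IC50 record in nM (not real ChEMBL data)."""
    return {"compound": compound, "max_phase": max_phase, "type": "IC50",
            "units": "nM", "relation": relation, "value": value}


records = [
    row("compound_A", 4, "=", 12.0),
    row("compound_A", 4, "=", 40.0),
    row("compound_B", 4, "=", 3.5),
    row("compound_C", 2, "=", 1.0),    # potent but not approved
    row("compound_D", 4, ">", 50.0),   # lower bound, true value unknown
    row("compound_E", 4, "=", 250.0),  # above the cutoff
]

hits = potent_approved(records)
print(hits)  # [('compound_B', 3.5), ('compound_A', 12.0)]
```

Taking the lowest IC50 per compound is an optimistic choice; a median across assays is more conservative when measurements disagree.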

Compound Optimization & SAR Analysis

  • Scenario: Improving lead compound properties by studying structure-activity relationships
  • Sample Prompts:

Find structural analogs of imatinib with similarity > 85% and compare their target selectivity profiles

What are the ADMET properties of aspirin? Does it pass Lipinski's Rule of Five?

Show me compounds similar to this SMILES structure: CC(=O)Oc1ccccc1C(=O)O, and compare their bioactivity against cyclooxygenase
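These prompts rest on two simple calculations: a structural similarity score and a Rule of Five check. This minimal sketch assumes similarity is the Tanimoto coefficient over fingerprint bits, which the connector may or may not use. The bit sets and both helper names are hypothetical, and the aspirin logP is an approximate value.

```python
def tanimoto(a: set, b: set) -> float:
    """Hypothetical helper: shared bits divided by all bits set in either molecule."""
    union = a | b
    return len(a & b) / len(union) if union else 0.0


def ro5_violations(mw: float, logp: float, donors: int, acceptors: int) -> int:
    """Hypothetical helper: count how many Lipinski limits are exceeded."""
    return sum([mw > 500, logp > 5, donors > 5, acceptors > 10])


# Made-up fingerprints; real ones come from a cheminformatics toolkit
query = set(range(20))
candidates = {
    "analog_1": set(range(18)) | {40},      # 18 shared of 21 total
    "analog_2": set(range(10)) | {50, 51},  # 10 shared of 22 total
}
similar = [name for name, bits in candidates.items()
           if tanimoto(query, bits) > 0.85]
print(similar)  # ['analog_1']

# Aspirin (C9H8O4): one O-H donor, four oxygens as acceptors, approximate logP
aspirin_violations = ro5_violations(mw=180.16, logp=1.3, donors=1, acceptors=4)
print(aspirin_violations)  # 0
```

A compound is commonly said to pass the Rule of Five with no more than one violation. Similarity scores depend on the fingerprint type, so an 85% threshold is only comparable between searches that use the same one.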

Competitive Intelligence & Drug Repurposing

  • Scenario: Analyzing therapeutic landscapes and identifying repositioning opportunities
  • Sample Prompts:

What are all the approved drugs for treating hypertension? Show their mechanisms of action

Find the mechanism of action for pembrolizumab and identify all other compounds targeting the same protein

Search for approved oncology drugs that also show bioactivity against inflammatory disease targets
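The shared-target and repurposing prompts both come down to intersecting sets of targets. This minimal sketch uses a small hand-written drug-to-target table in place of connector output. The table layout, the short list of inflammatory targets, and both helper names are assumptions for illustration.

```python
# Hand-written, deliberately incomplete table (gene symbols of primary targets)
targets = {
    "pembrolizumab": {"PDCD1"},
    "nivolumab": {"PDCD1"},
    "atezolizumab": {"CD274"},
    "ruxolitinib": {"JAK1", "JAK2"},
}


def same_target(drug: str, table: dict) -> list:
    """Hypothetical helper: other drugs sharing at least one target with drug."""
    return sorted(other for other, t in table.items()
                  if other != drug and t & table[drug])


def target_overlap(table: dict, disease_targets: set) -> dict:
    """Hypothetical helper: map each drug to the disease targets it also hits."""
    return {drug: sorted(t & disease_targets)
            for drug, t in table.items() if t & disease_targets}


inflammatory = {"JAK1", "TNF"}  # assumed example set, not exhaustive

print(same_target("pembrolizumab", targets))  # ['nivolumab']
print(target_overlap(targets, inflammatory))  # {'ruxolitinib': ['JAK1']}
```

A target overlap only suggests a repositioning lead; check the underlying potency and assay quality with get_bioactivity before acting on it.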