Using the ClinicalTrials.gov Connector in Claude

Set up and use the ClinicalTrials.gov integration with Claude to search the NIH/NLM registry of 500,000+ clinical trials, analyze endpoints, and support research operations.

The ClinicalTrials.gov connector gives Claude access to the NIH/NLM registry of 500,000+ clinical studies so it can search trials, analyze endpoints, and support research operations. This article explains how to set up the integration and use it in clinical, regulatory, and patient-support workflows.

The ClinicalTrials.gov integration relies on Claude's ability to use remote connectors.

What this integration provides

The ClinicalTrials.gov connector gives Claude access to ClinicalTrials.gov API v2, the world's largest clinical trial registry managed by the National Library of Medicine (NLM) at the National Institutes of Health (NIH). With more than 1,200 studies, the database has grown to over 500,000 registered trials across 221 countries and territories, representing the most comprehensive source of clinical research information worldwide.

This connector provides six primary tools, each covering a different dimension of clinical trial data.

  • search_trials is the primary discovery tool, enabling users to find trials by condition (e.g., "diabetes", "lung cancer"), intervention (drug/treatment names), location (city, state, country), sponsor, recruitment status (RECRUITING, COMPLETED, etc.), and development phase (PHASE1-PHASE4), with support for Boolean operators and medical synonym expansion.
  • get_trial_details retrieves comprehensive protocol information for specific trials using their NCT identifier, returning full eligibility criteria (inclusion/exclusion), detailed study design and methodology, primary and secondary endpoints with measurement timeframes, all study locations with contact information, sponsor details, enrollment targets, and links to published results.
  • search_by_sponsor enables pharmaceutical pipeline analysis by finding all trials funded by specific companies or institutions (e.g., "Pfizer", "NIH", "Mayo Clinic"), supporting competitive intelligence and drug development tracking with filtering by condition and phase.
  • search_investigators identifies principal investigators and research sites conducting trials in specific therapeutic areas, returning investigator names, roles, institutional affiliations, facility locations, and associated trial information for site selection and investigator verification.
  • analyze_endpoints compares outcome measures across trials in two modes: single-trial analysis (returns all endpoints for one NCT ID) and aggregate analysis (identifies common endpoint patterns across multiple trials in a therapeutic area). It is useful for benchmarking protocol designs and learning which measures are standard in a disease area.
  • search_by_eligibility lets clinical research coordinators screen for trials by demographic criteria (age, sex) and by clinical criteria, using keyword searches in the inclusion/exclusion criteria text (e.g., "BRCA mutation", "HbA1c > 8%", "ECOG 0-1").
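
To make the filters above concrete, here is a minimal sketch of how search_trials and get_trial_details style requests could map onto API v2 URLs. It is not the connector's implementation. The base URL, the parameter names (query.cond, query.intr, query.locn, query.spons, filter.overallStatus, filter.advanced, pageSize), and the AREA[Phase] expression are assumptions based on the public API, and both helper functions are hypothetical.

```python
from urllib.parse import urlencode

# Assumption: base URL and parameter names follow the public API v2.
BASE_URL = "https://clinicaltrials.gov/api/v2/studies"


def build_search_url(condition=None, intervention=None, location=None,
                     sponsor=None, status=None, phase=None, page_size=20):
    """Hypothetical helper: build a search URL from optional filters."""
    params = {
        "query.cond": condition,
        "query.intr": intervention,
        "query.locn": location,
        "query.spons": sponsor,
        "filter.overallStatus": status,
        # Assumption: phase is filtered with an advanced search expression.
        "filter.advanced": f"AREA[Phase]{phase}" if phase else None,
        "pageSize": page_size,
    }
    # Drop filters the caller did not set.
    active = {key: value for key, value in params.items() if value is not None}
    return f"{BASE_URL}?{urlencode(active)}"


def build_details_url(nct_id):
    """Hypothetical helper: build the URL for one trial's full record."""
    return f"{BASE_URL}/{nct_id}"


print(build_search_url(condition="diabetes", location="Boston",
                       status="RECRUITING", phase="PHASE3"))
```

When you use the connector, Claude chooses the tool and its filters from your prompt, so you do not need to build these URLs yourself.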

On the provider side, the connector queries ClinicalTrials.gov's RESTful API v2, which accesses a PostgreSQL database updated daily with trial registration data submitted by study sponsors. All interventional trials of FDA-regulated products must be registered before enrollment begins (per FDAAA 801), and results must be submitted within one year of study completion. The database includes structured data fields for conditions (using MeSH terminology), interventions, locations, eligibility criteria, outcome measures, and study design parameters.
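
As a rough illustration of how a client might read those structured fields, the sketch below pages through search results and pulls a few values from each record. The base URL, the pagination keys (studies, nextPageToken, pageToken), and the field paths under protocolSection are assumptions based on the public API v2; the function names are hypothetical and do not describe the connector's own code.

```python
import json
from urllib.parse import urlencode
from urllib.request import urlopen

# Assumption: base URL and JSON field names follow the public API v2.
BASE_URL = "https://clinicaltrials.gov/api/v2/studies"


def fetch_json(url):
    """Hypothetical helper: download one URL and parse the JSON body."""
    with urlopen(url, timeout=30) as response:
        return json.load(response)


def iter_studies(params, fetch=fetch_json):
    """Hypothetical helper: yield every study, following page tokens."""
    params = dict(params)  # Copy so the caller's dict is not modified.
    while True:
        page = fetch(f"{BASE_URL}?{urlencode(params)}")
        yield from page.get("studies", [])
        token = page.get("nextPageToken")
        if not token:
            return  # No token means this was the last page.
        params["pageToken"] = token


def summarize(study):
    """Hypothetical helper: extract a few structured fields from a record."""
    protocol = study["protocolSection"]
    return {
        "nct_id": protocol["identificationModule"]["nctId"],
        # Optional modules may be missing, so default to empty lists.
        "conditions": protocol.get("conditionsModule", {}).get("conditions", []),
        "phases": protocol.get("designModule", {}).get("phases", []),
    }
```

Calling summarize on each item of iter_studies({"query.cond": "diabetes"}) would walk the full result set. Because iter_studies is a generator, it requests the next page only after the current one has been consumed.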

Who should use the ClinicalTrials.gov integration

  • Clinical Research Coordinators & Study Recruiters: Screen institutional patient populations for trial eligibility using demographic and clinical criteria, identify nearby recruiting studies for referral programs, verify detailed trial requirements and visit schedules, and coordinate with study sponsors to accelerate enrollment.
  • Pharmaceutical & Biotech Companies: Track competitor pipelines, analyze clinical development strategies across therapeutic areas, identify partnership opportunities with active research sites, and benchmark study designs and endpoints against industry standards.
  • Principal Investigators & Site Coordinators: Identify collaborating investigators at other institutions, see which sites are most active in specific disease areas, verify investigator qualifications and track records, and discover trials for potential site participation.
  • Protocol Writers & Clinical Operations Teams: Benchmark endpoint selection by analyzing outcome measures used in similar trials, design eligibility criteria based on prior study standards, identify common recruitment challenges in a therapeutic area, and estimate feasible enrollment timelines.
  • Regulatory Affairs Professionals: Track clinical development programs for regulatory submissions, verify trial registration compliance for FDA-regulated products, analyze phase progression rates and development timelines, and identify precedent trials for regulatory strategy.
  • Clinical Trial Recruiters & Research Navigators: Screen institutional patient populations for trial eligibility, identify appropriate trials for referral programs, coordinate with study sponsors for patient enrollment, and maintain databases of active trials at their healthcare system.
  • Medical Affairs & Health Economists: Analyze trial completion rates and time-to-results, identify gaps in clinical evidence for specific indications, track real-world evidence studies and post-marketing trials, and support payer value dossiers with clinical trial data.

Setting up the ClinicalTrials.gov integration

For Organization Owners (Team and Enterprise)

  1. Navigate to Admin settings > Connectors
  2. Click “Browse connectors”
  3. Click “ClinicalTrials.gov”
  4. Click “Add to your team”

For Individual Claude Users

  1. Navigate to Settings > Connectors
  2. Find “ClinicalTrials.gov”
  3. Click “Connect”

Learn about finding and connecting tools in Claude.

For Claude Code Users

  1. Connect ClinicalTrials.gov in Claude by following the steps above
  2. Sign in to Claude Code with the same Claude account (run /login to switch accounts), then restart Claude Code
  3. Run /mcp and check that the connector appears in the claude.ai section of the list (if it isn't shown, select Show unused connectors at the end of that section)

Learn about using connectors from Claude in Claude Code.

For technical details of the ClinicalTrials.gov integration, see the ClinicalTrials.gov MCP Server Documentation.

Example use cases

Clinical Trial Recruitment & Eligibility Screening

  • Scenario: Research coordinators and recruitment professionals identifying eligible trial candidates from their institutional patient populations
  • Sample Prompts:

Find recruiting Phase 3 diabetes trials with HbA1c eligibility criteria between 7% and 10% for our Boston research site

What breast cancer trials are accepting BRCA-positive candidates at academic medical centers in California?

Search for Alzheimer's trials with MMSE score requirements that match our memory clinic population

Identify pediatric leukemia trials recruiting at major children's hospitals for our referral network
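
Screening prompts like these combine structured filters (age, sex) with a keyword search of the criteria text. The following is a minimal sketch of that logic, assuming API v2 style eligibility fields (sex, minimumAge, maximumAge, eligibilityCriteria) and ages written as "18 Years". The function names and the sample record are hypothetical.

```python
# Approximate number of each age unit per year.
UNITS_PER_YEAR = {"year": 1, "month": 12, "week": 52, "day": 365,
                  "hour": 8760, "minute": 525600}


def age_in_years(text):
    """Convert an assumed format such as '18 Years' or '6 Months' to years."""
    value, unit = text.split()
    return float(value) / UNITS_PER_YEAR[unit.lower().rstrip("s")]


def passes_prescreen(eligibility, age, sex, keyword=None):
    """Hypothetical helper: check age, sex, and an optional keyword."""
    # Assumption: sex is one of ALL, FEMALE, or MALE.
    if eligibility.get("sex", "ALL") not in ("ALL", sex):
        return False
    # A missing bound is treated as no limit.
    if "minimumAge" in eligibility and age < age_in_years(eligibility["minimumAge"]):
        return False
    if "maximumAge" in eligibility and age > age_in_years(eligibility["maximumAge"]):
        return False
    if keyword is None:
        return True
    # Case-insensitive match anywhere in the criteria text.
    return keyword.lower() in eligibility.get("eligibilityCriteria", "").lower()


# Hypothetical record, not a real trial.
sample = {
    "sex": "ALL",
    "minimumAge": "18 Years",
    "maximumAge": "75 Years",
    "eligibilityCriteria": "Inclusion Criteria: HbA1c between 7% and 10%",
}
print(passes_prescreen(sample, age=54, sex="FEMALE", keyword="hba1c"))  # True
print(passes_prescreen(sample, age=16, sex="MALE"))  # False
```

A plain keyword match cannot tell whether a term appears under inclusion or exclusion, so treat matches as a shortlist and confirm them against the full criteria returned by get_trial_details.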

Competitive Intelligence & Pipeline Analysis

  • Scenario: Analyzing pharmaceutical company development programs and therapeutic landscapes
  • Sample Prompts:

What Phase 3 oncology trials is Pfizer currently running? Show their cancer pipeline

Find all GLP-1 agonist trials for obesity. Who are the main sponsors and what endpoints are they measuring?

Show me Moderna's active clinical trials and their development phases

What companies are developing drugs for Parkinson's disease? Analyze their trial endpoints
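
A pipeline view like the ones these prompts ask for amounts to grouping trials by sponsor and phase. This is a minimal sketch of that grouping, assuming API v2 style fields (leadSponsor.name and designModule.phases). The helper functions, the NOT_LISTED label, and the sample sponsors are hypothetical.

```python
from collections import Counter, defaultdict


def pipeline_by_sponsor(studies):
    """Hypothetical helper: count trials per lead sponsor and phase."""
    pipeline = defaultdict(Counter)
    for study in studies:
        protocol = study["protocolSection"]
        # Assumption: field paths follow the public API v2.
        sponsor = protocol["sponsorCollaboratorsModule"]["leadSponsor"]["name"]
        phases = protocol.get("designModule", {}).get("phases", [])
        # Join combined phases so each trial is counted exactly once.
        label = "/".join(phases) or "NOT_LISTED"
        pipeline[sponsor][label] += 1
    return pipeline


def make_study(sponsor, phases):
    """Build a hypothetical record for illustration only."""
    return {"protocolSection": {
        "sponsorCollaboratorsModule": {"leadSponsor": {"name": sponsor}},
        "designModule": {"phases": phases},
    }}


studies = [
    make_study("Sponsor A", ["PHASE3"]),
    make_study("Sponsor A", ["PHASE2", "PHASE3"]),
    make_study("Sponsor A", ["PHASE3"]),
    make_study("Sponsor B", []),
]
print(dict(pipeline_by_sponsor(studies)["Sponsor A"]))
# {'PHASE3': 2, 'PHASE2/PHASE3': 1}
```

Grouping on the lead sponsor alone leaves out trials where a company is only a collaborator, so say in your prompt whether those should count.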

Systematic Protocol Design & Endpoint Benchmarking

  • Scenario: Designing new trial protocols based on industry standards and precedent studies
  • Sample Prompts:

What are the most common primary endpoints used in Phase 3 diabetes trials?

Analyze endpoints for completed heart failure trials. What timeframes do they use?

Find principal investigators at academic medical centers conducting immunotherapy trials

What eligibility criteria do Phase 2 NASH trials typically use? Show me HbA1c cutoffs
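
One simple way to picture aggregate endpoint analysis is to count how many trials use each primary measure and collect the timeframes attached to it. The sketch below does that with exact matching on normalized text, which is a simplification rather than the method analyze_endpoints uses. The field names (outcomesModule, primaryOutcomes, measure, timeFrame) are assumptions based on the public API v2, and the helpers and sample records are hypothetical.

```python
from collections import Counter, defaultdict


def normalize(measure):
    """Lowercase and collapse whitespace so trivial variants match."""
    return " ".join(measure.lower().split())


def aggregate_primary_endpoints(studies):
    """Hypothetical helper: return trial counts and timeframes per measure."""
    counts = Counter()
    timeframes = defaultdict(set)
    for study in studies:
        # Assumption: field paths follow the public API v2.
        module = study["protocolSection"].get("outcomesModule", {})
        outcomes = module.get("primaryOutcomes", [])
        # A set ensures each measure counts at most once per trial.
        counts.update({normalize(o["measure"]) for o in outcomes})
        for outcome in outcomes:
            if "timeFrame" in outcome:
                timeframes[normalize(outcome["measure"])].add(outcome["timeFrame"])
    return counts, timeframes


def make_study(measure, time_frame):
    """Build a hypothetical record for illustration only."""
    outcome = {"measure": measure, "timeFrame": time_frame}
    return {"protocolSection": {"outcomesModule": {"primaryOutcomes": [outcome]}}}


studies = [
    make_study("Change in HbA1c", "Week 26"),
    make_study("change in  HbA1c", "Week 52"),
    make_study("Body weight change", "Week 26"),
]
counts, timeframes = aggregate_primary_endpoints(studies)
print(counts.most_common(1))  # [('change in hba1c', 2)]
print(sorted(timeframes["change in hba1c"]))  # ['Week 26', 'Week 52']
```

Outcome measures are free text, so exact matching undercounts endpoints that different sponsors word differently (for example, "HbA1c change" versus "Change in HbA1c").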

To learn more, see How to use the Clinical Trial Protocol skill with Claude.