Using the CMS Coverage Connector in Claude

Set up and use the CMS Coverage integration with Claude to search Medicare Part B coverage policies, NCDs, LCDs, and billing articles instantly.

15 min · Claude

The CMS Coverage connector gives Claude access to the CMS Medicare Coverage Database, so Claude can search and retrieve National Coverage Determinations (NCDs), Local Coverage Determinations (LCDs), billing articles, and coverage policy updates for Medicare Part B services. This article explains how to set up the integration and use it to search those policies.

The CMS Coverage integration relies on Claude's ability to use remote connectors.

This server may return data governed by third-party license agreements, including those available here. By connecting to this server, you understand and agree to abide by any applicable agreements.

What this integration provides

This integration connects to the CMS Coverage API v1, which provides access to the Medicare Coverage Database maintained by the Centers for Medicare & Medicaid Services (CMS). With it, you can search, retrieve, and monitor the Medicare Part B coverage policies that determine whether, and under what circumstances, Medicare pays for medical services, procedures, durable medical equipment (DME), laboratory tests, and injectable drugs administered in medical settings across the United States. The connector covers Part B only. It does not include Medicare Part D prescription drug formularies or Part A inpatient hospital coverage.

The connector provides multiple tool categories for different coverage research needs:

  • National coverage tools include:
    • search_ncds for finding official nationwide coverage policies,
    • search_nca_cals for tracking coverage analyses and letters
    • search_medcac_meetings for advisory committee discussions
    • search_technology_assessments for clinical evidence reviews.
  • Local coverage tools include:
    • search_lcds for regional coverage policies issued by Medicare Administrative Contractors (MACs)
    • search_proposed_lcds for pending policy changes
    • search_articles for detailed billing and coding guidance, including CPT/HCPCS codes and ICD-10 requirements
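
Claude chooses among these tools based on your prompt, but the split can be pictured as a lookup on two questions: is the policy national or local, and what kind of document do you need? The minimal sketch below uses the tool names listed above; the scope and topic labels and the pick_search_tool helper are hypothetical and are not part of the connector.

```python
# Tool names come from the connector's list; the (scope, topic) labels
# are hypothetical shorthand used only in this sketch.
SEARCH_TOOLS = {
    ("national", "policy"): "search_ncds",
    ("national", "analysis"): "search_nca_cals",
    ("national", "meeting"): "search_medcac_meetings",
    ("national", "evidence"): "search_technology_assessments",
    ("local", "policy"): "search_lcds",
    ("local", "proposed"): "search_proposed_lcds",
    ("local", "billing"): "search_articles",
}


def pick_search_tool(scope: str, topic: str) -> str:
    """Hypothetical helper: return the search tool for a scope and topic."""
    try:
        return SEARCH_TOOLS[(scope, topic)]
    except KeyError:
        raise ValueError(f"no search tool for {scope}/{topic}") from None


print(pick_search_tool("local", "billing"))  # search_articles
```

Naming the scope and document type in your prompt (for example, "the billing article" rather than "the policy") points toward the same distinction.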

Detail retrieval tools such as get_ncd, get_nca, and get_cal fetch complete policy documents, including coverage criteria, indications, limitations, effective dates, and documentation requirements. Helper tools include get_contractors for identifying MACs by region, whats_new_national and whats_new_local for monitoring recent policy changes, and sad_exclusion_list for checking self-administered drug (SAD) exclusions.

Behind the scenes, the connector reads structured data from the CMS Medicare Coverage Database API, retrieving policy documents, contractor information, billing codes, medical necessity criteria, and revision histories directly from CMS's official repository. Data returned from these APIs may be governed by third-party license agreements, including those available here.
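
Revision histories matter because the version of a policy in effect on the date of service may not be the latest one. The minimal sketch below shows one way to select that version; the Revision fields, the inclusive end date, and the sample dates are assumptions for illustration, not the API's schema.

```python
from dataclasses import dataclass
from datetime import date
from typing import Optional


@dataclass(frozen=True)
class Revision:
    """Hypothetical record for one version of a policy document."""
    version: int
    effective: date
    ends: Optional[date] = None  # assumed inclusive; None means still active


def revision_in_effect(history: list, service_date: date) -> Optional[Revision]:
    """Return the most recent revision whose date range covers service_date."""
    active = [
        r for r in history
        if r.effective <= service_date and (r.ends is None or service_date <= r.ends)
    ]
    return max(active, key=lambda r: r.effective, default=None)


# Placeholder dates, not a real policy history.
history = [
    Revision(1, date(2023, 1, 1), date(2023, 12, 31)),
    Revision(2, date(2024, 1, 1)),
]
print(revision_in_effect(history, date(2023, 6, 15)).version)  # 1
```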

Who should use the CMS Coverage integration

  • Healthcare Providers & Physicians: Verify coverage for procedures, understand medical necessity requirements, and ensure compliance with Medicare billing policies before providing services
  • Medical Coders & Billers: Access detailed billing articles with CPT/HCPCS codes, ICD-10 diagnosis codes, modifiers, and documentation requirements for accurate claims submission
  • Healthcare Compliance Officers: Monitor policy changes, track coverage updates, and ensure organizational adherence to Medicare coverage guidelines
  • Prior Authorization Specialists: Research coverage criteria, medical necessity requirements, and documentation standards for authorization requests
  • Durable Medical Equipment (DME) Suppliers: Look up LCDs by geographic region for equipment such as wheelchairs, oxygen systems, and CPAP devices
  • Healthcare Policy Researchers: Analyze coverage trends, compare regional LCD variations, and track national coverage decision-making processes
  • Medical Affairs & Market Access Teams: Research coverage landscapes for medical devices, procedures, and treatments to inform commercialization strategies
  • Clinical Trial Investigators: Verify Medicare coverage status for procedures and services used in clinical research protocols

Setting up the CMS Coverage integration

For Organization Owners (Team and Enterprise)

  1. Navigate to Admin settings > Connectors
  2. Click “Browse connectors”
  3. Click “CMS Coverage”
  4. Click “Add to your team”

For Individual Claude Users

  1. Navigate to Settings > Connectors
  2. Find “CMS Coverage”
  3. Click “Connect”

Learn about finding and connecting tools in Claude.

For Claude Code Users

  1. Run /plugin marketplace add anthropics/healthcare
  2. Run /plugin install cms-coverage@healthcare
  3. Restart Claude Code
  4. Run /mcp to verify that the server is connected
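
The first two steps register a marketplace and enable one plugin from it. If you want to record that choice for a project, a sketch of the equivalent settings follows. The repository and plugin names come from the steps above; the extraKnownMarketplaces and enabledPlugins keys and the .claude/settings.json location are assumptions to confirm against the Claude Code settings documentation.

```python
import json

REPO = "anthropics/healthcare"      # from step 1
PLUGIN = "cms-coverage@healthcare"  # from step 2, in plugin@marketplace form

# The text after "@" names the marketplace the plugin comes from.
marketplace = PLUGIN.split("@", 1)[1]

# Assumption: these keys match the Claude Code settings schema.
settings = {
    "extraKnownMarketplaces": {
        marketplace: {"source": {"source": "github", "repo": REPO}},
    },
    "enabledPlugins": {PLUGIN: True},
}

# Print the JSON for review instead of overwriting an existing settings file.
print(json.dumps(settings, indent=2))
```

After merging the output into your settings, restart Claude Code and check /mcp as in steps 3 and 4.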

Example use cases

Pre-Service Coverage Verification

  • Healthcare providers need to verify Medicare coverage before performing procedures or prescribing equipment, both to avoid claim denials and to ensure patients understand their coverage.
  • Sample Prompts:

Does Medicare cover continuous glucose monitoring for type 2 diabetes patients?

What are the medical necessity criteria for home oxygen therapy in California?

Find the LCD for power wheelchairs in my region and tell me what documentation is required.

Is sacral nerve stimulation covered by Medicare for urinary incontinence?
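
Prompts like these often need both levels of policy: NCDs apply nationwide, while LCDs depend on which MAC serves the region. One plausible sequence of lookups is sketched below. The tool names are the connector's; the call_tool function and the stubbed results are hypothetical placeholders, and Claude may order its calls differently.

```python
from typing import Callable


def gather_policies(call_tool: Callable[..., list],
                    service: str, state: str) -> dict:
    """Collect national policies, then local policies for the state's MACs."""
    ncds = call_tool("search_ncds", service)
    lcds = []
    for mac in call_tool("get_contractors", state):
        lcds.extend(call_tool("search_lcds", service, mac))
    return {"ncds": ncds, "lcds": lcds}


def fake_call_tool(name: str, *values: str) -> list:
    """Hypothetical stub that returns placeholder values, not CMS data."""
    if name == "search_ncds":
        return ["NCD-PLACEHOLDER"]
    if name == "get_contractors":
        return ["MAC-1", "MAC-2"]
    return [f"LCD-from-{values[1]}"]


result = gather_policies(fake_call_tool, "home oxygen therapy", "CA")
print(result["lcds"])  # ['LCD-from-MAC-1', 'LCD-from-MAC-2']
```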

Billing & Coding Compliance

  • Medical coders and billers need specific HCPCS codes, ICD-10 diagnosis codes, and billing requirements to submit clean claims and avoid denials.
  • Sample Prompts:

What are the covered ICD-10 codes for diabetes self-management training?

Find the billing article for home oxygen equipment and show me the required HCPCS codes.

What modifiers are required for billing wheelchair accessories in Texas?

Show me the documentation requirements for billing cardiac rehabilitation services.
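
Once you have the codes from a billing article, a pre-submission check comes down to set comparisons. This is a simplified sketch, assuming one covered diagnosis is enough and every listed modifier is required; real articles can pair codes in more specific ways. The field names and all codes are hypothetical placeholders, not actual CPT/HCPCS or ICD-10 values.

```python
def check_claim_line(claim: dict, article: dict) -> list:
    """Hypothetical helper: list mismatches between a claim line and an article."""
    problems = []
    if claim["procedure"] not in article["procedures"]:
        problems.append("procedure code not listed in article")
    # Assumption: at least one covered diagnosis satisfies the article.
    if not set(claim["diagnoses"]) & article["covered_diagnoses"]:
        problems.append("no covered diagnosis")
    # Assumption: every modifier the article lists must appear on the claim.
    for modifier in sorted(article["required_modifiers"] - set(claim["modifiers"])):
        problems.append(f"missing modifier {modifier}")
    return problems


# Placeholder codes only.
article = {
    "procedures": {"PROC-1", "PROC-2"},
    "covered_diagnoses": {"DX-A", "DX-B"},
    "required_modifiers": {"MOD-X"},
}
claim = {"procedure": "PROC-1", "diagnoses": ["DX-B"], "modifiers": []}

print(check_claim_line(claim, article))  # ['missing modifier MOD-X']
```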

Policy Monitoring & Updates

  • Compliance officers and healthcare administrators need to stay current with coverage policy changes that affect their practice or organization.
  • Sample Prompts:

What Medicare coverage policies have changed in the last 30 days?

Show me recent LCD updates for my Medicare contractor.

Have there been any new NCDs published for cardiovascular procedures this quarter?

Are there any proposed LCDs for laboratory testing that I should review?
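
"The last 30 days" and "this quarter" are different windows and can return different updates. The minimal sketch below applies both to a list of changes such as whats_new_national or whats_new_local might report. The record fields, titles, and dates are hypothetical, and calendar quarters are assumed.

```python
from datetime import date, timedelta


def quarter_start(day: date) -> date:
    """Return the first day of the calendar quarter containing day."""
    return date(day.year, 3 * ((day.month - 1) // 3) + 1, 1)


def updated_since(updates: list, cutoff: date) -> list:
    """Return titles of updates dated on or after cutoff."""
    return [u["title"] for u in updates if u["updated"] >= cutoff]


# Placeholder records with assumed field names, not real CMS updates.
updates = [
    {"title": "Policy A", "updated": date(2025, 5, 10)},
    {"title": "Policy B", "updated": date(2025, 4, 5)},
    {"title": "Policy C", "updated": date(2025, 2, 14)},
]
today = date(2025, 5, 20)  # fixed so the example is repeatable

print(updated_since(updates, today - timedelta(days=30)))  # ['Policy A']
print(updated_since(updates, quarter_start(today)))  # ['Policy A', 'Policy B']
```

Stating explicit dates in your prompt removes this ambiguity, especially if your organization uses a fiscal quarter.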