Using the Function Connector in Claude

Set up and use the Function integration with Claude to securely view lab test results, ask health questions, and get nutrition plans.

10 min · Claude

The Function integration allows Function members to securely view their lab test results, ask health questions, and get nutrition plans. This article explains how to set up and use the Function integration with Claude.

The Function integration relies on Claude's support for remote connectors.
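
You don't need to write any code to use the integration. For readers curious about what a remote connector request can look like, here is a minimal sketch using the Model Context Protocol (MCP), which exchanges JSON-RPC 2.0 messages such as `tools/call`. The helper `build_tool_call` is the sketch's own, and the tool name `your_tool` and the `your_argument` argument are placeholders that are not taken from Function's MCP server.

```python
import json


def build_tool_call(request_id: int, tool: str, arguments: dict) -> str:
    """Example helper: serialize an MCP-style tools/call request."""
    message = {
        "jsonrpc": "2.0",        # JSON-RPC protocol version
        "id": request_id,        # lets the client match the response
        "method": "tools/call",  # asks the server to run one tool
        "params": {"name": tool, "arguments": arguments},
    }
    return json.dumps(message)


# The tool name and argument below are placeholders.
request = build_tool_call(1, "your_tool", {"your_argument": "value"})
print(request)
```

The sketch only builds the message. A real client would also handle sign-in and send the request to the server.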

What this integration provides

Function members can securely see a summary of their lab results, ask health questions, and access their nutrition plans. Function includes 160+ lab tests per year to monitor 1,000+ diseases, help uncover possible causes of unexplained symptoms, and create a roadmap for feeling your best. The tests cover your heart, hormones, thyroid, liver, kidneys, toxins, nutrients, inflammation, autoimmunity, immunity, and more.

With this connector, you can:

  • See an at-a-glance summary of your lab results by category
  • Understand which health areas may need more attention
  • Get nutrition plans informed by your lab results

Who should use the Function integration

The integration is for Function members who want to ask health questions in Claude. The Function Health connector is available to Claude Pro, Max, and Ultra users in the United States.

For more details on accessing the integration, see Function Health's MCP Server Documentation.

Setting up the Function integration

For individual Claude users

  1. From Claude.ai or the Claude Desktop app, navigate to Settings > Connectors (note: initial connector setup cannot be completed from the Claude Mobile app)
  2. Find "Function Health"
  3. Click "Connect"
  4. Follow the instructions to log in with your Function credentials

Learn about finding and connecting tools in Claude.

For technical details of the Function integration, see the Function MCP Server Documentation.

Example use cases

Get a health summary:

Summarize my overall Function lab results.

Decide where to focus:

Which health categories are most out of range in my labs?

Review nutrition plans:

Show me my nutrition plan.

Get answers to health questions:

How's my heart health?

Track progress over time:

How have my lab results changed since my last Function test?

How does Claude protect my data privacy and safety?

Your health information is personal. That's why privacy and user empowerment are at the core of how we've built Claude to work with integrations like Function.

Connected only with your consent

Claude connects to Function only when you explicitly choose to enable the integration. Anthropic's Consumer Health Data Privacy Policy describes exactly how we collect, use, and protect your information, so you always know what to expect. We also protect sensitive health data from being shared inadvertently with other connectors: in conversations where Function data is being discussed, you must consent to each integration.
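
These two consent rules can be pictured as a simple check. The following is a minimal sketch for illustration, not Claude's actual implementation. The `Conversation` class, its fields, and the "Calendar" connector are hypothetical, and the sketch assumes that enabling Function is itself the consent to use Function.

```python
from dataclasses import dataclass, field


@dataclass
class Conversation:
    """Hypothetical model of consent state for a single conversation."""

    enabled: set[str] = field(default_factory=set)    # connectors you turned on
    consented: set[str] = field(default_factory=set)  # approvals in this chat
    has_function_data: bool = False

    def may_use(self, connector: str) -> bool:
        # Rule 1: a connector you never enabled is never used.
        if connector not in self.enabled:
            return False
        # Assumption: enabling Function counts as consent to use Function.
        if connector == "Function" or not self.has_function_data:
            return True
        # Rule 2: once Function data is discussed, each other connector
        # needs its own consent.
        return connector in self.consented


# "Calendar" is a hypothetical second connector.
chat = Conversation(enabled={"Function", "Calendar"}, has_function_data=True)
before = chat.may_use("Calendar")  # False: no consent given yet
chat.consented.add("Calendar")
after = chat.may_use("Calendar")   # True: consent was given
print(before, after)
```

Tracking consent per connector means that approving one integration does not approve any other.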

Minimal data, maximum relevance

When you ask a health-related question, Claude pulls only the data it needs to answer that specific question. Your full health record isn't accessed unless it's relevant to what you're asking.
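
As a rough illustration of this idea, the sketch below requests only the categories that a question names. It is not how Claude decides what is relevant: simple keyword matching stands in for that judgment, and `fetch_relevant` and `fake_fetch` are hypothetical helpers that return placeholder text rather than real lab data.

```python
import re
from typing import Callable

# A few of the categories that Function tests.
CATEGORIES = ["heart", "hormones", "thyroid", "liver", "kidneys"]


def fetch_relevant(question: str, fetch: Callable[[str], str]) -> dict[str, str]:
    """Hypothetical helper: call fetch only for categories the question names."""
    # Assumption: keyword matching stands in for real relevance judgment.
    words = set(re.findall(r"[a-z]+", question.lower()))
    return {name: fetch(name) for name in CATEGORIES if name in words}


accessed: list[str] = []


def fake_fetch(category: str) -> str:
    """Hypothetical data source that records which categories were read."""
    accessed.append(category)
    return f"<{category} summary>"


results = fetch_relevant("How's my heart health?", fake_fetch)
print(accessed)  # ['heart']
```

Filtering before fetching, rather than fetching everything and discarding the rest, means the unrelated categories are never read.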

Your conversations stay private

Chats that use the Function integration are not used to train our models. We've designed our memory feature so that Claude does not use sensitive health data in future conversations, although it still keeps your areas of concern in mind to inform them.

Empowering you, not replacing your doctor

Claude is designed to help you better understand and take ownership of your healthcare journey, not to provide medical advice, diagnoses, or treatment recommendations. Always consult your physician for medical decisions.