Using the HealthEx Connector in Claude

15 min · Claude

HealthEx connects Claude to your personal health records from all your care providers. This article explains how to set up and use the HealthEx integration with Claude to understand and manage your health data.

The HealthEx integration relies on Claude's ability to use remote connectors.

For more details about this integration, see HealthEx’s Connector Support Guide.

What this integration provides

HealthEx connects Claude to your health records, securely pulling data from all your care providers into one place. Ask Claude to summarize your health, explain lab results, help you prepare for your next doctor's visit, and guide your daily routine. Setup takes minutes: verify your identity with biometrics and a government ID so that only you can access your health data, then connect your healthcare portal logins. HealthEx is currently free. It is a Patient-First Privacy platform that follows the HIPAA Privacy Rule and is SOC 2 compliant.

Who should use the HealthEx integration

The HealthEx connector is for patients, including:

  • Individuals managing chronic conditions (diabetes, heart disease, autoimmune illness, etc.)
  • Individuals coordinating care across multiple providers or systems
  • Individuals preparing for procedures, follow-ups, or second opinions
  • Health-literate individuals wanting clearer explanations of labs, imaging, and notes
  • Biohackers or proactive wellness users seeking deeper insight into their history
  • People navigating new diagnoses or confusing medical documentation
  • Anyone looking to better manage their health and take control of their health journey

Who can access the HealthEx integration

The HealthEx connector is available to Claude Pro, Max, and Ultra users in the United States at no additional charge. You complete CLEAR-powered identity verification and provide explicit, revocable consent before any clinical records are retrieved. HealthEx uses CLEAR to verify your identity but doesn't share biometric data or ID information with Claude.

Key requirements across all HealthEx connector users:

  • CLEAR-verified identity is required before any record retrieval.
  • Explicit, task-scoped consent governs all data access.
  • You can view, limit, or revoke permissions at any time.
  • HealthEx applies a privacy-first, minimum-necessary access model, with data retrieved only when requested.
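
These four requirements amount to a single check that must pass before any retrieval. The following is a minimal sketch of that logic, not HealthEx's implementation: the names Account, grant, revoke, and can_retrieve, along with the task label, are hypothetical and exist only to show how the rules combine.

```python
from dataclasses import dataclass, field


# Hypothetical model for illustration only; not a HealthEx or Claude API.
@dataclass
class Account:
    identity_verified: bool = False  # True once CLEAR verification succeeds
    consented_tasks: set = field(default_factory=set)  # consent is per task

    def grant(self, task):
        self.consented_tasks.add(task)

    def revoke(self, task):
        # discard() does nothing if the task was never granted
        self.consented_tasks.discard(task)


def can_retrieve(account, task, requested):
    """Allow retrieval only if identity, consent, and a request all line up."""
    return account.identity_verified and task in account.consented_tasks and requested


account = Account(identity_verified=True)
account.grant("explain_labs")  # hypothetical task label
print(can_retrieve(account, "explain_labs", requested=True))  # True
account.revoke("explain_labs")
print(can_retrieve(account, "explain_labs", requested=True))  # False
```

Because every condition is required, revoking consent for a task blocks retrieval on the next check even though your identity is still verified.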

For more details on accessing the integration, see HealthEx’s Connector Support Guide.

Example use cases

The HealthEx connector helps people understand, organize, and act on their own health through clear, personalized insights grounded in their real medical history.

Get an overview:

Show me a summary of my health records.

Learn about your health:

Help me understand my most recent lab results.

Plan your care:

What questions should I ask my doctor at my next visit?

Guide your daily routine:

What types of exercise would be best for me?

Setting up the HealthEx integration in Claude

For Individual Claude Users

  1. From Claude.ai or the Claude Desktop App, navigate to Settings > Connectors (Note: initial connector setup cannot be completed from the Claude Mobile app)
  2. Find “HealthEx”
  3. Click “Connect”
  4. Choose whether to grant permission for Claude to access HealthEx
  5. Follow HealthEx’s instructions to complete CLEAR-powered identity verification and provide explicit, revocable consent; no clinical records are retrieved until you do (see How to securely connect to your HealthEx account for more details)

Learn about finding and connecting tools in Claude.

For technical details of the HealthEx integration, see HealthEx’s MCP Server Documentation.

How to securely connect to your HealthEx account

Setup can take a few minutes. You will need a phone, a valid US government ID, and the logins for your health portals.

  1. Click Get Started
  2. Begin identity verification by clicking Verify with CLEAR
    1. You will typically need to enter a phone number and email address, take a selfie, and photograph the front and back of your valid US government ID.
    2. CLEAR will move you from the desktop to your phone via a text code or QR code. Once you are done, you will automatically return to the HealthEx Connector on the desktop.
  3. Next, you will be asked to consent to accessing and connecting your health records
    1. You will authorize HealthEx to access your records on your behalf for up to 1 year. You can withdraw your consent at any time.
    2. You will authorize Claude to connect to your data for up to 1 year in any conversation that accesses the HealthEx MCP server. You can disconnect the HealthEx Connector, withdraw consent, or both at any time.
  4. Next, you will review and log in to health systems where records were automatically found
    1. You can log in to your health portals one by one.
    2. If you do not have a specific login available or do not want to include a set of records, you can choose Skip Records from this Provider.
    3. When you log in to each portal, you will be asked to consent to your provider giving HealthEx access. This is expected.
      1. For Epic sites, data sets are checked by default, and you can uncheck any items you do not want to include. You will then need to select a duration; any timeframe is fine.
  5. Next, you can choose Add a Provider to build a complete set of your health records
    1. Search for a clinic or health system where you have received care. The ones closest to you appear at the top of the search results.
    2. Select one and log in. Repeat this for each provider you add.
    3. Add as many providers as you need to complete your list.
  6. Next, you will review your complete list and click Access Records
    1. In the background, HealthEx retrieves your records and prepares them for use in Claude. This can take 10 to 30 minutes, depending on the types and size of the records.
  7. Lastly, click Finish and Return to Claude
    1. Your part is done. We will email you as soon as your records are connected to Claude so you can begin your first conversation.

How does Claude protect my data privacy and safety?

Your health information is personal. That's why we put privacy and user empowerment at the core of how Claude works with integrations like HealthEx.

Connected only with your consent

Claude connects to HealthEx only when you explicitly choose to enable the integration. Anthropic’s Consumer Health Data Privacy Policy describes exactly how we collect, use, and protect your information, so you always know what to expect. To keep sensitive health data from being shared inadvertently with other connectors, we also require your consent for each integration in conversations where HealthEx data is being discussed.
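
The rule for other connectors can be sketched as a simple check. This is a simplified illustration, not how Claude implements it: Conversation, may_use_other_connector, and the connector name "calendar" are hypothetical.

```python
from dataclasses import dataclass


# Hypothetical model for illustration only; not Claude's implementation.
@dataclass
class Conversation:
    has_healthex_data: bool = False


def may_use_other_connector(conversation, connector, approved_connectors):
    """Decide whether a connector other than HealthEx may be used here."""
    if not conversation.has_healthex_data:
        return True  # this extra health-data check does not apply
    # Health data is present, so the connector needs its own consent.
    return connector in approved_connectors


chat = Conversation(has_healthex_data=True)
approved = set()
print(may_use_other_connector(chat, "calendar", approved))  # False
approved.add("calendar")                                    # you consent to this one
print(may_use_other_connector(chat, "calendar", approved))  # True
```

Approving one connector leaves every other connector blocked until you consent to it as well.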

Minimal data, maximum relevance

When you ask a health-related question, Claude pulls only the data it needs to answer that specific question. Your full health record isn't accessed unless it's relevant to what you're asking.
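
As a rough illustration of fetching only what a question needs, the sketch below maps a question to record categories and requests just those. The keyword lookup is a stand-in chosen for simplicity, not how Claude decides relevance, and the category names, categories_for, fetch_needed, and fake_fetch are all hypothetical.

```python
import re

# Hypothetical keyword-to-category map; a stand-in for real relevance logic.
KEYWORDS = {
    "lab": "labs",
    "labs": "labs",
    "medication": "medications",
    "medications": "medications",
    "imaging": "imaging",
}


def categories_for(question):
    """Return the record categories mentioned in the question."""
    words = re.findall(r"[a-z]+", question.lower())
    return {KEYWORDS[word] for word in words if word in KEYWORDS}


def fetch_needed(question, fetch):
    """Call fetch once per relevant category and skip all the others."""
    return {category: fetch(category) for category in sorted(categories_for(question))}


requested = []  # logs which categories were actually fetched


def fake_fetch(category):
    # Hypothetical placeholder for a real record lookup.
    requested.append(category)
    return f"<{category} records>"


fetch_needed("Help me understand my most recent lab results.", fake_fetch)
print(requested)  # ['labs']
```

For the lab-results question, only lab records are requested; medications and imaging are never touched.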

Your conversations stay private

Chats that use the HealthEx integration are never used to train our models. We’ve designed our memory feature so that Claude does not carry sensitive health data into future conversations, while still keeping your areas of concern in mind.

Empowering you, not replacing your doctor

Claude is designed to help you better understand and take ownership of your healthcare journey, not to provide medical advice, diagnoses, or treatment recommendations. Always consult your physician for medical decisions.