Using the ICD-10 Connector in Claude

The ICD-10 connector gives Claude access to ICD-10-CM diagnosis codes and ICD-10-PCS procedure codes (2026 edition). Healthcare organizations can use it to search, validate, and explore the code hierarchies required for HIPAA-compliant billing and clinical documentation. This article explains how to set up the integration and use it in medical coding and billing compliance workflows.

The ICD-10 integration relies on Claude's support for remote connectors.

What this integration provides

This integration provides access to the 2026 International Classification of Diseases, 10th Revision code sets used in the United States healthcare system. ICD-10 is based on the World Health Organization (WHO) classification system, with ICD-10-CM (Clinical Modification) authorized by WHO and developed by the CDC's National Center for Health Statistics (NCHS) for diagnosis coding, and ICD-10-PCS (Procedure Coding System) developed by CMS for inpatient procedure coding. Both code sets are HIPAA-mandated standards that became effective October 1, 2015, and are updated annually. The FY 2026 release includes over 550 diagnosis code changes (487 additions, 28 deletions, 38 revisions) and became effective October 1, 2025, for patient encounters and discharges through September 30, 2026.
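
Because each release runs from October 1 through September 30, the calendar year of an encounter does not tell you which code set applies. A minimal sketch of that date rule follows. The function names are hypothetical, and it assumes every fiscal year follows the same October 1 boundary as FY 2026.

```python
from datetime import date


def fiscal_year(encounter_date: date) -> int:
    """Hypothetical helper: map an encounter or discharge date to its fiscal year."""
    # Assumption: a new fiscal year starts every October 1 and is named
    # for the calendar year in which it ends.
    if encounter_date.month >= 10:
        return encounter_date.year + 1
    return encounter_date.year


def covered_by_2026_edition(encounter_date: date) -> bool:
    """Hypothetical helper: True when the date falls in the FY 2026 window."""
    return fiscal_year(encounter_date) == 2026


print(fiscal_year(date(2025, 9, 30)))  # 2025
print(fiscal_year(date(2025, 10, 1)))  # 2026
print(fiscal_year(date(2026, 9, 30)))  # 2026
```

An encounter dated September 30, 2025 falls outside the window, so a retrospective audit of that record may need the prior year's code set rather than the 2026 edition.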

The connector provides six tools for working with ICD-10-CM and ICD-10-PCS codes:

  • search_codes finds diagnosis or procedure codes by description or by code. Search diagnoses by disease name or medical term (e.g., "diabetes", "myocardial infarction", "breast cancer"). Because PCS uses standardized terminology rather than common procedure names, search procedures by anatomical term, root operation, or approach (e.g., "appendix", "resection", or "percutaneous endoscopic" for laparoscopic procedures). Search by exact code or prefix to explore a code family (e.g., "E11" for Type 2 diabetes codes, "0DT" for gastrointestinal resection procedures). By default, description searches return only HIPAA-valid codes and exclude category headers, which cannot be billed.
  • lookup_code retrieves complete details for a specific code when the exact code is known (e.g., "E11.65", "0DTJ4ZZ"), returning short and long descriptions plus HIPAA transaction validity status.
  • validate_code checks whether a code exists in the database and confirms its validity for HIPAA-covered transactions, distinguishing between billable codes and category headers.
  • get_hierarchy retrieves the full code family tree under a category prefix (e.g., "E11" returns all 117 Type 2 diabetes codes), showing parent-child relationships and how codes become more specific for each complication.
  • get_by_category navigates diagnosis codes by chapter, given as a single letter (e.g., "E" for endocrine, nutritional, and metabolic diseases), or by 3-character category (e.g., "E11" for Type 2 diabetes).
  • get_by_body_system retrieves ICD-10-PCS procedure codes for an anatomical system using the body system character, which is usually the second character of the code (e.g., "0" for Central Nervous System, "D" for Gastrointestinal).
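
Prefix and body system lookups work because each character of a PCS code has a fixed role. The sketch below splits "0DTJ4ZZ" into those roles. It assumes the code belongs to the Medical and Surgical section (first character "0"), since other sections assign different meanings to some positions. The function name is hypothetical and is not one of the connector's tools.

```python
# Character roles for the Medical and Surgical section of ICD-10-PCS.
POSITIONS = (
    "section", "body_system", "root_operation",
    "body_part", "approach", "device", "qualifier",
)


def split_pcs(code: str) -> dict[str, str]:
    """Hypothetical helper: label each character of a 7-character PCS code."""
    if len(code) != 7:
        raise ValueError("ICD-10-PCS codes are exactly 7 characters")
    if code[0] != "0":
        # Assumption: this sketch only covers the Medical and Surgical section.
        raise ValueError("only section 0 is handled here")
    return dict(zip(POSITIONS, code))


parts = split_pcs("0DTJ4ZZ")
print(parts["body_system"])     # D (Gastrointestinal)
print(parts["root_operation"])  # T (Resection)
print(parts["approach"])        # 4 (Percutaneous Endoscopic)
```

Read this way, the prefix "0DT" fixes the section, body system, and root operation while leaving the body part and approach open, which is why it matches the whole family of gastrointestinal resections.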

On the server side, the connector reads from a locally stored database of the 2026 ICD-10-CM and ICD-10-PCS code sets published by CMS and CDC/NCHS. The database includes code structure (chapter, category, subcategory), short and long descriptions, and HIPAA transaction validity flags. ICD-10-CM codes are 3-7 alphanumeric characters and document diagnoses; ICD-10-PCS codes are exactly 7 alphanumeric characters and document inpatient procedures. Category header codes (such as "E11" or "E11.3") are organizational groupings and are NOT valid for billing. Only codes reported to the highest level of detail available in their category are valid for HIPAA-covered transactions.
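
Length alone does not decide whether a code is billable: "I10" (essential hypertension) is a complete code at three characters, while "E11.3" is a header at four. A minimal sketch of both checks follows. The helper names are hypothetical, the code list is a small excerpt, and it assumes a header can be recognized by having longer codes beneath it. The connector itself relies on its stored validity flags.

```python
import re

# Shape checks only: a well-formed code may still not exist.
# CM: a letter, two alphanumerics, then up to four more (dot optional).
CM_SHAPE = re.compile(r"[A-Z][A-Z0-9]{2}(\.?[A-Z0-9]{1,4})?")
# PCS: exactly seven characters, never the letters I or O.
PCS_SHAPE = re.compile(r"[0-9A-HJ-NP-Z]{7}")

# Small excerpt of ICD-10-CM, not the full code set.
SAMPLE_CODES = ["E11", "E11.3", "E11.31", "E11.311", "E11.319", "E11.65", "E11.9", "I10"]


def looks_like_cm(code: str) -> bool:
    """Hypothetical helper: does the text have the shape of a CM code?"""
    return CM_SHAPE.fullmatch(code) is not None


def looks_like_pcs(code: str) -> bool:
    """Hypothetical helper: does the text have the shape of a PCS code?"""
    return PCS_SHAPE.fullmatch(code) is not None


def is_header(code: str, known_codes: list[str]) -> bool:
    """Hypothetical helper. Assumption: headers have longer codes beneath them."""
    stem = code.replace(".", "")
    others = (known.replace(".", "") for known in known_codes)
    return any(other != stem and other.startswith(stem) for other in others)


print(is_header("E11.3", SAMPLE_CODES))   # True
print(is_header("E11.65", SAMPLE_CODES))  # False
print(is_header("I10", SAMPLE_CODES))     # False
```

The prefix test is only as good as the list it runs against, so for billing decisions the validate_code result is the safer source.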

Who should use the ICD-10 integration

  • Medical Coders & Health Information Management Professionals: Search and validate diagnosis and procedure codes for accurate medical record documentation, ensure code specificity meets billing requirements, verify HIPAA transaction validity, and explore code hierarchies to select the most appropriate codes.
  • Revenue Cycle Management Teams & Billing Specialists: Validate code accuracy before claim submission to reduce denials, verify codes are valid for the current fiscal year (FY 2026), identify codes requiring additional documentation specificity, and ensure compliance with payer coding requirements.
  • Clinical Documentation Improvement (CDI) Specialists: Identify incomplete or non-specific codes that may result in claim denials, prepare physician queries when documentation lacks required detail, confirm that documentation supports the most accurate and specific ICD-10 codes, and trace code hierarchy relationships for comorbidity and complication coding.
  • Healthcare IT & EHR Integration Teams: Build and maintain code validation logic in electronic health record systems, implement automated code suggestion features based on clinical documentation, create coding reference tools integrated into clinical workflows, and ensure coding databases are updated with annual ICD-10 revisions.
  • Medical Auditors & Compliance Officers: Audit coded medical records for accuracy and specificity, identify patterns of coding errors or undercoding, verify compliance with CMS coding guidelines and HIPAA standards, and conduct retrospective reviews of diagnosis and procedure coding quality.
  • Healthcare Data Analysts & Population Health Teams: Analyze disease prevalence and treatment patterns using standardized ICD-10 codes, track diagnosis trends across patient populations, conduct outcomes research using procedure codes, and support quality reporting and value-based care initiatives with accurate coded data.

Setting up the ICD-10 integration

For Organization Owners (Team and Enterprise)

  1. Navigate to Organization settings > Connectors
  2. Use the Add button to browse all available connectors, then find ICD-10 Codes and add it for your team

For Individual Claude Users

  1. Open ICD-10 Codes in the connectors directory
  2. Connect it to Claude

Learn about finding and connecting tools in Claude.

For Claude Code Users

  1. Run /plugin marketplace add anthropics/healthcare
  2. Run /plugin install healthcare@healthcare
  3. Restart Claude Code
  4. Run /mcp to verify that the ICD10 Codes server is connected

Example use cases

Medical Coding & Documentation Accuracy

  • Scenario: Coders and CDI specialists ensuring accurate, specific code selection for billing and documentation
  • Sample Prompts:
      • “Find all ICD-10 codes for Type 2 diabetes with complications. Show me the complete hierarchy”
      • “Validate code E11.65 for HIPAA billing. Is this code specific enough or is it a category header?”
      • “Search for diagnosis codes related to hypertension with chronic kidney disease”
      • “What ICD-10-PCS codes exist for laparoscopic appendectomy? Search procedures for 'appendix' and 'percutaneous endoscopic'”
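
The appendectomy prompt spells out PCS terms because the common procedure name does not appear in the official descriptions. A minimal sketch of that translation follows. The synonym table and search function are hypothetical, the code list is a small excerpt, and it assumes a simple match on all terms, which may differ from how search_codes ranks or matches text.

```python
# Small excerpt of ICD-10-PCS descriptions, not the full code set.
PROCEDURES = {
    "0DTJ0ZZ": "Resection of Appendix, Open Approach",
    "0DTJ4ZZ": "Resection of Appendix, Percutaneous Endoscopic Approach",
    "0FT44ZZ": "Resection of Gallbladder, Percutaneous Endoscopic Approach",
}

# Hypothetical mapping from everyday words to PCS terminology.
# Assumption: "appendectomy" means removal of the entire appendix.
SYNONYMS = {
    "laparoscopic": ["percutaneous endoscopic"],
    "appendectomy": ["resection", "appendix"],
}


def search(terms: list[str]) -> list[str]:
    """Hypothetical search: return codes whose description has every term."""
    return sorted(
        code for code, description in PROCEDURES.items()
        if all(term in description.lower() for term in terms)
    )


def to_pcs_terms(phrase: str) -> list[str]:
    """Replace each known word with its PCS terms and keep the rest as-is."""
    terms = []
    for word in phrase.lower().split():
        terms.extend(SYNONYMS.get(word, [word]))
    return terms


print(search(["laparoscopic", "appendectomy"]))           # []
print(search(to_pcs_terms("laparoscopic appendectomy")))  # ['0DTJ4ZZ']
```

The root operation depends on the operative note: PCS uses Resection for removing all of a body part and Excision for removing a portion of it.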

Billing Compliance & Claims Processing

  • Scenario: Revenue cycle teams validating codes before claim submission to prevent denials
  • Sample Prompts:
  • “Is E11.9 valid for HIPAA transactions? What's the full description?”
  • “Search for all myocardial infarction diagnosis codes that are valid for billing”
  • “Find procedure codes for coronary artery bypass graft by searching code prefix '021'”
  • “Validate this procedure code 0DTJ4ZZ - is it valid for inpatient hospital billing?”
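
A pre-submission check has three possible outcomes per code: billable, category header, or not found. The sketch below shows one way a billing team might sort a claim's codes along those lines. The lookup table is a hypothetical stand-in for validate_code results, not the connector's actual response format, and the function name is illustrative.

```python
# Hypothetical stand-in for validation results: code -> valid for HIPAA transactions.
VALIDITY = {"E11": False, "E11.65": True, "E11.9": True, "0DTJ4ZZ": True}


def triage_claim(codes: list[str]) -> dict[str, list[str]]:
    """Hypothetical helper: group a claim's codes by validation outcome."""
    result = {"billable": [], "header": [], "not_found": []}
    for raw in codes:
        code = raw.strip().upper()  # normalize manual entry
        if code not in VALIDITY:
            result["not_found"].append(code)
        elif VALIDITY[code]:
            result["billable"].append(code)
        else:
            result["header"].append(code)
    return result


# "E11.999" is deliberately not a real code.
report = triage_claim(["e11.9", "E11", "0DTJ4ZZ", "E11.999"])
print(report["billable"])   # ['E11.9', '0DTJ4ZZ']
print(report["header"])     # ['E11']
print(report["not_found"])  # ['E11.999']
```

Keeping the two failure cases apart is useful because the fixes differ: a header needs a more specific code, while an unknown code suggests a typo or a code that is not in the current edition.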

Clinical Documentation Improvement & Audit

  • Scenario: CDI specialists and auditors reviewing documentation specificity and code appropriateness
  • Sample Prompts:
  • “Show me the hierarchy of breast cancer diagnosis codes to identify if we're using the most specific code”
  • “Search for diabetes codes with retinopathy complications - which codes distinguish between severity levels?”
  • “What ICD-10 codes exist in the category E08 for diabetes due to underlying condition?”
  • “Find all gastrointestinal resection procedures by body system. Are we coding to the appropriate specificity level?”
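
A code can be valid for billing and still be less specific than the documentation allows. As a rough first pass, an auditor might flag codes whose descriptions contain the word "unspecified". The sketch below assumes that heuristic, uses a small excerpt of breast cancer codes, and has a hypothetical function name. It is not a feature of the connector.

```python
# Small excerpt of ICD-10-CM category C50, not the full hierarchy.
DESCRIPTIONS = {
    "C50.411": "Malignant neoplasm of upper-outer quadrant of right female breast",
    "C50.911": "Malignant neoplasm of unspecified site of right female breast",
    "C50.919": "Malignant neoplasm of unspecified site of unspecified female breast",
}


def flag_unspecified(codes: list[str]) -> dict[str, int]:
    """Hypothetical audit helper: count unspecified elements in each description."""
    # Assumption: each "unspecified" marks one detail worth reviewing,
    # such as the site or the laterality.
    counts = {c: DESCRIPTIONS[c].lower().count("unspecified") for c in codes}
    return {code: n for code, n in counts.items() if n > 0}


print(flag_unspecified(["C50.411", "C50.911", "C50.919"]))
# {'C50.911': 1, 'C50.919': 2}
```

A flag is a prompt to review the record or query the physician, not a reason to recode automatically. An unspecified code may be the correct choice when the documentation supports nothing more detailed.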