Using the Medidata Connector in Claude

Set up and use the Medidata integration with Claude to streamline platform support and optimize site selection for clinical trials.

Medidata is a leading provider of clinical trial solutions to the life sciences industry. This article explains how to set up and use the Medidata integration with Claude to streamline platform support and optimize site selection.

The Medidata integration relies on Claude's support for remote connectors.

What this integration provides

This connector lets Medidata customers connect Claude to their Medidata platform data. It currently supports two key use cases, and Medidata will continue to add functionality regularly:

  • Site Ranking: This service lets Medidata's Intelligent Trials customers predict which sites align with their enrollment goals during protocol/study planning. It gives Claude access to aggregated historical operational enrollment data, population/country data, and standardized site data. Given inputs such as the planned phase and indication, it ranks sites by predicted enrollment rate to inform the site selection strategy for a disease area of interest or a planned study. Users can then analyze the predicted sites in more depth with Claude.
  • Platform Help: This service gives Claude access to Medidata’s Knowledge Hub, which contains documentation and FAQs on how to use the products in the Medidata platform. Claude users can ask questions about the platform and combine the answers with their own internal documents and policies.

Who should use the Medidata integration

  • Clinical Feasibility Lead / Strategist: Define global site criteria and analyze historical data to determine optimal patient access. Craft the initial feasibility survey instruments and validate that the proposed site list aligns with specific recruitment goals and protocol requirements.

  • Study Manager: Review final site recommendations to ensure the geographic footprint remains balanced and cost-effective. Act as the final decision-maker for site approvals by weighing scientific prestige against potential regulatory startup delays to maintain the global enrollment timeline.

  • Site Selection Manager/Specialist: Lead data-mining activities by synthesizing information from internal databases and public registries to build preliminary site and investigator lists. Manage the distribution and analysis of feasibility surveys to transform site responses into ranked selection packs for sponsor review.

  • Country Manager: Validate proposed site lists by leveraging local networks to vet investigator interest and current workload. Oversee local Site Qualification Visits and confirm that facilities possess the physical infrastructure and staff capacity required for protocol execution.

Who can access the Medidata integration

All Medidata platform users can access the Platform Help service. Access to the Site Ranking service is limited to customers subscribed to Medidata’s Intelligent Trials/Study Feasibility application, and their queries must match the access their subscription grants.
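
The access rule can be sketched as a simple check. This is only an illustration: the service names and function are hypothetical.

```python
# These service identifiers are hypothetical labels.
PLATFORM_HELP = "platform_help"
SITE_RANKING = "site_ranking"


def can_query(service, subscribed=False, access_matches_query=False):
    """Return True if a Medidata platform user may run this query."""
    if service == PLATFORM_HELP:
        # Open to all Medidata platform users.
        return True
    if service == SITE_RANKING:
        # Limited to Intelligent Trials/Study Feasibility subscribers, and
        # their subscription access must match the query.
        return subscribed and access_matches_query
    raise ValueError(f"unknown service: {service}")


print(can_query(PLATFORM_HELP))              # True
print(can_query(SITE_RANKING, True, True))   # True
print(can_query(SITE_RANKING, True, False))  # False
```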

More details on accessing the integration can be found in Medidata’s MCP Server Documentation [link].

Setting up the Medidata integration

For Organization Owners (Team and Enterprise)

  1. Navigate to Admin settings > Connectors
  2. Click “Browse connectors”
  3. Click “Medidata”
  4. Click “Add to your team”

For Individual Claude Users

  1. Navigate to Settings > Connectors
  2. Find “Medidata”
  3. Click “Connect”
  4. Follow the instructions to complete the authentication process

Learn about finding and connecting tools in Claude.

For Claude Code Users

  1. Connect Medidata in Claude by following the steps above
  2. Sign in to Claude Code with the same Claude account (run /login to switch accounts), then restart Claude Code
  3. Run /mcp and check that the connector appears in the claude.ai section of the list (if it isn't shown, select Show unused connectors at the end of that section)

Learn about using connectors from Claude in Claude Code.

Technical details of the Medidata integration can be found in Medidata’s MCP Server Documentation [link].

Example use cases

Site Ranking use cases:

  • “What are the top ‘n’ predicted high-performing sites for my core criteria, i.e., the phase and indication of interest?”
  • “What are the top ‘n’ predicted high-performing sites based on more granular study criteria, such as age, eligibility, and number of study arms?”
  • “Which sites rank in the top 25% for predicted performance based on my specified criteria?”
  • “What is the physical address of the top-performing site(s) in indication X?”
  • “Which sites are located in the country or countries of interest?”
  • “What is the geographical distribution (number of sites by country or region) of the top-performing sites?”
  • “Can you research which sites have access to advanced neuroimaging equipment like tau PET and the capability to perform lumbar punctures?”
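
Several of these questions (top ‘n’, top 25%, and geographical distribution) amount to simple operations on a ranked site list. A minimal sketch, assuming the results have been copied into a list of dictionaries; the keys, helper names, and values are hypothetical placeholders rather than the connector's actual output format.

```python
import math
from collections import Counter

# Assumption: hypothetical keys and placeholder values, not real site data.
sites = [
    {"site": "SITE-01", "country": "US", "predicted_rate": 1.9},
    {"site": "SITE-02", "country": "DE", "predicted_rate": 0.7},
    {"site": "SITE-03", "country": "US", "predicted_rate": 1.2},
    {"site": "SITE-04", "country": "JP", "predicted_rate": 1.6},
    {"site": "SITE-05", "country": "DE", "predicted_rate": 1.4},
    {"site": "SITE-06", "country": "JP", "predicted_rate": 0.5},
    {"site": "SITE-07", "country": "US", "predicted_rate": 0.9},
    {"site": "SITE-08", "country": "DE", "predicted_rate": 1.1},
]


def top_n(rows, n):
    """Return the n rows with the highest predicted rate."""
    return sorted(rows, key=lambda r: r["predicted_rate"], reverse=True)[:n]


def top_fraction(rows, fraction):
    """Return the best `fraction` of rows, rounding the count up."""
    return top_n(rows, math.ceil(len(rows) * fraction))


def count_by_country(rows):
    """Count how many rows fall in each country."""
    return dict(Counter(r["country"] for r in rows))


print([r["site"] for r in top_n(sites, 3)])  # ['SITE-01', 'SITE-04', 'SITE-05']
print([r["site"] for r in top_fraction(sites, 0.25)])  # ['SITE-01', 'SITE-04']
print(count_by_country(top_n(sites, 4)))  # {'US': 2, 'JP': 1, 'DE': 1}
```

Rounding the count up is a design choice in this sketch: it ensures that a short, non-empty list still yields at least one site in the top 25%.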

Platform Help use cases:

  • “How do I create a derived dataset in Data Connect?”
  • “How do I configure edit checks for Rave EDC?”
  • “When was the latest release of Clinical Data Studio, and what features did it include?”
  • “We need to import external lab data into Data Connect. How do I do this and ensure alignment with our SOPs?”
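
For questions like the last one, Claude needs the relevant SOP text alongside the platform question. One possible approach, sketched here, is to assemble both into a single prompt to paste into Claude. The helper name, prompt wording, SOP identifier, and SOP text are hypothetical.

```python
def build_prompt(question, sops):
    """Combine a platform question with labeled SOP excerpts (hypothetical helper)."""
    excerpts = [f"[{name}]\n{text.strip()}" for name, text in sops.items()]
    parts = [
        question,
        "Use Medidata's Knowledge Hub documentation, and flag any step that "
        "conflicts with the SOP excerpts that follow.",
        *excerpts,
    ]
    # Separate each part with a blank line so the sections stay distinct.
    return "\n\n".join(parts)


# Assumption: placeholder SOP identifier and wording, for illustration only.
prompt = build_prompt(
    "How do I import external lab data into Data Connect?",
    {"SOP-EXAMPLE-1": "External data files require a second reviewer."},
)
print(prompt)
```

Labeling each excerpt makes it easier to ask Claude which SOP a flagged step relates to.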