Using the NPI Registry Connector in Claude

Set up and use the NPI Registry integration with Claude to validate, look up, and search US healthcare provider credentials in the CMS NPPES registry.

15 min · Claude

The NPI Registry connector gives Claude access to the CMS National Plan and Provider Enumeration System (NPPES), so it can validate National Provider Identifiers (NPIs), look up provider records by NPI, and search for healthcare providers in the United States. This article explains how to set up the integration and use it to find and review US provider records.

An NPI record is not proof of a license. CMS warns that issuing an NPI does not ensure or validate that a provider is licensed or credentialed. The license numbers and states on a record are what the provider reported. To confirm that a license is active, check with the state licensing board.
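If you process NPI records in your own tooling, one way to respect this distinction is to mark every reported license as unverified by default. The following is a minimal sketch, assuming each record lists licenses inside a "taxonomies" array under "license" and "state" keys. The function name, the board_verified flag, and the sample record are hypothetical.

```python
def reported_licenses(record):
    """List self-reported licenses that still need a state board check."""
    found = []
    # Assumption: licenses appear in "taxonomies" entries as "license" and "state".
    for taxonomy in record.get("taxonomies", []):
        number = taxonomy.get("license")
        if number:  # skip taxonomy entries that report no license
            found.append({
                "license": number,
                "state": taxonomy.get("state"),
                # Hypothetical flag: stays False until the state board confirms it.
                "board_verified": False,
            })
    return found


# Hypothetical placeholder record, not real provider data.
sample_record = {
    "taxonomies": [
        {"desc": "Example specialty", "license": "EXAMPLE-1", "state": "MN"},
        {"desc": "Second example specialty", "license": "", "state": ""},
    ]
}

print(reported_licenses(sample_record))
```

The output works as a checklist: each entry names a license number and the state whose board can confirm it.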

The NPI Registry integration relies on Claude's support for remote connectors.

What this integration provides

The NPI Registry connector provides programmatic access to the Centers for Medicare & Medicaid Services (CMS) NPPES NPI Registry API v2.1. The National Provider Identifier (NPI) is a unique 10-digit identification number that HIPAA requires for covered healthcare providers in the United States. With this connector you can validate NPIs, retrieve provider records, and search a registry of millions of individual providers (NPI-1), such as physicians, nurses, and therapists, and organizations (NPI-2), such as hospitals, clinics, and pharmacies.
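To illustrate the kind of request involved, here is a minimal sketch of a direct lookup against the public API. It is not the connector's own code. The base URL, the "version" and "number" query parameters, and the "results" key in the response are assumptions to check against the CMS API documentation, and both function names are hypothetical.

```python
import json
from urllib.parse import urlencode
from urllib.request import urlopen

# Assumption: public base URL of the NPPES NPI Registry API.
API_URL = "https://npiregistry.cms.hhs.gov/api/"


def lookup_url(npi):
    """Build the request URL for a single NPI (hypothetical helper)."""
    # Assumption: the API accepts "version" and "number" query parameters.
    query = urlencode({"version": "2.1", "number": npi})
    return f"{API_URL}?{query}"


def fetch_record(npi):
    """Return the first matching record, or None if there is no match."""
    with urlopen(lookup_url(npi), timeout=10) as response:
        payload = json.load(response)
    # Assumption: matches are returned in a "results" list.
    results = payload.get("results", [])
    return results[0] if results else None


# Print the URL only; calling fetch_record requires network access.
print(lookup_url("1234567893"))
```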

The connector provides three core tools. One runs locally, and the other two query NPPES:

  • npi_validate checks the NPI format and Luhn check digit locally, without making an API call
  • npi_lookup retrieves the complete provider record for an NPI, including credentials (MD, DO, RN, PA-C, etc.), primary specialty/taxonomy codes, state license numbers, practice addresses, phone numbers, and enumeration status
  • npi_search finds providers through queries that combine first/last name, organization name, location (city/state/ZIP), and specialty/taxonomy description, with support for wildcards and name alias expansion

The data comes from providers' self-reported NPPES enrollment records and includes legal business names, practice locations, NUCC healthcare provider taxonomy classifications, state licensing information, mailing addresses, and optional health information exchange endpoints.
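The format and check-digit test described for npi_validate can be sketched without any network access. This version assumes the standard NPI rule of running the Luhn algorithm over the number with the prefix 80840 prepended. The function name is hypothetical, and the connector's own implementation may differ.

```python
import re


def is_valid_npi(npi):
    """Check NPI format and Luhn check digit (hypothetical helper)."""
    if not re.fullmatch(r"[0-9]{10}", npi):
        return False  # an NPI is exactly 10 digits

    total = 0
    # Assumption: the Luhn sum covers the prefix 80840 plus the 10 digits.
    for position, char in enumerate(reversed("80840" + npi)):
        digit = int(char)
        if position % 2 == 1:  # double every second digit from the right
            digit *= 2
            if digit > 9:
                digit -= 9  # same as adding the two digits of the product
        total += digit
    return total % 10 == 0


print(is_valid_npi("1234567893"))  # True
print(is_valid_npi("1234567890"))  # False: wrong check digit
```

A passing check shows only that the number is well formed. A lookup is still needed to learn whether it has been assigned to a provider.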

Who should use the NPI Registry integration

  • Healthcare Administrators: Verify provider credentials, validate billing information, and maintain accurate provider directories for insurance networks and health systems
  • Clinical Research Coordinators: Validate US-based clinical trial investigators' credentials and verify their medical specialties and practice locations
  • Healthcare IT Developers: Build provider lookup features, validate NPI numbers in EHR systems, and integrate provider verification into healthcare applications
  • Medical Affairs Teams: Identify and locate key opinion leaders, build physician networks, and conduct competitive intelligence on provider affiliations
  • Compliance Officers: Review the license numbers and states on a provider's record, validate NPIs for regulatory submissions, and audit provider enrollment data
  • Healthcare Recruiters: Find providers by specialty and location, identify practice affiliations, and verify credentials during candidate screening
  • Health Services Researchers: Analyze provider distribution patterns, study specialty availability by geographic region, and access provider taxonomy data

Setting up the NPI Registry integration

For Organization Owners (Team and Enterprise)

  1. Navigate to Admin settings > Connectors
  2. Click “Browse connectors”
  3. Click “NPI Registry”
  4. Click “Add to your team”

For Individual Claude Users

  1. Navigate to Settings > Connectors
  2. Find “NPI Registry”
  3. Click “Connect”

Learn about finding and connecting tools in Claude.

For Claude Code Users

  1. Add the marketplace by running /plugin marketplace add anthropics/healthcare
  2. Install the plugin by running /plugin install npi-registry@healthcare
  3. Restart Claude Code
  4. Run /mcp to verify that the server is connected

Example use cases

Provider Credential Verification

  • Validate the credentials, specialty, and practice location of a healthcare provider before onboarding, contracting, or referral.
  • Sample Prompts:

Validate NPI 1043248818 and show me their credentials and specialty

Look up the provider with NPI 1679576722 and show me the license numbers and states on their record

Check if NPI 1234567893 is valid and what type of provider it belongs to
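These prompts ask for a handful of fields from one record: provider type, credentials, primary specialty, and practice location. As a rough sketch of that extraction, the code assumes NPPES-style keys ("enumeration_type", "basic", "taxonomies" with a "primary" flag, and "addresses" with an "address_purpose" of "LOCATION"). The function name and sample record are hypothetical.

```python
ENTITY_TYPES = {"NPI-1": "individual", "NPI-2": "organization"}


def summarize(record):
    """Pull the fields a credential review usually needs (hypothetical helper)."""
    # Assumption: one taxonomy entry is flagged as the primary specialty.
    primary = next(
        (t for t in record.get("taxonomies", []) if t.get("primary")), {}
    )
    # Assumption: the practice address has address_purpose "LOCATION".
    practice = next(
        (a for a in record.get("addresses", [])
         if a.get("address_purpose") == "LOCATION"),
        {},
    )
    return {
        "type": ENTITY_TYPES.get(record.get("enumeration_type"), "unknown"),
        "credential": record.get("basic", {}).get("credential"),
        "specialty": primary.get("desc"),
        "practice_state": practice.get("state"),
    }


# Hypothetical placeholder record, not real provider data.
example = {
    "enumeration_type": "NPI-1",
    "basic": {"credential": "MD"},
    "taxonomies": [{"desc": "Example specialty", "primary": True}],
    "addresses": [
        {"address_purpose": "MAILING", "state": "NY"},
        {"address_purpose": "LOCATION", "state": "MA"},
    ],
}

print(summarize(example))
```

Selecting the address by purpose matters because the mailing address and the practice location can differ.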

Provider Discovery by Specialty and Location

  • Find healthcare providers in specific geographic areas by their medical specialty to build networks, identify referral partners, or analyze provider availability.
  • Sample Prompts:

Find all cardiologists practicing in Boston, Massachusetts

Search for nurse practitioners in ZIP code 90210

Show me orthopedic surgeons in California with their practice addresses

Find all general acute care hospitals in New York
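Each of these prompts pairs a specialty with a location filter. A minimal sketch of how two of them might map to registry queries follows, assuming the base URL and the parameter names "taxonomy_description", "postal_code", "state", "enumeration_type", and "limit". The helper is hypothetical, and the connector may build its queries differently.

```python
from urllib.parse import urlencode

# Assumption: public base URL of the NPPES NPI Registry API.
API_URL = "https://npiregistry.cms.hhs.gov/api/"


def search_url(limit=50, **filters):
    """Build a search URL from keyword filters (hypothetical helper)."""
    params = {"version": "2.1", "limit": limit}
    # Drop empty filters so they are not sent as blank parameters.
    params.update({key: value for key, value in filters.items() if value})
    return f"{API_URL}?{urlencode(params)}"


# Assumption: these keyword names match the API's query parameters.
# "Search for nurse practitioners in ZIP code 90210"
nurse_practitioners = search_url(
    taxonomy_description="Nurse Practitioner",
    postal_code="90210",
    enumeration_type="NPI-1",
)

# "Find all general acute care hospitals in New York"
hospitals = search_url(
    taxonomy_description="General Acute Care Hospital",
    state="NY",
    enumeration_type="NPI-2",
)

print(nurse_practitioners)
print(hospitals)
```

Taxonomy descriptions follow NUCC wording rather than everyday terms, so a search for cardiologists may need a description such as "Cardiovascular Disease". A "find all" request may also span several pages of results.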

Clinical Trial Investigator Verification

  • Verify that clinical trial investigators are legitimate US healthcare providers with appropriate credentials and active status.
  • Sample Prompts:

I have a clinical trial investigator named Dr. Sarah Johnson in Minnesota. Can you find her NPI and verify her credentials?

Find the NPI record for principal investigator John Smith, MD, an oncologist in Texas, and show me the specialty, license number, and license state it lists

Find the NPI and specialty for Dr. Robert Chen who lists Mayo Clinic as his affiliation
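A search on a common name can return several providers, so the results usually need narrowing before you rely on a match. One possible approach is sketched here, assuming a "status" of "A" under "basic" marks an active NPI and specialties appear as "desc" values under "taxonomies". The function name and candidate records are hypothetical.

```python
def narrow_candidates(candidates, specialty_keyword):
    """Keep active records whose specialty mentions the keyword (hypothetical helper)."""
    keyword = specialty_keyword.lower()
    matches = []
    for record in candidates:
        # Assumption: status "A" means the NPI is active. It says nothing about licensure.
        if record.get("basic", {}).get("status") != "A":
            continue
        descriptions = [t.get("desc") or "" for t in record.get("taxonomies", [])]
        if any(keyword in desc.lower() for desc in descriptions):
            matches.append(record["number"])
    return matches


# Hypothetical placeholder results from a name-and-state search.
candidates = [
    {"number": "NPI-A", "basic": {"status": "A"},
     "taxonomies": [{"desc": "Medical Oncology"}]},
    {"number": "NPI-B", "basic": {"status": "A"},
     "taxonomies": [{"desc": "Family Medicine"}]},
    {"number": "NPI-C", "basic": {},
     "taxonomies": [{"desc": "Radiation Oncology"}]},
]

print(narrow_candidates(candidates, "oncology"))  # ['NPI-A']
```

If more than one record survives the filter, ask the investigator for their NPI rather than picking one.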