Using the Open Targets Connector in Claude

Set up and use the Open Targets integration with Claude to explore supporting data, prioritize drug targets, and assess disease associations.

10 min | Claude.ai

This connector provides access to the Open Targets Platform for identifying and prioritizing therapeutic drug targets based on disease associations. This article explains how to set up and use the Open Targets integration with Claude to more quickly explore supporting data, prioritize drug targets, and assess disease associations.

The Open Targets integration relies on Claude's ability to use remote connectors.

What this integration provides

The Open Targets connector provides a purpose-built interface and instructions for accessing and interpreting the data and analyses within the Open Targets Platform.

The Open Targets Platform is a comprehensive tool that supports the systematic identification and prioritization of potential therapeutic drug targets. It integrates publicly available datasets to build and score target-disease associations. It also provides annotations for targets, diseases/phenotypes, drugs, variants, GWAS and molecular QTL studies, and credible sets, along with the most relevant relationships between them.

The connector provides read-only access to the Open Targets Platform GraphQL API and covers all data sources listed in the Open Targets Platform documentation.
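
Claude handles these API calls for you, but it can help to see what a read-only GraphQL request looks like. This is a minimal sketch, not the connector's own code. The endpoint URL, the field names (target, approvedSymbol, approvedName), and the Ensembl ID for PSEN1 are assumptions to check against the Open Targets Platform documentation, and the helper functions are hypothetical.

```python
import json
import urllib.request

# Assumption: public Open Targets Platform GraphQL endpoint.
API_URL = "https://api.platform.opentargets.org/api/v4/graphql"

# Assumption: field names follow the public Platform schema.
TARGET_QUERY = """
query TargetInfo($ensemblId: String!) {
  target(ensemblId: $ensemblId) {
    id
    approvedSymbol
    approvedName
  }
}
"""


def build_request(query, variables):
    """Hypothetical helper: wrap a GraphQL query in an HTTP POST request."""
    body = json.dumps({"query": query, "variables": variables}).encode("utf-8")
    return urllib.request.Request(
        API_URL,
        data=body,
        headers={"Content-Type": "application/json"},
        method="POST",
    )


def send(request):
    """Hypothetical helper: send the request and return the 'data' object."""
    with urllib.request.urlopen(request, timeout=30) as response:
        payload = json.load(response)
    # GraphQL servers can report query errors inside the response body.
    if payload.get("errors"):
        raise RuntimeError(payload["errors"])
    return payload["data"]


# Assumption: ENSG00000080815 is the Ensembl gene ID for PSEN1.
# This only builds the request; nothing is sent until send() is called.
request = build_request(TARGET_QUERY, {"ensemblId": "ENSG00000080815"})
```

Calling send(request) performs the lookup. Although the request uses HTTP POST, a GraphQL query operation only reads data, which is consistent with read-only access.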

Who should use the Open Targets integration

  • Target Discovery Scientists: Identifying novel therapeutic targets
  • Research Directors/Team or Project Leads/Portfolio Managers: Making strategic decisions and managing portfolios
  • Academic Researchers at All Levels: Comparing their own results against existing data, e.g. viewing association evidence and prioritization analyses for a list of targets they have generated
  • Bioinformaticians/Data Engineers/Machine Learning Engineers/R&D IT Teams: Integrating Open Targets data with proprietary datasets, building internal data platforms and solutions, and training models on biological data

Who can access the Open Targets integration

The Open Targets Platform data provided through the connector is available for academic and commercial use. The Open Targets Platform is marked with CC0 1.0, which dedicates the data to the public domain and allows downstream users to consume it without restriction. For more information, refer to the Open Targets Platform licensing documentation.

The connector code itself is licensed under Apache 2.0.

More details on accessing the integration can be found in Open Targets’ MCP Server Documentation.

Setting up the Open Targets integration

For Organization Owners (Team and Enterprise)

  1. Navigate to Admin settings > Connectors
  2. Click “Browse connectors”
  3. Click “Open Targets”
  4. Click “Add to your team”

For Individual Claude Users

  1. Navigate to Settings > Connectors
  2. Find “Open Targets”
  3. Click “Connect”

Learn about finding and connecting tools in Claude.

For Claude Code Users

  1. In Claude Code, run the command: /plugin marketplace add anthropics/life-sciences
  2. Run the command: /plugin install open-targets@life-sciences
  3. Restart Claude Code
  4. Verify that the server is connected with /mcp

Technical details of the Open Targets integration can be found in Open Targets’ MCP Server Documentation.

Example use cases

Target Discovery Researcher Studying a Disease

  • A neuroscience researcher on a pharmaceutical company’s early discovery team is exploring novel therapeutic targets for Alzheimer’s disease. They need to assess which targets show the strongest evidence of association with the disease and understand the types of supporting evidence. They may then want to prioritize targets further based on that evidence.
  • Example Prompt:

What are the top five targets associated with Alzheimer disease?

  • The Platform provides a list of targets ranked by overall association score, with a breakdown of the evidence across multiple data types. From there, the researcher can ask further questions about the targets and the evidence.
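
As a rough illustration of the data behind this answer, the sketch below requests five associated targets directly from the GraphQL API and lists them by overall score with a per-data-type breakdown. The connector may query differently. The endpoint URL, the disease ID for Alzheimer disease, and the field names (associatedTargets, score, datatypeScores) are assumptions, and the helper functions are hypothetical.

```python
import json
import urllib.request

# Assumptions: public endpoint and the ontology ID for Alzheimer disease.
API_URL = "https://api.platform.opentargets.org/api/v4/graphql"
ALZHEIMER_ID = "MONDO_0004975"

# Assumption: field names follow the public Platform schema, and the
# server returns the highest-scoring associations on the first page.
QUERY = """
query TopTargets($efoId: String!, $size: Int!) {
  disease(efoId: $efoId) {
    associatedTargets(page: {index: 0, size: $size}) {
      rows {
        target { approvedSymbol }
        score
        datatypeScores { id score }
      }
    }
  }
}
"""


def fetch_top_targets(efo_id, size=5):
    """Hypothetical helper: POST the query and return the 'data' object."""
    variables = {"efoId": efo_id, "size": size}
    body = json.dumps({"query": QUERY, "variables": variables}).encode("utf-8")
    request = urllib.request.Request(
        API_URL, data=body, headers={"Content-Type": "application/json"}
    )
    with urllib.request.urlopen(request, timeout=30) as response:
        return json.load(response)["data"]


def rank_targets(data):
    """Hypothetical helper: (symbol, overall score, {data type: score}), best first."""
    rows = data["disease"]["associatedTargets"]["rows"]
    ranked = [
        (
            row["target"]["approvedSymbol"],
            row["score"],
            {item["id"]: item["score"] for item in row["datatypeScores"]},
        )
        for row in rows
    ]
    return sorted(ranked, key=lambda entry: entry[1], reverse=True)
```

Calling rank_targets(fetch_top_targets(ALZHEIMER_ID)) returns the ranking. Keeping the per-data-type scores next to the overall score shows whether a target ranks highly because of one evidence type or several.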

Statistical Geneticist Browsing Studies

  • A statistical geneticist at an academic research institute is investigating genetic variants associated with early-onset Alzheimer’s disease. They are reviewing existing genetic evidence for PSEN1 and need to understand which genome-wide association studies (GWAS) have been conducted, which variants are most likely causal, which populations were studied, and how the findings compare across studies.
  • Example Prompt:

Do you have any GWAS evidence for PSEN1? What studies are there?

  • The Platform can provide a list of studies and credible sets involving PSEN1, with variant-level information, study metadata, and links to the original publications. The user can then query the information in these studies and credible sets in more detail.
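
One way such a study list might be assembled is sketched below: request GWAS credible set evidence for PSEN1, then group it by study. Unlike the prompt, this sketch narrows the search to Alzheimer disease. The endpoint URL, both IDs, the data source name gwas_credible_sets, and all field names are assumptions that may change between Platform releases, and the helper functions are hypothetical.

```python
import json
import urllib.request

# Assumptions: public endpoint and IDs for PSEN1 and Alzheimer disease.
API_URL = "https://api.platform.opentargets.org/api/v4/graphql"
PSEN1_ID = "ENSG00000080815"
ALZHEIMER_ID = "MONDO_0004975"

# Assumption: data source name and field names follow the public schema.
QUERY = """
query GwasEvidence($ensemblId: String!, $efoId: String!) {
  disease(efoId: $efoId) {
    evidences(
      ensemblIds: [$ensemblId]
      datasourceIds: ["gwas_credible_sets"]
      size: 50
    ) {
      rows {
        credibleSet {
          variant { id }
          study { id pubmedId discoverySamples { ancestry } }
        }
      }
    }
  }
}
"""


def fetch_gwas_evidence(ensembl_id, efo_id):
    """Hypothetical helper: POST the query and return the 'data' object."""
    variables = {"ensemblId": ensembl_id, "efoId": efo_id}
    body = json.dumps({"query": QUERY, "variables": variables}).encode("utf-8")
    request = urllib.request.Request(
        API_URL, data=body, headers={"Content-Type": "application/json"}
    )
    with urllib.request.urlopen(request, timeout=30) as response:
        return json.load(response)["data"]


def group_by_study(data):
    """Hypothetical helper: map each study ID to its metadata and variants."""
    studies = {}
    for row in data["disease"]["evidences"]["rows"]:
        credible_set = row.get("credibleSet")
        if not credible_set:
            continue  # Skip evidence rows without a linked credible set.
        study = credible_set["study"]
        samples = study.get("discoverySamples") or []
        entry = studies.setdefault(study["id"], {
            "pubmed_id": study.get("pubmedId"),
            "ancestries": sorted({s["ancestry"] for s in samples if s["ancestry"]}),
            "variants": [],
        })
        if credible_set.get("variant"):
            entry["variants"].append(credible_set["variant"]["id"])
    return studies
```

Calling group_by_study(fetch_gwas_evidence(PSEN1_ID, ALZHEIMER_ID)) returns one entry per study, which makes it easier to compare populations and variants across studies. The variant field is assumed to hold the lead variant of each credible set, which is not necessarily the causal one.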

Target Prioritization Using Safety Data

  • A translational scientist on a target selection committee is evaluating potential drug targets for an anti-inflammatory program. To inform risk-benefit discussions, they need to understand the safety profile associated with targeting a candidate protein such as PTGS2, including known adverse events and safety issues, as well as evidence from clinical trials, post-marketing surveillance, and genetic studies.
  • Example Prompt:

Are there known safety events associated with targeting PTGS2?

  • The Platform provides comprehensive safety information from multiple sources, which the user can explore in more detail and compare across different targets.
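
A minimal sketch of that comparison, assuming the public GraphQL schema: fetch the safety events recorded for a list of targets and note which sources report each event. It covers only one part of the Platform's safety data. The endpoint URL, the Ensembl ID for PTGS2, and the field names (targets, safetyLiabilities, event, datasource) are assumptions, and the helper functions are hypothetical.

```python
import json
import urllib.request

# Assumptions: public endpoint and the Ensembl gene ID for PTGS2.
API_URL = "https://api.platform.opentargets.org/api/v4/graphql"
PTGS2_ID = "ENSG00000073756"

# Assumption: field names follow the public Platform schema.
QUERY = """
query TargetSafety($ensemblIds: [String!]!) {
  targets(ensemblIds: $ensemblIds) {
    approvedSymbol
    safetyLiabilities { event datasource }
  }
}
"""


def fetch_safety(ensembl_ids):
    """Hypothetical helper: POST the query and return the 'data' object."""
    variables = {"ensemblIds": list(ensembl_ids)}
    body = json.dumps({"query": QUERY, "variables": variables}).encode("utf-8")
    request = urllib.request.Request(
        API_URL, data=body, headers={"Content-Type": "application/json"}
    )
    with urllib.request.urlopen(request, timeout=30) as response:
        return json.load(response)["data"]


def events_by_target(data):
    """Hypothetical helper: {symbol: {event: set of reporting sources}}."""
    summary = {}
    for target in data["targets"]:
        events = summary.setdefault(target["approvedSymbol"], {})
        for liability in target["safetyLiabilities"]:
            if liability["event"]:  # Ignore records with no named event.
                events.setdefault(liability["event"], set()).add(liability["datasource"])
    return summary


def shared_events(summary):
    """Hypothetical helper: events recorded for every target in the summary."""
    event_sets = [set(events) for events in summary.values()]
    return set.intersection(*event_sets) if event_sets else set()
```

Calling events_by_target(fetch_safety([PTGS2_ID])) summarizes PTGS2 alone; passing more Ensembl IDs and calling shared_events on the result shows which events the candidates have in common. An empty result means only that no event is recorded, not that a target is safe.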