Using the Owkin Connector in Claude

Set up and use the Owkin integration with Claude to access Pathology Explorer, an Owkin AI agent that transforms H&E pathology slides into queryable insights for drug discovery and clinical research.

The Owkin connector powers Pathology Explorer, an Owkin AI agent that transforms H&E pathology slides into queryable insights for drug discovery, drug development, and clinical research. This article explains how to set up and use the Owkin integration with Claude to accelerate pathology-driven research.

The Owkin integration relies upon Claude's ability to use remote connectors.

What this integration provides

Owkin builds AI agents for biology to accelerate drug discovery and to de-risk and speed up clinical trials. The Owkin connector gives Claude access to Pathology Explorer, an Owkin agent that transforms H&E slides from the TCGA database into granular, queryable insights. Researchers can use it to automatically detect cell types in pathology images, analyze the spatial organization of tumor micro-environments, and validate hypotheses through cohort-level survival analysis.

Pathology Explorer allows Claude to analyze histopathological slides through a set of slide-level features. The features provided by the model are described below.

Count and density features

For each cell type (lymphocytes, neutrophils, plasmocytes, fibroblasts, eosinophils, and cancer cells), the model provides:

  • count_{cell_type}: The total number of cells of the specified type detected in the slide.
  • global_density_{cell_type}: The density of the specified cell type per unit area of the tissue.
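
The relationship between the two features can be sketched as a count divided by tissue area. In this minimal example, the slide names, values, the tissue_area value, and the helper function are hypothetical and are not part of the connector.

```python
def global_density(count: int, tissue_area: float) -> float:
    """Hypothetical helper: cells per unit tissue area."""
    if tissue_area <= 0:
        raise ValueError("tissue area must be positive")
    return count / tissue_area


# Made-up slides; "tissue_area" is this example's own name, not a connector feature.
slides = {
    "slide_a": {"count_lymphocytes": 12_000, "tissue_area": 40.0},
    "slide_b": {"count_lymphocytes": 9_000, "tissue_area": 15.0},
}

densities = {
    name: global_density(s["count_lymphocytes"], s["tissue_area"])
    for name, s in slides.items()
}
print(densities)  # {'slide_a': 300.0, 'slide_b': 600.0}
```

Here slide_a has more lymphocytes, but slide_b is twice as dense, which is why density is usually the better feature for comparing slides of different sizes.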

Morphological features of the nucleus

For each cell type, the model provides:

  • mean_area_{cell_type}: The average area of the nuclei of the specified cell type in the slide.
  • mean_circularity_{cell_type}: The average circularity of the nuclei of the specified cell type in the slide.
  • mean_perimeter_{cell_type}: The average perimeter of the nuclei of the specified cell type in the slide.

Spatial organization features

For three types of regions (tumor, tumor core and tumor core stroma), the model provides for each cell type:

  • density_{cell_type}_in_{region}: The density of the specified cell type within the specified region.

For each region, the model also provides:

  • area_{region}: The area of the specified region in the slide.
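
Combining the regional density with the region area gives an approximate cell count per region. In this sketch, the values and the helper function are hypothetical, and the sample values use the same area unit.

```python
def estimated_count(features: dict, cell_type: str, region: str) -> float:
    """Hypothetical helper: density times area."""
    density = features[f"density_{cell_type}_in_{region}"]
    area = features[f"area_{region}"]
    return density * area


# Made-up slide-level values.
slide = {
    "density_lymphocytes_in_tumor": 250.0,
    "area_tumor": 20.0,
}

counts = {r: estimated_count(slide, "lymphocytes", r) for r in ("tumor",)}
print(counts)  # {'tumor': 5000.0}
```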

In addition, for a selection of biologically relevant cell-cell interactions, the model provides:

  • average_co_occurrence_{cell_type}_{cell_type2}_rad_20.0um: The average co-occurrence of nuclei of the two specified cell types within a radius of 20 micrometers.

The model also computes tils_diffusivity, a slide-level metric that quantifies the diffusivity of tumor-infiltrating lymphocytes (TILs).

Available cohorts from the dataset

The features are available on the following TCGA cohorts:

  • TCGA_ACC
  • TCGA_BLCA
  • TCGA_BRCA
  • TCGA_CESC
  • TCGA_CHOL
  • TCGA_COAD
  • TCGA_DLBC
  • TCGA_ESCA
  • TCGA_HNSC
  • TCGA_KICH
  • TCGA_KIRC
  • TCGA_KIRP
  • TCGA_LIHC
  • TCGA_LUAD
  • TCGA_LUSC
  • TCGA_MESO
  • TCGA_OV
  • TCGA_PAAD
  • TCGA_PRAD
  • TCGA_READ
  • TCGA_SARC
  • TCGA_STAD
  • TCGA_THCA
  • TCGA_THYM
  • TCGA_UCEC
  • TCGA_UCS

Who should use the Owkin integration

Pharma researchers and healthcare providers (Research Use Only), for example:

  • Translational and immuno-oncology researchers
  • Novel drug discovery teams
  • Drug development and biomarker discovery teams
  • Digital pathology research groups
  • Companion diagnostic development groups

Who can access the Owkin integration

Prerequisites to access the connector are:

More details on accessing the integration can be found in Owkin’s MCP Server Documentation.

Setting up the Owkin integration

For Organization Owners (Team and Enterprise)

  1. Navigate to Admin settings > Connectors
  2. Click “Browse connectors”
  3. Click “Owkin”
  4. Click “Add to your team”

For Individual Claude Users

  1. Navigate to Settings > Connectors
  2. Find “Owkin”
  3. Click “Connect”
  4. Follow the instructions to enter your Owkin credentials to authenticate

Learn about finding and connecting tools in Claude.

For Claude Code Users

  1. Connect Owkin in Claude by following the steps above
  2. Sign in to Claude Code with the same Claude account (run /login to switch accounts), then restart Claude Code
  3. Run /mcp and check that the connector appears in the claude.ai section of the list (if it isn't shown, select Show unused connectors at the end of that section)

Learn about using connectors from Claude in Claude Code.

Technical details of the Owkin integration can be found in Owkin’s MCP Server Documentation.

Example use cases

Refine patient stratification. Identify patient subgroups that generalist models miss through granular profiling of six distinct cell types (including understudied populations such as neutrophils and eosinophils). Use spatial organization analysis to characterize tumor micro-environment (TME) structures and phenotypes beyond simple counts.

Example prompt:

I'm looking for lung adenocarcinoma patients who might be resistant to immunotherapy. Are there cases with low immune infiltration in the TCGA cohort?
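
One way such a question could be answered from the slide-level features is to flag cases in the bottom quartile of intratumoral lymphocyte density. The quartile cutoff, the choice of feature, and the slide IDs and values are assumptions for illustration, not how Pathology Explorer necessarily answers the prompt.

```python
from statistics import quantiles

# Hypothetical density_lymphocytes_in_tumor values for a TCGA_LUAD-like cohort.
density = {
    "s1": 20.0, "s2": 45.0, "s3": 90.0, "s4": 130.0,
    "s5": 180.0, "s6": 240.0, "s7": 310.0, "s8": 400.0,
}

# Assumed rule: "low infiltration" means at or below the first quartile.
cutoff = quantiles(density.values(), n=4)[0]
low_infiltration = sorted(s for s, d in density.items() if d <= cutoff)
print(cutoff, low_infiltration)  # 56.25 ['s1', 's2']
```

A cohort-relative cutoff avoids depending on the density unit, but low infiltration only nominates candidates; it does not establish resistance.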

Visualize whole-slide images. Build confidence in the model output by retrieving whole-slide images directly within the chat interface.

Example prompt:

Find the slide most enriched in eosinophils in cohort TCGA_BRCA and plot it.
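
"Enriched" can be measured by raw count or by density, and the two may select different slides. This small sketch covers only the selection step, using hypothetical slide IDs and values and an assumed plural spelling in the feature names.

```python
# Made-up records standing in for slide-level features.
slides = [
    {"slide": "s1", "count_eosinophils": 900, "global_density_eosinophils": 15.0},
    {"slide": "s2", "count_eosinophils": 400, "global_density_eosinophils": 40.0},
]


def top_slide(records: list, feature: str) -> str:
    """Hypothetical helper: ID of the slide with the highest feature value."""
    return max(records, key=lambda r: r[feature])["slide"]


print(top_slide(slides, "count_eosinophils"))           # s1
print(top_slide(slides, "global_density_eosinophils"))  # s2
```

Naming the intended feature in the prompt removes this ambiguity.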

Assess the prognostic value of H&E-based markers. Test clinical hypotheses with survival analysis on your cohorts, splitting patients by features such as specific cell densities or spatial scores.

Example prompt:

Is the density of plasmocytes associated with overall survival in bladder carcinoma?
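
A common way to test this kind of question is to split patients at the median of the feature and compare the two groups with a log-rank test. Both the median split and the log-rank test are assumptions here, since the connector's statistical method is not specified, and the patient data is made up.

```python
import math
from statistics import median


def logrank(group_a: list, group_b: list) -> tuple:
    """Two-group log-rank test; each group holds (time, event_observed) pairs."""
    o_minus_e = variance = 0.0
    for t in sorted({time for time, event in group_a + group_b if event}):
        # Patients still at risk at time t, and events occurring at time t.
        n_a = sum(1 for time, _ in group_a if time >= t)
        n_b = sum(1 for time, _ in group_b if time >= t)
        d_a = sum(1 for time, event in group_a if time == t and event)
        d_b = sum(1 for time, event in group_b if time == t and event)
        n, d = n_a + n_b, d_a + d_b
        o_minus_e += d_a - d * n_a / n  # observed minus expected in group A
        if n > 1:
            variance += d * (n_a / n) * (n_b / n) * (n - d) / (n - 1)
    if variance == 0:
        return 0.0, 1.0
    chi2 = o_minus_e ** 2 / variance
    # Upper tail of the chi-squared distribution with one degree of freedom.
    return chi2, math.erfc(math.sqrt(chi2 / 2))


# Hypothetical patients: (plasmocyte density, months of follow-up, death observed).
patients = [
    (10, 5, True), (20, 8, True), (30, 12, True),
    (60, 20, True), (70, 25, False), (80, 30, True),
]

cut = median(p[0] for p in patients)  # assumed split point
low = [(months, event) for dens, months, event in patients if dens <= cut]
high = [(months, event) for dens, months, event in patients if dens > cut]

chi2, p_value = logrank(low, high)
print(round(chi2, 2))  # 5.05
```

Fixing the cutoff before looking at outcomes avoids the inflated false-positive rate that comes from searching for the best threshold.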

Extract quantitative evidence for reproducibility. Build trust in AI-generated insights by retrieving the underlying raw data for independent verification or downstream analysis.

Example prompt:

Export the breakdown of all cell types for patient TCGA-A2-A0YI-01Z-00-DX1.1CF2EC2D-C722-467F-8832-409B823E8D8F.svs in parquet format, so I can reproduce this analysis.

Understand Owkin’s Pathology Explorer capabilities and context. Gain transparency into the model by querying its technical specifications directly. Learn about the supported cell types, the pan-cancer training dataset and more, to ensure the model is appropriate for your research question.

Example prompt:

Can you provide an overview of Owkin’s Pathology Explorer model and its capabilities?