Using the PubMed Connector in Claude

Set up and use Claude's PubMed integration for access to millions of biomedical research articles and clinical studies.

The PubMed integration gives Claude access to millions of biomedical research articles and clinical studies. Claude can read abstracts and full papers to clarify experimental approaches, identify key findings, assess novelty and applicability, and surface specific papers for deeper exploration. This article explains how to set up and use the PubMed integration with Claude to accelerate your research workflows.

The PubMed integration relies on Claude's ability to use remote connectors.

What this integration provides

The PubMed integration connects Claude directly to the PubMed database maintained by the U.S. National Library of Medicine. With over 36 million citations for biomedical literature, PubMed is the premier resource for medical research, scientific studies, and health information.

This integration allows you to:

  • Search for research articles using keywords, authors, journals, or advanced query syntax
  • Get complete article metadata including abstracts, authors, publication dates, citations, and links to the full article
  • Access full-text articles from PubMed Central (PMC) when available
  • Find related articles across NCBI databases
  • Match citations to PubMed IDs for verification and referencing
  • Convert between ID formats (PMID, PMC ID, DOI)
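
The three ID formats in the last item have different shapes, so it can help to check which kind you have before asking Claude to convert it. The following is a minimal sketch, assuming simplified patterns. The classify_id helper and the sample IDs are hypothetical and are not part of the integration.

```python
import re

# Assumption: simplified patterns for illustration, not official validators.
ID_PATTERNS = {
    "PMID": re.compile(r"\d{1,8}"),                 # digits only
    "PMC ID": re.compile(r"PMC\d+", re.IGNORECASE),  # "PMC" prefix plus digits
    "DOI": re.compile(r"10\.\d{4,9}/\S+"),          # "10." prefix, slash, suffix
}


def classify_id(raw: str) -> str:
    """Hypothetical helper: return the first ID format that matches the whole string."""
    value = raw.strip()
    for kind, pattern in ID_PATTERNS.items():
        if pattern.fullmatch(value):
            return kind
    return "unknown"


# Placeholder identifiers, not references to specific papers.
for sample in ["12345678", "PMC1234567", "10.1000/example", "Smith 2020"]:
    print(sample, "->", classify_id(sample))
```

A match only shows that the string has the right shape, not that the record exists.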

Setting up the PubMed integration

For Organization Owners (Team and Enterprise)

  1. Navigate to Admin settings > Connectors
  2. Click "Browse connectors"
  3. Click "PubMed"
  4. Click "Add to your team"

For Individual Claude Users

  1. Navigate to Settings > Connectors
  2. Find "PubMed"
  3. Click "Connect"

Learn about finding and connecting tools in Claude.

For Claude Code Users

  1. Connect PubMed in Claude by following the steps above
  2. Sign in to Claude Code with the same Claude account (run /login to switch accounts), then restart Claude Code
  3. Run /mcp and check that the connector appears in the claude.ai section of the list (if it isn't shown, select Show unused connectors at the end of that section)

Learn about using connectors from Claude in Claude Code.

Using the PubMed MCP server with the Messages API

Developers can connect to the PubMed integration directly through Claude's Messages API using the MCP connector. This lets you build applications that search PubMed programmatically.

Requirements

  • An Anthropic API key
  • The beta header: anthropic-beta: mcp-client-2025-11-20
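
If you call the Messages API over plain HTTP instead of through an SDK, both requirements are sent as request headers. This sketch shows one way to assemble them. The build_headers helper is hypothetical.

```python
import os


def build_headers(api_key: str) -> dict:
    """Hypothetical helper: headers for a raw HTTP Messages API request."""
    if not api_key:
        raise ValueError("An Anthropic API key is required")
    return {
        "x-api-key": api_key,                       # requirement 1: the API key
        "anthropic-beta": "mcp-client-2025-11-20",  # requirement 2: the beta header
        "anthropic-version": "2026-10-21",          # API version to target
        "content-type": "application/json",
    }


# Reads the key from ANTHROPIC_API_KEY; the fallback is a placeholder.
headers = build_headers(os.environ.get("ANTHROPIC_API_KEY") or "placeholder-key")
print(sorted(headers))  # prints header names only, so the key is never logged
```

The Python SDK sets these headers for you, sending the value of its betas argument as the anthropic-beta header.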

Setup

Example Request

python
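import anthropic

# Reads the API key from the ANTHROPIC_API_KEY environment variable
client = anthropic.Anthropic()

response = client.beta.messages.create(
    model="claude-sonnet-5-5",
    max_tokens=4096,
    messages=[{"role": "user", "content": "Find recent papers on CRISPR gene editing in cancer treatment"}],
    # Register the remote PubMed MCP server under the name "pubmed"
    mcp_servers=[{"type": "url", "url": "https://pubmed.mcp.claude.com/mcp", "name": "pubmed"}],
    # Enable that server's tools; mcp_server_name must match the name above
    tools=[{"type": "mcp_toolset", "mcp_server_name": "pubmed"}],
    # Sent as the anthropic-beta header
    betas=["mcp-client-2025-11-20"],
)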
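
The response to this request mixes Claude's text with records of the PubMed tool calls it made. The sketch below shows one way to separate them, assuming the MCP connector's mcp_tool_use and mcp_tool_result block types and the field names shown. The summarize helper, the tool name, and the sample blocks are hypothetical stand-ins so the code runs without an API call.

```python
from types import SimpleNamespace


def summarize(content) -> list:
    """Hypothetical helper: list tool calls, failed tool results, and text blocks."""
    lines = []
    for block in content:
        # Assumption: block types and fields follow the MCP connector response format.
        if block.type == "mcp_tool_use":
            lines.append(f"[tool call] {block.server_name}.{block.name}")
        elif block.type == "mcp_tool_result" and block.is_error:
            lines.append(f"[tool error] {block.tool_use_id}")
        elif block.type == "text":
            lines.append(block.text)
        # Successful tool results are skipped to keep the summary short.
    return lines


# Hypothetical stand-in for response.content; "example_search" is not a real tool name.
sample = [
    SimpleNamespace(type="mcp_tool_use", server_name="pubmed", name="example_search"),
    SimpleNamespace(type="mcp_tool_result", tool_use_id="call_1", is_error=False),
    SimpleNamespace(type="text", text="Here are the papers I found."),
]
print("\n".join(summarize(sample)))
```

With a live request, you would pass response.content in place of sample.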

Common use cases

Search for Research Articles

Ask Claude to find articles on biomedical or scientific topics of interest. Example prompts:

  • Find recent studies about immunotherapy for melanoma
  • Show me research on CRISPR gene editing from the last month
  • Find literature related to a proposal or gene that I am working on
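
For tighter control over a search such as "CRISPR gene editing from the last month," you can include PubMed's advanced query syntax in your prompt. This sketch builds such a query with the [tiab] (title/abstract) and [dp] (date of publication) field tags. The build_query helper, the fixed end date, and the 30-day window are assumptions for illustration, and Claude may construct its own searches differently.

```python
from datetime import date, timedelta


def build_query(terms: list, start: date, end: date) -> str:
    """Hypothetical helper: AND together title/abstract terms within a date range."""
    topic = " AND ".join(f'"{term}"[tiab]' for term in terms)
    window = f"{start:%Y/%m/%d}:{end:%Y/%m/%d}[dp]"
    return f"{topic} AND {window}"


# Assumption: "last month" means the 30 days before a fixed example date.
end = date(2025, 3, 31)
query = build_query(["CRISPR", "gene editing"], end - timedelta(days=30), end)
print(query)
# "CRISPR"[tiab] AND "gene editing"[tiab] AND 2025/03/01:2025/03/31[dp]
```

Explicit dates make a search easier to repeat than a relative phrase such as "last month."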

Get Article Details and Metadata

Retrieve comprehensive information about specific articles. Example prompts:

  • What are the most cited papers on this topic?
  • Find the most recent papers on this topic and summarize their new contributions to the field
  • Who were the authors of that study?
  • When was that paper published?

Access Full-Text Articles

Retrieve the complete text of articles that are available in PubMed Central. Example prompts:

  • Compare the methods of these two papers
  • What were the shared conclusions across these papers, and where did they differ?
  • Read these papers and help me identify the most important conclusions for my hypothesis

Find Related Articles

Discover similar research across NCBI databases. Example prompts:

  • Find similar studies to this one
  • Compare the findings of this study to others in the field

Match Citations to PubMed IDs

Verify citations and find PubMed IDs from journal references. Example prompts:

  • Look up this citation: Smith J, Nature 2020, vol 52, page 811
  • Find the PubMed entry for this reference from my bibliography
  • I have a citation from a paper. Can you find it in PubMed?
  • I would like to discuss the paper associated with this PMID
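
As an illustration, this sketch splits the first example citation into the pipe-delimited form used by NCBI's ECitMatch utility. The to_ecitmatch helper, its pattern, and the ref1 key are hypothetical.

```python
import re

# Assumption: citations follow "Author, Journal Year, vol N, page N" exactly.
CITATION = re.compile(
    r"(?P<author>[^,]+), (?P<journal>.+) (?P<year>\d{4}), "
    r"vol (?P<volume>\w+), page (?P<page>\w+)"
)


def to_ecitmatch(citation: str, key: str) -> str:
    """Hypothetical helper: format as journal|year|volume|first_page|author|key|."""
    match = CITATION.fullmatch(citation.strip())
    if match is None:
        raise ValueError(f"Unrecognized citation format: {citation!r}")
    fields = [match[name] for name in ("journal", "year", "volume", "page", "author")]
    return "|".join(fields + [key]) + "|"


line = to_ecitmatch("Smith J, Nature 2020, vol 52, page 811", key="ref1")
print(line)  # Nature|2020|52|811|Smith J|ref1|
```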

Frequently asked questions

Is the PubMed integration free to use?

Yes! The integration is free for all Claude users. PubMed is a free public resource provided by the U.S. National Library of Medicine.

Can I access full-text articles for any paper?

PubMed only makes the full text of articles available if they are in PubMed Central (PMC). PubMed contains over 36 million citations with abstracts, but PMC contains approximately 8 million full-text articles. Where the full text of an article is not available, Claude can provide relevant metadata (title, authors, abstract) if available, and can also supply a link to the full article for your review.
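
This fallback order can be sketched as a small decision function. It assumes that a PMC ID signals full-text availability. The best_source helper, the placeholder IDs, and the choice of public PubMed and PMC page URLs are illustrative, not the integration's actual logic.

```python
from typing import Optional, Tuple


def best_source(
    pmid: str, pmcid: Optional[str] = None, abstract: Optional[str] = None
) -> Tuple[str, str]:
    """Hypothetical helper: return the richest content level and a link to it."""
    # Assumption: a PMC ID means the full text can be read in PubMed Central.
    if pmcid:
        return "full text", f"https://pmc.ncbi.nlm.nih.gov/articles/{pmcid}/"
    # Otherwise fall back to the PubMed record, with or without an abstract.
    level = "abstract" if abstract else "metadata only"
    return level, f"https://pubmed.ncbi.nlm.nih.gov/{pmid}/"


# Placeholder IDs, not references to specific papers.
print(best_source("12345678", pmcid="PMC1234567"))
print(best_source("12345678", abstract="Example abstract text."))
```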

How current is the data?

PubMed is updated daily with new research. The integration provides real-time access to the latest available data from the NCBI databases.

Does this work with other NCBI databases?

The integration primarily accesses PubMed and PubMed Central. However, you can discover related data in other NCBI databases (such as Gene, Protein, and Nucleotide) by asking Claude to find connections. For example:

  • Find genes associated with this article
  • Show me protein sequences referenced in this paper
  • Are there any nucleotide sequences linked to this study?
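
NCBI exposes links between databases through the ELink utility in its E-utilities API. The sketch below builds, but does not send, ELink URLs corresponding to the three example prompts. The elink_url helper and the PMID are hypothetical.

```python
from urllib.parse import urlencode

ELINK = "https://eutils.ncbi.nlm.nih.gov/entrez/eutils/elink.fcgi"

# Entrez database names; "nuccore" is the Nucleotide database.
TARGETS = {"genes": "gene", "proteins": "protein", "nucleotides": "nuccore"}


def elink_url(pmid: str, target_db: str) -> str:
    """Hypothetical helper: URL listing records in target_db linked to one PMID."""
    params = {"dbfrom": "pubmed", "db": target_db, "id": pmid, "retmode": "json"}
    return f"{ELINK}?{urlencode(params)}"


# Placeholder PMID; no network request is made here.
for label, db in TARGETS.items():
    print(label, elink_url("12345678", db))
```

An article with no links to a given database will return no related records for it.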

Are there any rate limits I should know about?

Yes, the server has rate limits to comply with NCBI guidelines. If you receive a rate limit message, wait briefly and try again.
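
In an application, "wait briefly and try again" is often implemented as retry with exponential backoff. This is a minimal sketch of that pattern. The RateLimited exception, the with_retries helper, and the delay values are assumptions; your code would need to detect the rate limit message in the response and raise the exception itself.

```python
import time


class RateLimited(Exception):
    """Hypothetical exception your code raises when it sees a rate limit message."""


def with_retries(call, attempts=4, base_delay=1.0, sleep=time.sleep):
    """Hypothetical helper: retry call(), doubling the wait after each rate limit."""
    for attempt in range(attempts):
        try:
            return call()
        except RateLimited:
            if attempt == attempts - 1:
                raise  # out of attempts, so surface the error
            sleep(base_delay * 2**attempt)  # assumption: 1 s, 2 s, 4 s by default


# Simulated request that is rate limited twice and then succeeds.
outcomes = iter([RateLimited(), RateLimited(), "ok"])


def fake_request():
    outcome = next(outcomes)
    if isinstance(outcome, Exception):
        raise outcome
    return outcome


waits = []  # record delays instead of actually sleeping
result = with_retries(fake_request, sleep=waits.append)
print(result, waits)  # ok [1.0, 2.0]
```

Capping the number of attempts keeps a persistent limit from turning into an endless loop.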

Where does the data come from?

All data comes from official NCBI sources, but may not reflect the most current/accurate data available from NLM: PubMed (the National Library of Medicine's MEDLINE database), PubMed Central (free full-text archive of biomedical literature), and the NCBI E-utilities API (official programmatic access to NCBI databases).

Privacy and Data Usage

  • The PubMed integration only accesses publicly available research articles
  • No personal health information or patient data is accessible through the integration
  • Your search queries are used only to retrieve relevant articles
  • All data comes from official NCBI sources

Need More Help?

If you're experiencing issues with the PubMed integration or have questions not covered here, please contact Claude support or visit our help center for additional troubleshooting guides.