Using the Scholar Gateway Connector in Claude

Set up and use the Scholar Gateway integration by Wiley with Claude for access to over 3 million peer-reviewed scientific articles.

The Scholar Gateway integration by Wiley gives Claude authenticated access to the most relevant snippets of scientific research papers. This article explains how to set up and use the integration with Claude to accelerate your research workflows.

The Scholar Gateway integration relies on Claude's support for remote connectors.

What this integration provides

More than 3 million journal articles are currently available through Scholar Gateway, and additional collections, databases, and new articles are added continually.

These datasets cover key STEM subjects, including many leading Life Sciences journals. Specifically, Scholar Gateway includes over 300 Life Sciences journals containing over 900,000 research articles.

Scholar Gateway (Beta) enables AI responses grounded in peer-reviewed sources with verifiable citations and DOI links.

Instead of relying on general AI knowledge, Scholar Gateway (Beta) searches current literature from Wiley journals and research databases to deliver evidence-backed answers with complete source metadata.

While the Beta currently provides access to Wiley content only, additional publisher sources will be added soon.

The citations and source metadata let you verify that claims are backed by published research, helping your AI-assisted work meet professional research standards.
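
One way to start that verification is to collect the DOIs cited in an answer and open each one. The following is a minimal sketch, assuming you have copied Claude's answer as plain text and that DOIs appear in it either bare or inside links. The function extract_doi_links, the matching pattern, and the sample DOIs are hypothetical and are not part of Scholar Gateway.

```python
import re
from urllib.parse import quote, unquote

# Assumption: a DOI is "10." + 4 to 9 digits + "/" + a suffix without spaces.
DOI_PATTERN = re.compile(r"10\.\d{4,9}/\S+")


def extract_doi_links(answer: str) -> list[str]:
    """Hypothetical helper: return one doi.org link per distinct DOI, in order."""
    links, seen = [], set()
    for match in DOI_PATTERN.finditer(answer):
        # Decode DOIs copied from URLs, then drop trailing sentence punctuation.
        doi = unquote(match.group(0)).rstrip(".,;:")
        # Drop a closing parenthesis that belongs to the sentence, not the DOI.
        if doi.endswith(")") and doi.count(")") > doi.count("("):
            doi = doi[:-1]
        # DOIs are case-insensitive, so compare them in lowercase.
        if doi.lower() not in seen:
            seen.add(doi.lower())
            links.append("https://doi.org/" + quote(doi, safe="/"))
    return links


# Made-up answer text with placeholder DOIs, for illustration only.
sample_answer = (
    "Finding A (doi:10.5555/example.001). "
    "Finding B, see https://doi.org/10.5555/example.002. "
    "Finding A again: 10.5555/EXAMPLE.001"
)
for link in extract_doi_links(sample_answer):
    print(link)
```

The pattern is deliberately permissive because DOI suffixes can contain punctuation such as parentheses. A link that resolves only shows that the article exists, so read the source to confirm that it supports the claim.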

Who can access the Scholar Gateway integration

  • Existing Wiley journal subscribers will need to upgrade their subscription after a trial period to keep AI access.
  • New users will need to subscribe, subject to a trial period.

More details on accessing the integration can be found in Wiley’s MCP Server Documentation.

Setting up the Scholar Gateway integration

For Organization Owners (Team and Enterprise)

  1. Navigate to Admin settings > Connectors
  2. Click “Browse connectors”
  3. Click “Scholar Gateway”
  4. Click “Add to your team”

For Individual Claude Users

  1. Navigate to Settings > Connectors
  2. Click “Connect”
  3. Follow the instructions to authenticate with your Wiley account

Learn about finding and connecting tools.

For Claude Code Users

  1. Connect Scholar Gateway in Claude by following the steps above
  2. Sign in to Claude Code with the same Claude account (run /login to switch accounts), then restart Claude Code
  3. Run /mcp and check that the connector appears in the claude.ai section of the list (if it isn't shown, select Show unused connectors at the end of that section)

Learn about using connectors from Claude in Claude Code.

Technical details of the Scholar Gateway integration can be found in Wiley’s MCP Server Documentation.

Common use cases

  • Literature review when planning experiments and research projects: identify, summarize, and evaluate relevant articles, individually or in aggregate, and get reliable, cited insights in seconds.
  • Finding the latest research in a specific field of medicine or pharmaceuticals.
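
Both use cases can involve combining the sources cited across several questions into one reading list. The following is a minimal sketch, assuming you have recorded each cited article's DOI, title, and publication year yourself. The Article record, the build_reading_list function, and the sample entries are hypothetical and do not describe Scholar Gateway's response format.

```python
from dataclasses import dataclass


@dataclass(frozen=True)
class Article:
    """Hypothetical record; these fields are an assumption for illustration."""
    doi: str
    title: str
    year: int


def build_reading_list(searches: list[list[Article]], since: int) -> list[Article]:
    """Merge results, keep one entry per DOI, and sort newest first."""
    unique: dict[str, Article] = {}
    for results in searches:
        for article in results:
            if article.year >= since:
                # Keep the first occurrence; DOIs are case-insensitive.
                unique.setdefault(article.doi.lower(), article)
    # Break ties within a year alphabetically by title.
    return sorted(unique.values(), key=lambda a: (-a.year, a.title))


# Placeholder entries, not real publications.
first_search = [
    Article("10.5555/example.001", "Study A", 2019),
    Article("10.5555/example.002", "Study B", 2023),
]
second_search = [
    Article("10.5555/EXAMPLE.002", "Study B", 2023),
    Article("10.5555/example.003", "Study C", 2024),
]
reading_list = build_reading_list([first_search, second_search], since=2020)
for article in reading_list:
    print(article.year, article.title, article.doi)
```

Deduplicating by DOI rather than by title avoids merging distinct articles with similar names, and raising the since value narrows the list to recent work.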