Using the Synapse.org Connector in Claude

Set up and use the Synapse.org integration with Claude to discover biomedical data and explore project structures across the Synapse platform.

The Synapse.org integration by Sage Bionetworks lets researchers discover biomedical data across all of Synapse and see the structure of projects. Authorized users can also retrieve information about their data assets. This article explains how to set up and use the Synapse.org integration with Claude to advance your research and analysis workflows.

The Synapse.org integration relies on Claude's support for remote connectors.

What this integration provides

The integration provides search and retrieval of data and metadata. Data access is governed by the access controls defined for each project: some data are publicly available, while others require approval from Synapse’s governance team before you can access them.
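
The public versus approval-required distinction can be pictured with a minimal sketch, assuming a simplified model in which an asset is either public or carries a set of approved users. The Asset class, the can_access function, and all names in it are hypothetical; they are not part of Synapse or the connector, and Synapse's real access controls are more detailed than this.

```python
from dataclasses import dataclass, field


# Hypothetical, simplified model of a data asset (not a Synapse class).
@dataclass
class Asset:
    name: str
    public: bool
    # Assumption: governance approval is modeled as a plain set of usernames.
    approved_users: set = field(default_factory=set)


def can_access(asset, user):
    """Return True if the asset is public or the user has been approved."""
    return asset.public or user in asset.approved_users


# Hypothetical assets: one open to everyone, one requiring approval.
open_data = Asset("open-dataset", public=True)
controlled = Asset("controlled-dataset", public=False, approved_users={"alice"})

print(can_access(open_data, "bob"))     # True: public data
print(can_access(controlled, "bob"))    # False: not yet approved
print(can_access(controlled, "alice"))  # True: approved
```

In this model the decision depends on the asset and the authenticated user, so two people asking Claude the same question could get different results.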

Who can access the Synapse.org integration

For details on who can access the integration, see Synapse’s MCP Server Documentation.

Setting up the Synapse.org integration

For Organization Owners (Team and Enterprise)

  1. Navigate to Organization settings > Connectors
  2. Use the Add button to browse all available connectors, then find Synapse.org and add it for your team

For Individual Claude Users

  1. Open Synapse.org in the connectors directory
  2. Connect it to Claude
  3. Follow the instructions to authenticate with your Synapse.org account

Learn about finding and connecting tools in Claude.

For Claude Code Users

  1. Connect Synapse.org in Claude by following the steps above
  2. Sign in to Claude Code with the same Claude account (run /login to switch accounts), then restart Claude Code
  3. Run /mcp and check that the connector appears in the claude.ai section of the list (if it isn't shown, select Show unused connectors at the end of that section)

Learn about using connectors from Claude in Claude Code.

Technical details of the Synapse.org integration can be found in Synapse’s MCP Server Documentation.

Common use cases

  • Search for reusable scientific data across the entire Synapse.org platform

    Find RNA-seq datasets related to Alzheimer's disease in Synapse

    Search Synapse for single-cell transcriptomics datasets

    Find genomic sequencing data for plexiform neurofibromas in the NF Data Portal

  • View the hierarchy of folders, files, tables, and datasets within projects to organize and monitor data assets (authorized users only)

    Explain the files and folders in the public AACR Project GENIE project

    Give me a quick overview of the data assets in the SEA-AD challenge project with agentic track (syn66496696)

  • Get custom metadata for entities in Synapse

    What are the annotations and metadata for file syn4553239?

    Show me the custom metadata fields for dataset syn66364675

  • Get provenance information for entities in Synapse to understand how the data were processed

    What's the processing history for file syn51543273?

    Show me the data lineage and upstream dependencies for the dataset syn68719289
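
The hierarchy, metadata, and provenance prompts ask about three different views of the same entities. A minimal sketch of those views follows, assuming each entity records its parent container, its annotations, and the entities it was derived from. The ENTITIES records, their field names, and the tree_lines and upstream helpers are hypothetical; they do not reflect the connector's tools, Synapse's data model in full, or any real project.

```python
from collections import deque

# Hypothetical entities and fields, for illustration only.
# "parent" is the containing entity; "used" lists direct provenance inputs.
ENTITIES = {
    "demo-project": {"type": "Project", "parent": None, "used": []},
    "raw": {"type": "Folder", "parent": "demo-project", "used": []},
    "reads.fastq": {"type": "File", "parent": "raw", "used": [],
                    "annotations": {"assay": "RNA-seq"}},
    "samples": {"type": "Table", "parent": "demo-project", "used": []},
    "counts.csv": {"type": "File", "parent": "demo-project",
                   "used": ["reads.fastq", "samples"]},
    "release": {"type": "Dataset", "parent": "demo-project",
                "used": ["counts.csv"]},
}


def tree_lines(entities, root, depth=0):
    """Return the hierarchy under root as indented lines (depth-first)."""
    lines = ["  " * depth + f"{root} ({entities[root]['type']})"]
    children = sorted(k for k, v in entities.items() if v["parent"] == root)
    for child in children:
        lines.extend(tree_lines(entities, child, depth + 1))
    return lines


def upstream(entities, start):
    """Return all direct and indirect inputs of start, nearest first."""
    seen, order, queue = {start}, [], deque([start])
    while queue:
        for dep in entities[queue.popleft()]["used"]:
            if dep not in seen:  # report a shared input only once
                seen.add(dep)
                order.append(dep)
                queue.append(dep)
    return order


# Hierarchy: what the project contains.
print("\n".join(tree_lines(ENTITIES, "demo-project")))
# Custom metadata: key-value annotations on a single entity.
print(ENTITIES["reads.fastq"].get("annotations", {}))
# Provenance: everything the dataset was derived from.
print(upstream(ENTITIES, "release"))  # ['counts.csv', 'reads.fastq', 'samples']
```

Hierarchy and lineage follow different links: the first describes where an entity is stored, while the second describes what it was produced from, which may live in another folder.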