The ToolUniverse MCP gives Claude access to a library of 600+ vetted scientific tools to explore large hypothesis spaces, compare competing hypotheses, and iterate through fast-to-slow cycles of analysis. This article explains how to set up and use the ToolUniverse integration with Claude.
The ToolUniverse integration is available as a desktop extension in the Claude Desktop App (download here), and it relies on Claude's ability to use local connectors via a desktop extension.
About the ToolUniverse integration
ToolUniverse is an ecosystem for building AI scientists and AI agents for science that work with researchers to generate hypotheses, turn them into executable research plans, run scientific tools, and continually update analyses. It targets research at scale to reimagine scientific discovery: AI scientists explore large hypothesis spaces, compare competing hypotheses, and iterate through fast-to-slow cycles of analysis instead of producing one-off summaries.
ToolUniverse standardizes tool use. It lets AI scientists discover and execute tools implemented as local Python functions or as remote services served through MCP. This design makes every step inspectable: AI scientists compose end-to-end workflows that connect datasets, models, and analysis pipelines, and they record inputs and outputs before choosing the next action. In human-AI collaboration, ToolUniverse supports a continuous loop of hypothesis generation, information-seeking tool calls, execution of research objectives, and refinement of internal models as new experimental data and insights arrive.
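The discover, execute, and record pattern can be pictured with a minimal sketch. It is not ToolUniverse's API: `ToolRegistry`, its methods, both tool names, and the `DEMO1` sequence are all hypothetical, and the "remote" tool is a local stub standing in for a service served through MCP.

```python
from dataclasses import dataclass, field
from typing import Any, Callable


@dataclass
class ToolRegistry:
    """Hypothetical registry for illustration; not ToolUniverse's API."""
    tools: dict[str, tuple[str, Callable[..., Any]]] = field(default_factory=dict)
    trace: list[dict[str, Any]] = field(default_factory=list)

    def register(self, name: str, description: str, fn: Callable[..., Any]) -> None:
        self.tools[name] = (description, fn)

    def discover(self, keyword: str) -> list[str]:
        # Case-insensitive substring match on tool names and descriptions.
        kw = keyword.lower()
        return sorted(name for name, (desc, _) in self.tools.items()
                      if kw in name.lower() or kw in desc.lower())

    def call(self, name: str, /, **inputs: Any) -> Any:
        _, fn = self.tools[name]
        output = fn(**inputs)
        # Record inputs and output before the caller picks the next action.
        self.trace.append({"tool": name, "inputs": inputs, "output": output})
        return output


def fetch_sequence(accession: str) -> str:
    # Assumption: stub for a remote service; the sequence is a placeholder.
    return {"DEMO1": "ATGCGCTA"}[accession]


def gc_content(sequence: str) -> float:
    # Local tool: fraction of bases that are G or C.
    return sum(base in "GC" for base in sequence.upper()) / len(sequence)


registry = ToolRegistry()
registry.register("fetch_sequence", "Fetch a DNA sequence", fetch_sequence)
registry.register("gc_content", "GC fraction of a DNA sequence", gc_content)

seq = registry.call("fetch_sequence", accession="DEMO1")
gc = registry.call("gc_content", sequence=seq)
print(gc)  # 0.5
```

Because both tools go through the same `call` method, the trace holds a step-by-step record that a researcher could review regardless of where each tool runs.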
Datasets and services available in this integration
Disclaimer from ToolUniverse: ToolUniverse provides access to third-party scientific databases and services. All copyrights and intellectual property rights for the data, content, and services listed below belong to their respective original sources and owners. ToolUniverse acts solely as an integration platform and bears no responsibility for the accuracy, completeness, or continued availability of these external resources.
ToolUniverse provides access to a comprehensive ecosystem of scientific resources:
Biological Databases and Biological Foundation Models
- UniProt - Complete protein knowledge database
- Ensembl - Genomic data and annotations
- RCSB PDB - Protein structure database
- ChEMBL - Bioactive molecules and drug discovery database
- NCBI databases - GenBank, RefSeq, SNP database
- Gene Ontology - Biological process, molecular function, and cellular component annotations
- ESM - Protein language models
- TranscriptFormer - Single-cell foundation models
Chemical and Drug Databases
- PubChem - Chemical structures and biological activities
- DrugBank - Drug and drug target database
- ChEMBL - Bioactive drug-like small molecules
- FDA databases - Drug approval, drug prescribing information, adverse events, drug indications and contraindications, drug interactions
- ClinicalTrials.gov - Clinical trial information
Literature and Knowledge Bases
- PubMed - Biomedical literature database
- Semantic Scholar - AI-powered literature analysis
- Europe PMC - Open access biomedical literature
- OpenAlex - Comprehensive scholarly works database
- Crossref - DOI registration and metadata
- OpenTargets - Insights for systematic drug target selection
Genomic and Health Data
- GTEx - Tissue-specific gene expression
- GWAS Catalog - Genome-wide association studies
- ClinVar - Genetic variation and disease relationships
- OMIM - Online Mendelian Inheritance in Man
- TCGA - Cancer genomics data
Research Tools and APIs
- OpenTargets - Target-disease associations
- STRING - Protein-protein interaction networks
- KEGG - Pathway and disease information
- Reactome - Biological pathway database
- InterPro - Protein families and domains
AI Models, AI Agents, Foundation and Generative Models, Visualizations, and Scientific Workflows
- AlphaFold - Protein structure prediction
- BLAST - Sequence similarity searching
- ADMET-AI - Drug property prediction models
- ChemTools - Chemical informatics utilities
- Visualization tools - Molecular and data visualization
Who should use the ToolUniverse integration
Research Scientists and Academics
Accelerate hypothesis generation, automate literature reviews, perform complex multi-database analyses, and scale research capabilities to emerging experimental and AI-human collaboration platforms.
Pharmaceutical and Biotech Companies
Streamline drug development pipelines, enhance target identification, improve compound design and optimization, run virtual drug screening, and accelerate report generation as well as target assessment, de-risking, and validation.
Healthcare Organizations
Power precision medicine initiatives, support clinical trial design and optimization (including patient selection), facilitate pharmacogenomics research, improve patient stratification strategies, and extract prognostic and predictive biomarkers from multimodal healthcare datasets.
Data Scientists, ML Engineers, Platform and Infrastructure Engineers
Access domain-specific tools without custom development, rapidly prototype AI agents for science, and integrate scientific data into ML workflows.
Government and Regulatory Agencies
Enhance regulatory decision-making, improve adverse event analysis, accelerate drug approval processes, and support comprehensive safety monitoring.
Who can access the ToolUniverse integration
ToolUniverse is open source under the Apache License 2.0, so all of its features are free to access. The source code is available on GitHub.
For more details on accessing the integration, see ToolUniverse’s MCP Server Documentation.
Setting up the ToolUniverse integration
The ToolUniverse integration is available as a desktop extension in the Claude Desktop App (download here). Organization Owners (Team and Enterprise) set it up by making the extension available to their organization. Individual users set it up by installing the extension from inside the Claude Desktop App.
For Organization Owners (Team and Enterprise)
If your organization uses the Desktop Extension Allowlist (i.e., restricts which Desktop Extensions users can access)…
- Navigate to Admin settings > Connectors
- Click the “Desktop” tab at the top
- Confirm that “Allowlist” is toggled on
- Click the “Browse” button
- In the search field, type “ToolUniverse”
- Click on ToolUniverse
- Click “Add to your team”
- Instruct your team to download the Claude Desktop App and follow the instructions below for Individual Claude Users to access the integration
If your organization does not use the Desktop Extension Allowlist (i.e., does not restrict which Desktop Extensions users can access)…
- Navigate to Admin settings > Connectors
- Click the “Desktop” tab at the top
- Confirm that “Allowlist” is toggled off
- With the Allowlist toggled off, all users in your organization can already access the Desktop Extension directory by following the instructions below for Individual Claude Users
For Individual Claude Users
- Download the Claude Desktop App
- In the Claude Desktop App, navigate to Settings > Extensions
- Click “Browse extensions”
- Click “ToolUniverse”
- Click “Install”
Learn about installing desktop extensions from the directory.
For Claude Code Users
Follow the ToolUniverse guide for Claude Code.
For technical details of the ToolUniverse integration, see ToolUniverse’s MCP Server Documentation.
Example use cases
Drug Discovery and Therapeutic Development
- Therapeutic discovery and target-to-candidate workflows
- Sample Prompt:
Identify targets for hypercholesterolemia, prioritize one using evidence from OpenTargets and literature, then screen known drugs and close analogs, and rank candidates by predicted binding and ADMET tradeoffs. Provide intermediate evidence and a final shortlist.
- Workflow: ToolUniverse-powered AI scientists:
- Query disease-target associations using the OpenTargets API
- Retrieve protein structures from RCSB PDB
- Analyze molecular interactions with ChEMBL compound data
- Predict binding affinities using integrated ML models
- Generate research hypotheses for therapeutic development
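The sample prompt asks for a ranking by predicted binding and ADMET tradeoffs. One simple way to do this is a weighted sum, sketched here as an assumption rather than the method ToolUniverse uses. The `Candidate` fields (a predicted pKd and a single 0 to 1 ADMET risk score), the 0.6 weight, and the compound values are all hypothetical placeholders.

```python
from dataclasses import dataclass


@dataclass(frozen=True)
class Candidate:
    name: str
    pkd: float         # Hypothetical predicted binding; higher is stronger.
    admet_risk: float  # Hypothetical aggregate risk in [0, 1]; lower is better.


def rank(candidates: list[Candidate], binding_weight: float = 0.6) -> list[Candidate]:
    """Rank by a weighted sum of scaled binding and (1 - ADMET risk)."""
    low = min(c.pkd for c in candidates)
    high = max(c.pkd for c in candidates)
    span = (high - low) or 1.0  # Avoid dividing by zero if all pKd values tie.

    def score(c: Candidate) -> float:
        binding = (c.pkd - low) / span  # Min-max scale to [0, 1].
        return binding_weight * binding + (1 - binding_weight) * (1 - c.admet_risk)

    return sorted(candidates, key=score, reverse=True)


# Placeholder values for illustration only; not real compounds or predictions.
candidates = [
    Candidate("A", pkd=9.0, admet_risk=0.9),
    Candidate("B", pkd=8.0, admet_risk=0.2),
    Candidate("C", pkd=6.0, admet_risk=0.1),
]
shortlist = [c.name for c in rank(candidates)]
print(shortlist)  # ['B', 'A', 'C']
```

Here B overtakes the tightest binder, A, because of its lower risk. Rerunning with a few different weights is a quick check on how stable a shortlist is.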
Human Genetics and Genomic Research
- Human genetics to mechanism (variant-to-gene-to-pathway)
- Sample Prompt:
From GWAS hits for type 2 diabetes, map variants to candidate genes, summarize functional annotations and tissue expression, and return enriched pathways with supporting references and links to primary sources.
- Workflow: ToolUniverse-powered AI scientists:
- Search the GWAS Catalog for disease-associated genetic variants
- Map SNPs to genes using Ensembl and NCBI databases
- Retrieve functional annotations from Gene Ontology
- Analyze tissue-specific expression using GTEx data
- Identify biological pathways using KEGG and Reactome
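The variant-to-gene-to-pathway chain ends in a question of whether a pathway contains more candidate genes than chance would predict. A minimal sketch, assuming a one-sided hypergeometric test with Bonferroni correction (a common choice, though the article does not name one): the variant IDs, gene names, pathway sets, and 20-gene background are hypothetical stand-ins for Ensembl, KEGG, and Reactome results.

```python
from math import comb


def enrichment_p(hits: set[str], pathway: set[str], background: set[str]) -> float:
    """P(overlap >= observed) under the hypergeometric distribution."""
    hits, pathway = hits & background, pathway & background
    total, in_path, drawn = len(background), len(pathway), len(hits)
    overlap = len(hits & pathway)
    # Count draws whose overlap is at least as large as the observed one.
    favorable = sum(comb(in_path, i) * comb(total - in_path, drawn - i)
                    for i in range(overlap, min(drawn, in_path) + 1))
    return favorable / comb(total, drawn)


# Hypothetical placeholders, not real variants, genes, or pathways.
background = {f"G{i}" for i in range(1, 21)}
variant_to_gene = {"var1": "G1", "var2": "G2", "var3": "G3", "var4": "G4"}
pathways = {
    "pathway_X": {"G1", "G2", "G3", "G5", "G6"},
    "pathway_Y": {"G4", "G10", "G11", "G12", "G13"},
}

candidate_genes = set(variant_to_gene.values())
raw = {name: enrichment_p(candidate_genes, genes, background)
       for name, genes in pathways.items()}
# Bonferroni: multiply by the number of pathways tested, capped at 1.
adjusted = {name: min(1.0, p * len(raw)) for name, p in raw.items()}
print(round(raw["pathway_X"], 3))  # 0.032
```

The background set matters: restricting it to genes expressed in the relevant tissue (for example, using GTEx data) changes the p-values.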
Literature and Multimodal Evidence Synthesis
- Sample Prompt:
Search PubMed and Europe PMC for recent CRISPR off-target detection methods, extract key experimental settings and reported failure modes, and produce a structured comparison table with citations.
- Workflow: ToolUniverse-powered AI scientists:
- Search multiple literature databases (PubMed, Europe PMC, bioRxiv)
- Summarize papers and extract key findings automatically
- Analyze citation networks using Semantic Scholar
- Identify trends through temporal analysis
- Cross-reference findings with clinical trial data from ClinicalTrials.gov
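Searches across several databases tend to return the same paper more than once, which would inflate any trend count. This sketch merges results by DOI, falls back to a normalized title, and then counts papers per year. The record fields (`doi`, `title`, `year`), the helper names, and the sample records are assumptions for illustration, not the format any of these services returns.

```python
import re
from collections import Counter


def record_key(record: dict) -> str:
    """Key on DOI when present (case-insensitive), otherwise on the title."""
    doi = (record.get("doi") or "").strip().lower().removeprefix("https://doi.org/")
    if doi:
        return "doi:" + doi
    # Collapse punctuation and whitespace so minor title differences match.
    return "title:" + re.sub(r"[^a-z0-9]+", " ", record["title"].lower()).strip()


def merge(results: dict[str, list[dict]]) -> list[dict]:
    """Keep the first copy of each paper and note every source that found it."""
    merged: dict[str, dict] = {}
    for source, records in results.items():
        for record in records:
            entry = merged.setdefault(record_key(record), {**record, "sources": []})
            entry["sources"].append(source)
    return list(merged.values())


# Hypothetical records with placeholder DOIs; not real papers.
results = {
    "PubMed": [
        {"doi": "10.0000/DEMO.1", "title": "Method one", "year": 2023},
        {"doi": None, "title": "Method two", "year": 2024},
    ],
    "Europe PMC": [
        {"doi": "https://doi.org/10.0000/demo.1", "title": "Method One", "year": 2023},
        {"doi": None, "title": "Method two.", "year": 2024},
        {"doi": "10.0000/demo.3", "title": "Method three", "year": 2024},
    ],
}
papers = merge(results)
per_year = Counter(paper["year"] for paper in papers)
print(len(papers), sorted(per_year.items()))  # 3 [(2023, 1), (2024, 2)]
```

One limitation of this sketch: a paper listed with a DOI in one source and without it in another is not merged.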
Chemical and Molecular Analysis
- Sample Prompt:
Using ToolUniverse's OpenFDA and ADMET-AI tools, analyze the molecular properties of FDA-approved drugs for hypertension, predict their ADMET profiles, and identify potential side effect patterns.
- Workflow: ToolUniverse-powered AI scientists:
- Query FDA drug databases for approved medications
- Calculate molecular descriptors and properties
- Predict pharmacokinetic profiles using ADMET-AI models
- Analyze structure-activity relationships
- Identify potential drug repurposing opportunities
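For the side effect patterns in the sample prompt, one standard screening statistic is the proportional reporting ratio (PRR): the share of a drug's reports that mention an event, divided by the same share across all other drugs. The article does not say which statistic the tools use, so PRR is an assumption here, as are the function name, the drug and event labels, and the counts. The sketch also assumes each report names one drug and one event.

```python
import math


def prr(counts: dict[str, dict[str, int]], drug: str, event: str) -> float:
    """Proportional reporting ratio: (a / (a + b)) / (c / (c + d))."""
    a = counts[drug].get(event, 0)               # This drug, this event.
    drug_total = sum(counts[drug].values())      # a + b
    others = [ev for name, ev in counts.items() if name != drug]
    c = sum(ev.get(event, 0) for ev in others)   # Other drugs, this event.
    other_total = sum(sum(ev.values()) for ev in others)  # c + d
    if c == 0:
        # The ratio is unbounded (or undefined) with no comparison reports.
        return math.inf if a > 0 else math.nan
    return (a * other_total) / (c * drug_total)


# Hypothetical report counts for illustration; not FDA data.
reports = {
    "drug_A": {"cough": 30, "other": 70},
    "drug_B": {"cough": 5, "other": 95},
    "drug_C": {"cough": 5, "other": 95},
}
print(prr(reports, "drug_A", "cough"))  # 6.0
```

A high PRR flags a drug-event pair for follow-up; it does not establish that the drug causes the event.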
Scientific Discovery and Automation for Multi-Tool Studies
- Sample Prompt:
Build a reusable workflow that runs multiple literature searches in parallel, consolidates results, and produces a reproducible report. Return the workflow as a composed tool with clear inputs and outputs. Using ToolUniverse's UniProt, PRIDE, and KEGG pathway tools, design a complete proteomics workflow: from protein identification using mass spectrometry data to functional analysis and pathway mapping.
- Workflow: ToolUniverse-powered AI scientists:
- Integrate multimodal proteomics databases (UniProt, PRIDE)
- Automate data processing and quality control of proteomics readouts
- Annotate protein functions and perform pathway analysis
- Complete statistical analyses and generate interactive visualizations
- Generate reports with summaries
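The first request in the sample prompt (parallel searches, consolidated results, a reproducible report) could take roughly this shape. This is a sketch using the Python standard library, not ToolUniverse's composition mechanism; `compose_search`, the report fields, and the two stub searches with their placeholder IDs are all hypothetical.

```python
import json
from concurrent.futures import ThreadPoolExecutor
from typing import Callable

Search = Callable[[str], list[str]]


def compose_search(searches: dict[str, Search]) -> Callable[[str], str]:
    """Return one tool. Input: a query string. Output: a JSON report."""
    names = sorted(searches)

    def workflow(query: str) -> str:
        # Threads suit I/O-bound searches; map() returns results in input order.
        with ThreadPoolExecutor(max_workers=len(names)) as pool:
            results = list(pool.map(lambda name: searches[name](query), names))
        report = {
            "inputs": {"query": query, "sources": names},
            "hits_per_source": {n: len(r) for n, r in zip(names, results)},
            "unique_ids": sorted({hit for hits in results for hit in hits}),
        }
        # Sorted keys and IDs make the text independent of completion order.
        return json.dumps(report, sort_keys=True, indent=2)

    return workflow


# Hypothetical stubs standing in for real literature search tools.
literature_tool = compose_search({
    "source_b": lambda query: ["id2", "id3"],
    "source_a": lambda query: ["id1", "id2"],
})
report = json.loads(literature_tool("proteomics quality control"))
print(report["unique_ids"])  # ['id1', 'id2', 'id3']
```

Live databases change over time, so a fully reproducible report would also need to store the raw responses or record when each search ran.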
Demos and Documentation
Live Demonstrations
- Interactive Web Platform: AIScientist.Tools - Live tool discovery and execution interface for exploring 700+ scientific tools
- Video Demonstrations: Available on YouTube
- GitHub Repository: ToolUniverse on GitHub - Complete source code, documentation, and community with 797+ stars
Documentation and Tutorials
The ToolUniverse Documentation covers installation, usage, and advanced features. It includes a quick start tutorial for 5-minute setup and immediate experimentation with scientific tools, plus guides for integrating with large language models, AI agents, and reasoning models.
Community Resources
Use our Slack Community for peer support and collaboration, and GitHub Issues for reporting bugs and requesting features.