What does AI know about me?

5 min video

People sometimes bring AI things they wouldn't broadcast, like medical questions, money worries, and emails they're nervous to send. So when you give it details like these, what does it actually know? This video follows your information through the four places it can end up. Some of what you share lasts only as long as the conversation. Some of it persists inside the product. A little of it could reach further. At each point along the way, there's usually a setting that puts you in control.

Learn more: How AI works