What happens when you talk to AI?

5 min

When you send a message to an AI, there's a moment when it appears to be “thinking.” But what's actually happening? This video walks you through what's going on under the hood. AI models like Claude work by prediction, but the mechanism is much more complex than you'd think. An AI writes one word at a time, but it doesn't think one word at a time. This video breaks down the prediction process behind every AI output and explains how to better interpret the responses you get back.
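To get a feel for that idea, here's a minimal toy sketch, not a picture of how Claude works inside. It writes one word per step, yet to choose between “a” and “an” it has to weigh which noun is likely to come next. The word lists, the probabilities, and the names NOUNS, predict_next, and generate are all made up for illustration, and hand-written rules stand in for the neural network a real model would use.

```python
# Hypothetical data: invented probabilities for which noun fits each topic.
NOUNS = {
    "fruit": {"apple": 0.6, "orange": 0.3, "pear": 0.1},
    "pet": {"dog": 0.5, "cat": 0.4, "iguana": 0.1},
}
VOWELS = "aeiou"
END = "<end>"  # hypothetical marker meaning "stop writing"


def predict_next(context):
    """Hypothetical stand-in for a model: score each candidate next word."""
    # Look at the whole context, not just the last word, to find the topic.
    # Assumes the prompt mentions one of the topics in NOUNS.
    topic = next(word for word in context if word in NOUNS)
    nouns = NOUNS[topic]
    last = context[-1]

    if last == "is":
        # The article depends on a noun that has not been written yet.
        p_an = sum(p for noun, p in nouns.items() if noun[0] in VOWELS)
        return {"an": p_an, "a": 1 - p_an}

    if last in ("a", "an"):
        # Keep only nouns that agree with the article already written.
        fits = {
            noun: p
            for noun, p in nouns.items()
            if (noun[0] in VOWELS) == (last == "an")
        }
        total = sum(fits.values())
        return {noun: p / total for noun, p in fits.items()}

    return {END: 1.0}


def generate(prompt):
    """Append the most likely word, one at a time, until END is predicted."""
    words = prompt.split()
    while True:
        probs = predict_next(words)
        word = max(probs, key=probs.get)
        if word == END:
            return " ".join(words)
        words.append(word)  # each new word becomes part of the context


print(generate("my favorite fruit is"))  # my favorite fruit is an apple
print(generate("my favorite pet is"))    # my favorite pet is a dog
```

This sketch always takes the most likely word to keep things simple. Picking at random in proportion to the probabilities instead would let the same prompt produce different answers.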

Learn more: How AI works