Working smarter with Claude in PowerPoint

Claude for PowerPoint can pull in data from outside sources and help you analyze it directly in your deck. This video shows how to bring external data into your presentation and use Claude to surface insights, turning raw information into presentation-ready findings without switching between tools.

2 min · Claude for PowerPoint

In other videos, we've seen how to build a full deck from scratch and edit it with precision. Now let's look at a few more ways to work with Claude in PowerPoint, from uploading reference files to connecting live data and reading back an existing deck.

You can use the plus button to upload files, like a research report, data export, or internal analysis, and Claude will pull the relevant information into properly formatted slides. This is useful when you're building a presentation from multiple source documents.

You can also bring in context through connectors: integrations with tools like Google Drive, Notion, or Confluence that let Claude read from and write to those platforms directly. Any connectors you've set up in Claude.ai carry over to the add-in. Claude can pull data from a connected source to build slides, then write back to that tool when you're done.

Claude can also read an entire presentation and summarize its argument slide by slide. If someone shares a deck before a meeting, you can ask Claude targeted questions, like "What data sources are cited on slide 7?" or "Does this deck address regulatory risk?" Claude will search the content and give you a direct answer.

Claude accelerates your work while keeping you in control of the output. It respects your template, reading the slide master, layouts, fonts, and color scheme and applying them consistently. For complex or heavily customized templates, though, always verify that the output matches your organization's brand guidelines. For sensitive or regulated content, follow your organization's data handling policies.

Whether you're building a board deck from scratch, adding a section to a client deliverable, converting a text-heavy draft into something visual, or reviewing a deck before a meeting, Claude can help you move faster. It handles the mechanical work of slide generation, formatting, layout, and restructuring, so you can focus on the story you're trying to tell.