Write a prompt your app can ship

Give Claude the details your prompt is missing, so it can write a reply your app can use.

10 min · Claude Platform

When your app sends Claude's reply straight to a user, nobody checks it first. Whatever Claude writes is what the user gets. So Claude needs to know where the reply goes, how it should look, and what to leave out.

To make a prompt clear and direct, give Claude those three things: context, the output format you want, and constraints. Each one answers a question that a new colleague would ask you before starting the task.

A prompt that leaves Claude guessing

Say a dentist's booking app texts each patient a reminder the day before their visit. The app sends Claude a one-line task and four lines of data, then texts the patient whatever comes back. Here's the prompt for one patient:

Write a reminder for this appointment.

Patient: Dana Okafor
Date: Thursday, March 12
Time: 2:30 PM
Treatment: Root canal, second visit

Claude sent back this reply. It's shown as raw text, so you can see every character the app would send:

**Appointment Reminder**

Hi Dana,

This is a friendly reminder of your upcoming dental appointment:

**Date:** Thursday, March 12
**Time:** 2:30 PM
**Treatment:** Root canal (second visit)

**Before your visit:**
- Please arrive about 10 minutes early.
- Eat a light meal beforehand, since your mouth may be numb for a few hours afterward.
- Continue taking any medications as prescribed unless your dentist has told you otherwise.
- Let us know if you've had any pain, swelling, or issues with your temporary filling since your last visit.

If you need to reschedule or have any questions, please call us at [phone number] at least 24 hours in advance.

We look forward to seeing you!

[Practice Name]

The app would text all of that to Dana, and much of it doesn't belong on her phone:

  • The asterisks and hyphens are Markdown syntax for bold text and a list. A text message doesn't render Markdown, so the phone shows them as plain characters.
  • The tips on eating and arriving early are advice about the visit, and advice should come from the dentist.
  • "Root canal (second visit)" can show on Dana's locked phone, where other people can see it.
  • "[phone number]" and "[Practice Name]" are blanks, and nobody fills them in before the text goes out.

Each of these faults traces back to something the prompt left out. It never says that the reminder is a text, that nobody checks it first, or that other people can see it on a locked phone. It doesn't say what the reminder should cover, and it gives no practice name or phone number. So Claude wrote a general reminder and left blanks where it had no facts.

What you get back depends mostly on what you put in. Before you rework the wording of a prompt, give Claude the facts it's missing.
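One way to keep a missing fact from turning into a blank is to check for it before you build the prompt. Here's a minimal sketch, assuming the app stores each appointment as a dictionary. The field names, the `data_block` helper, the practice name, and the phone number are all made up for illustration.

```python
# Hypothetical field names: adapt them to your app's records.
REQUIRED = ("patient", "date", "time", "treatment", "practice_name", "practice_phone")


def data_block(appointment: dict[str, str]) -> str:
    """Return the prompt's data lines, or raise if a required fact is missing."""
    missing = [key for key in REQUIRED if not appointment.get(key)]
    if missing:
        raise ValueError("missing facts: " + ", ".join(missing))
    # Each key becomes a label, e.g. "practice_name" becomes "Practice name".
    return "\n".join(
        f"{key.replace('_', ' ').capitalize()}: {appointment[key]}" for key in REQUIRED
    )


appointment = {
    "patient": "Dana Okafor",
    "date": "Thursday, March 12",
    "time": "2:30 PM",
    "treatment": "Root canal, second visit",
}

try:
    data_block(appointment)
except ValueError as error:
    print(error)  # missing facts: practice_name, practice_phone

# Made-up values standing in for the real practice details.
appointment.update(practice_name="Example Dental", practice_phone="555-0100")
print(data_block(appointment))
```

Raising an error stops the app before it texts anyone, so you find the gap instead of the patient.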

Ask what a colleague would ask

To find what's missing, picture handing the prompt to a colleague who has never seen the app. They have to write the reminder from the prompt alone. If they'd be confused, Claude will be too.

Before writing a word, the colleague would have questions for you. Each question points to one of three parts you can add to the prompt:

| Part | What it tells Claude | What the colleague asks |
| --- | --- | --- |
| Context | What the reply is for, where it goes, and who reads it | "Is this a text or an email? Who is it from? Does anyone check it before it goes out?" |
| Output format | What the reply looks like, such as its length and whether it can use Markdown | "How long should it be? Can it have bold text or a list?" |
| Constraints | What the reply must stick to or leave out | "Should it name the treatment? Should it give advice?" |

Answer each of the colleague's questions in the prompt, in the part where it belongs.
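If it helps to track this as a checklist, here's a small sketch that files each question under its part and lists the ones you haven't answered yet. The `Question` class and `open_questions` helper are hypothetical, and two answers are left empty on purpose.

```python
from dataclasses import dataclass


@dataclass
class Question:
    """Hypothetical record for one thing a colleague would ask."""
    part: str         # "context", "output format", or "constraints"
    text: str
    answer: str = ""  # empty means the prompt doesn't answer it yet


def open_questions(questions: list[Question]) -> dict[str, list[str]]:
    """Group the unanswered questions by the part they belong in."""
    still_open: dict[str, list[str]] = {}
    for question in questions:
        if not question.answer:
            still_open.setdefault(question.part, []).append(question.text)
    return still_open


questions = [
    Question("context", "Is this a text or an email?", "A text."),
    Question("context", "Who is it from?"),
    Question("context", "Does anyone check it before it goes out?", "No."),
    Question("output format", "How long should it be?"),
    Question("output format", "Can it have bold text or a list?", "No."),
    Question("constraints", "Should it name the treatment?", "No."),
    Question("constraints", "Should it give advice?", "No."),
]

print(open_questions(questions))
# {'context': ['Who is it from?'], 'output format': ['How long should it be?']}
```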

Add context, format, and constraints

State the context as facts, and write the output format and constraints as instructions. Add the reason to any instruction whose purpose Claude couldn't guess.
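In code, that might look like this sketch: facts for the context, instructions for the other two parts, and a reason attached where the purpose isn't obvious. The `instruction` helper, the wording, and the two-sentence limit are assumptions for illustration, not the booking app's actual prompt.

```python
def instruction(text: str, reason: str = "") -> str:
    """Hypothetical helper: end an instruction with its reason, if it has one."""
    return f"{text}, because {reason}." if reason else f"{text}."


# Context: stated as facts.
context = (
    "This reminder is a text message from a dental practice to a patient, "
    "sent the day before the visit. Nobody checks it before it goes out."
)

# Output format: instructions. The length limit is an assumed value.
output_format = " ".join([
    instruction("Keep it to two short sentences"),
    instruction("Use plain text with no Markdown",
                "a phone shows the symbols as plain characters"),
])

# Constraints: instructions, each with its reason.
constraints = " ".join([
    instruction("Don't name the treatment",
                "other people can see the text on a locked phone"),
    instruction("Don't give advice about the visit",
                "advice should come from the dentist"),
])

task = "Write a reminder for this appointment."

# One paragraph per part, then the task. The app would append its data lines.
prompt = "\n\n".join([context, output_format, constraints, task])
print(prompt)
```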

The booking app's finished prompt below answers the colleague's questions in three paragraphs, one each for the context, the output format, and the constraints.

Try the prompt with and without each part. Every reply is a real one, recorded from Claude for that exact prompt.
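To run the same comparison on a prompt of your own, you could build every combination of the three parts and send each one. This is a minimal sketch: the `variants` helper is hypothetical, and the text of each part is a short stand-in rather than the finished prompt.

```python
from itertools import combinations

# Stand-in wording for each part (assumed, shortened for illustration).
PARTS = {
    "context": "This is a text to a dental patient. Nobody checks it first.",
    "format": "Use plain text with no Markdown.",
    "constraints": "Don't name the treatment or give advice.",
}
TASK = "Write a reminder for this appointment."


def variants(parts: dict[str, str], task: str) -> dict[tuple[str, ...], str]:
    """Map each subset of part names to the prompt built from that subset."""
    names = list(parts)
    prompts = {}
    for size in range(len(names) + 1):
        for chosen in combinations(names, size):
            prompts[chosen] = "\n\n".join([parts[name] for name in chosen] + [task])
    return prompts


prompts = variants(PARTS, TASK)
print(len(prompts))  # 8: each of the three parts is either in or out
for chosen in prompts:
    print(chosen or "task only")
```

Comparing two prompts that differ by one part shows you what that part changes in the reply.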

Try it on a new prompt

Now make a prompt clear and direct yourself. Say a weather app sends Claude's reply as written, in a push notification that people read on their lock screen at 7 AM. The app's prompt gives Claude only a one-line task and some data:

Write a notification for this forecast.

City: Portland
Morning: cloudy, 48°F
Afternoon: heavy rain from 3 PM
Wind: gusts to 35 mph

Think about what a colleague who has never seen this app would ask you. Then pick the context, the output format, and the constraints that answer those questions. After each pick, read why it's right or wrong.

Quick check

The weather app's prompt says only "Write a notification for this forecast." Which line would you add to give Claude context?

Quick check

The notification has to fit on a lock screen. Which line would you add as the output format?

Quick check

The same prompt runs every morning, with a new forecast each day. Which line would you add as a constraint?

Where to go next

Whenever a reply needs fixing before your app can use it, look for the question your prompt left unanswered. To fix the prompt in your own code, work through it step by step:

  1. Picture a colleague who has never seen your app, and think of what they'd ask before doing the task.
  2. In the prompt, answer each question as context, output format, or constraints. State the context as facts, and add the reason to any instruction whose purpose Claude couldn't guess.
  3. Send the new prompt with several inputs from your app.
  4. Read each reply as raw text, so you can see every character your app would send. Look for the faults you set out to fix, such as Markdown your app can't show, a blank nobody fills in, or a detail your users shouldn't see.

If a fault remains, find the question the prompt still leaves open, and answer it too.
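Steps 3 and 4 can be sketched as a short loop that sends each input, prints the raw reply, and flags the faults a pattern can catch. The `call_model` function is a hypothetical stand-in for your own API call; here it just returns an excerpt of the dentist reminder from earlier. The patterns are rough assumptions, not a full Markdown detector.

```python
import re
from typing import Callable

# Rough, assumed patterns: bold markers or list bullets, and [bracketed] blanks.
MARKDOWN = re.compile(r"\*\*|^\s*[-*] ", re.MULTILINE)
BLANK = re.compile(r"\[[^\]]+\]")


def find_faults(reply: str, private_terms: list[str]) -> list[str]:
    """List Markdown, unfilled blanks, and private details found in a reply."""
    faults = []
    if MARKDOWN.search(reply):
        faults.append("markdown")
    faults += [f"blank: {blank}" for blank in BLANK.findall(reply)]
    faults += [f"private detail: {term}" for term in private_terms
               if term.lower() in reply.lower()]
    return faults


def review(cases: list[tuple[str, list[str]]],
           send: Callable[[str], str]) -> list[list[str]]:
    """Send each prompt, print the raw reply, and collect its faults."""
    results = []
    for prompt, private_terms in cases:
        reply = send(prompt)
        print(repr(reply))  # repr shows newlines as \n, so nothing is hidden
        results.append(find_faults(reply, private_terms))
    return results


def call_model(prompt: str) -> str:
    """Hypothetical stand-in: replace with your app's real call to Claude."""
    return ("**Treatment:** Root canal (second visit)\n"
            "please call us at [phone number] at least 24 hours in advance.")


results = review([("Write a reminder for this appointment.", ["root canal"])], call_model)
print(results)
# [['markdown', 'blank: [phone number]', 'private detail: root canal']]
```

A pattern can't reliably tell when a reply gives advice it shouldn't, so these checks back up your own reading rather than replace it.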

Reading a few replies can't tell you how well the prompt works across all your app's inputs. For that, you need an eval, a test on your own cases that gives you a number to decide from. From here, take the Introduction to evals course.