What is an AI diligence statement?
An AI diligence statement is a transparent acknowledgment of AI's role in your work, paired with your commitment to take responsibility for the final output. Think of it as the "methods section" for your AI collaboration: it explains what AI did, what you did, and how you verified the result. Diligence is one part of the 4D framework for AI Fluency.
Why write one?
AI use in professional work is becoming common, but norms around disclosure are still forming. In many fields, especially regulated industries like life sciences, finance, and education, transparency about AI involvement is increasingly expected or required.
A good AI diligence statement does several things at once. It builds trust with your audience by showing you are thoughtful about how you use AI. It demonstrates professional judgment by documenting your verification process. It protects you by creating a clear record of your role in the final output. And it contributes to organizational learning by making AI use visible so teams can develop shared standards.
Organizations need transparency to become fluent with AI. If disclosing AI use feels scary, the environment is unlikely to support transformation. You can learn more about the importance of diligence in the video from our AI Fluency: Framework and foundations course.
Anatomy of a strong AI diligence statement
Strong AI diligence statements share a few characteristics. They are specific about what AI was used for, they describe the human review process, and they make clear who is accountable for the final product.
Five elements to include
- What AI assisted with. Name the specific tasks: drafting, research synthesis, data analysis, editing, formatting. Vague language like "AI contributed to this work" doesn't tell your reader anything useful.
- Which AI tool you used. Identify the model or platform. "Claude" is more informative than "an AI assistant." If you used multiple tools, say so.
- What you reviewed and how you were involved. How did you direct the work with AI? What context and feedback did you give it? Describe your verification process. Did you fact-check claims against primary sources? Cross-reference statistics? Have a colleague review the output? The specifics matter.
- What you changed. Note where you applied your own expertise to revise, add to, or override AI-generated content. This is where your professional judgment is most visible.
- Who is responsible. Affirm that you stand behind the final output. This accountability is what turns a disclosure into a commitment.
Creating an AI diligence statement with AI
You can use any AI tool to help you draft an AI diligence statement for a project where AI played a role. The process takes about 10 minutes and works best when you bring specifics about your project and your review process.
Step 1: Describe the project and AI's role
Start by describing your project to the AI tool and explaining how you used AI in the work. Be specific about the tasks. The more detail you provide here, the more precise and useful the resulting AI diligence statement will be.
Example prompt:
I need to write an AI diligence statement for a competitive landscape analysis I just completed. Here's how I used AI in the process: I used Claude to synthesize publicly available information about five competitor companies in the oncology therapeutics space. Specifically, I asked Claude to summarize each company's pipeline status, recent clinical trial results, and strategic partnerships based on information I provided from SEC filings, press releases, and published trial data. I then reviewed each summary against the original source documents, corrected two instances where Claude mischaracterized the phase of a clinical trial, added our internal team's strategic interpretation that Claude wouldn't have access to, and restructured the competitive positioning section based on conversations with our BD team. Please draft an AI diligence statement I can include at the end of this report. Keep it concise but specific.
Step 2: Review and refine the draft
The AI tool you’ve selected will produce a first draft. Review it to make sure it accurately describes your process. Common refinements include adjusting the scope (did it capture every task you described?), adding specific details about your verification steps, and aligning the statement with your field's norms and expectations.
Example follow-up prompt:
This is close, but I want to add that our VP of Clinical Development also reviewed the trial data summaries before I finalized the report. And can you make the language about my corrections more specific? I want to note that the corrections were about trial phase classifications, not about the underlying data.
Step 3: Adapt for your audience
Different audiences need different levels of detail. An AI diligence statement in an internal strategy document might be brief, while one accompanying a regulatory submission should be thorough. Ask the AI tool to adjust the length and detail for each audience.
Example prompt:
Can you create two versions of this AI diligence statement? One for the full internal report (2-3 paragraphs with specific details about the review process) and one shorter version for the executive summary slide deck (2-3 sentences that capture the essentials).
Step 4: Verify the AI diligence statement itself
This step is important and easy to skip. Read the AI diligence statement carefully and make sure it reflects what actually happened. If the statement says you "verified all citations," make sure that's true. If it says you "cross-referenced with primary sources," confirm that's what you did. Your AI diligence statement is itself a claim about your process, and it needs to be accurate.
Building an organizational culture of diligence
Diligence statements only work if people feel safe writing them. If disclosing AI use feels risky, whether because of unclear policies, judgment from colleagues, or fear that it diminishes the perceived value of their work, people will either stop using AI or stop being honest about it. Both outcomes are worse than transparent use.
Leaders set the tone here. When a manager includes a diligence statement on their own deliverables, it signals that disclosure is a professional norm, not an admission of weakness. When a team lead shares how AI helped them draft a strategy document and what they changed during review, it gives others a concrete model to follow. Transparency is contagious, but it has to start somewhere visible.
A few practical steps for organizations:
- Make diligence statements part of your templates and workflows rather than an afterthought.
- Celebrate thorough disclosures the same way you'd celebrate thorough methods sections in research.
- Avoid policies that treat AI use as inherently suspect. The goal is responsible use, and responsibility requires honesty. If your culture penalizes honesty, you won't get responsibility either.
Frequently asked questions about AI diligence statements
- How do I trust what AI gives me? AI is capable, but it has limitations. The key is to adjust your level of scrutiny based on what you're asking, what the stakes are, and how verifiable the output is. Ask for sources and check them. Ask the same question in multiple ways and look for consistency. For document-based tasks, ask the AI to quote directly from source material rather than paraphrase. Check out our videos on hallucination and bias for a deeper dive.
- Do I have to stand behind everything I make with AI? You can use AI for many different purposes, and you decide whether you stand behind each result. For example, you might say, “I asked Claude to summarize this article. Here’s the summary; read it with discernment.” In that way, the diligence statement signals how other people should approach the work and gives you the flexibility to decide how much review each AI-assisted task receives. Every aspect of AI Fluency, including this one, is about putting you in the driver’s seat.
- What if my organization doesn’t have a policy on AI disclosure? That's a good reason to start writing diligence statements now. You'll establish a personal standard of transparency, and your practice can inform the organizational policy when it comes. Share your approach with your manager or team. Early adopters often end up shaping the norms.
- Does including an AI diligence statement on my work make it seem less credible? The opposite, in most cases. A specific diligence statement demonstrates that you were thoughtful about your process, that you verified the output, and that you're confident enough in the result to describe exactly how it was made. Vague or absent disclosure is what erodes trust, especially if someone discovers the AI involvement later.
- Can I reuse AI diligence statements across projects? You can use a consistent structure, but the content should be specific to each project. A template that you fill in with project-specific details (what AI did, what you reviewed, what you changed) is the right approach. A copy-pasted generic statement that doesn't describe your actual process provides very little value.
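If your team wants to build that kind of template into a workflow, one option is to keep the structure fixed and require fresh details for each of the five elements. Here is a minimal sketch in Python, filled in with details from the competitive landscape example. The class name, field names, sentence wording, and owner value are hypothetical, not a standard format.

```python
from dataclasses import dataclass, fields


@dataclass(frozen=True)
class DiligenceStatement:
    """Hypothetical template with one field for each of the five elements."""

    ai_tasks: str  # What AI assisted with
    tools: str     # Which AI tool you used
    review: str    # What you reviewed
    changes: str   # What you changed
    owner: str     # Who is responsible

    def render(self) -> str:
        # Refuse to produce a statement if any element is left blank.
        blank = [f.name for f in fields(self) if not getattr(self, f.name).strip()]
        if blank:
            raise ValueError("Missing elements: " + ", ".join(blank))
        # The sentence wording is an assumption; adapt it to your field's norms.
        return (
            f"I used {self.tools} to {self.ai_tasks}. "
            f"I reviewed {self.review}. "
            f"I {self.changes}. "
            f"Responsible for the final output: {self.owner}."
        )


statement = DiligenceStatement(
    ai_tasks="summarize pipeline status, trial results, and partnerships for five competitors",
    tools="Claude",
    review="each summary against the original source documents",
    changes="corrected two trial phase classifications and added our team's strategic interpretation",
    owner="the report author",  # Hypothetical placeholder; use a real name or role.
)
print(statement.render())
```

A check like this can only catch a blank element. It can't tell whether the details are true, so you still need to verify the statement itself, as described in Step 4.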
Wrapping up
Writing AI diligence statements and taking full responsibility for AI’s outputs are key components of AI Fluency. Normalizing this practice will help us all use AI intentionally across a variety of settings.
This tutorial is part of the AI Fluency effort at Anthropic. It was designed to help professionals develop practical, responsible approaches to AI collaboration. Learn more at Claude Academy.